# Deploy with Enterprise Admin Console
Source: https://claude.com/docs/third-party/claude-desktop/admin-console

Manage your organization's Claude Desktop 3P configuration centrally with the Enterprise Admin Console, hosted by Anthropic.

With the Enterprise Admin Console, Anthropic hosts your organization's [Claude Desktop 3P](/docs/third-party/claude-desktop/overview) configuration. You manage it in a browser instead of deploying an [MDM](/docs/third-party/claude-desktop/mdm) profile or running a [bootstrap server](/docs/third-party/claude-desktop/bootstrap).

Users sign in to Claude Desktop with their work account. The app downloads the settings that apply to them and sends every model request to your inference provider.

![Diagram of Claude Desktop on a user's device, with two connections. The user signs in to your organization, and the app downloads its settings from the admin console, which Anthropic hosts. The app sends prompts and files to your inference provider, which returns responses.](https://mintcdn.com/claude-ai/4Bk9bSSQ6ntY5hfz/images/third-party/admin-console-flow.svg?fit=max\&auto=format\&n=4Bk9bSSQ6ntY5hfz\&q=85\&s=d0678638c51582c15b4cf55c1c753e7e)

Prompts, responses, and files go to your provider. Anthropic holds your user list and the settings you save. For details on what Anthropic stores, see [Where your data goes](/docs/third-party/claude-desktop/admin-console-data). For the hosts to allow through your firewall, see [Required hosts](#required-hosts).

## Set up the admin console

If your devices already have a Claude Desktop configuration, [prepare to migrate them](/docs/third-party/claude-desktop/admin-console-migration#migrate-an-existing-fleet-to-the-admin-console) before anyone signs in. The app can [bring users' earlier work along](/docs/third-party/claude-desktop/admin-console-migration#what-automatic-import-does), and whether it does so by default depends on your inference provider.

**1. Request an organization**

Ask your Anthropic representative for the Enterprise Admin Console, and name a Primary Owner. Anthropic creates a Claude Enterprise organization for your deployment and emails that person an invitation. To continue, you need the Owner or Primary Owner role in the new organization.

If your company already has a Claude organization, or you also want a test organization, first see [Share single sign-on between organizations](#share-single-sign-on-between-organizations).

**2. Connect your identity provider**

[Set up single sign-on](https://support.claude.com/en/articles/13132885-set-up-single-sign-on-sso) before you invite users. Single sign-on is recommended but optional. Without it, invited users sign in with their work email address.

Then add users:

* **For a pilot**: keep the default **Invite only** setting, so only people you invite can join
* **For a wider rollout**: let people join at their first sign-in, or sync them from your directory, with [JIT or SCIM provisioning](https://support.claude.com/en/articles/13133195-set-up-jit-or-scim-provisioning)

Without single sign-on, you can also turn on **Member invites** under **Organization settings > Organization and access**. If you restrict users with [permission policies](#per-group-permission-policies), don't set **New member approval** to **Approve automatically**. Otherwise, a restricted user can leave your Claude organization, join it again in no group, and get the organization-wide settings.

**3. Configure Claude Desktop**

Sign in at [claude.ai](https://claude.ai), switch to the new organization, and go to **Organization settings > Desktop 3P > Connection**. Choose your inference provider and [how users authenticate to it](#choose-how-users-authenticate-to-your-provider), then click **Save changes**. You can [import an existing configuration file](/docs/third-party/claude-desktop/admin-console-migration#start-from-an-existing-configuration-file) instead.

Then review the [other settings pages](#what-you-can-configure), which you can save only after you save a connection.

**4. Prepare devices**

Before the first user signs in, ensure that:

* Devices run the [latest Claude Desktop release](/docs/third-party/claude-desktop/installation) on macOS, Windows, or Linux ([beta](https://code.claude.com/docs/en/desktop-linux))
* Devices can reach the [required hosts](#required-hosts)
* Any Claude Desktop MDM profile sets only [app-behavior keys](/docs/third-party/claude-desktop/mdm#update-keys-and-managed-precedence) and `forceLoginOrgUUID`. Otherwise, see [Devices with a managed profile](/docs/third-party/claude-desktop/admin-console-migration#devices-with-a-managed-profile).
* You have added the [device, network, and provider controls](/docs/third-party/claude-desktop/admin-console-sign-in#limit-claude-desktop-to-your-organization) that you want. The console alone doesn't keep a device on your settings.
* Each user has their own computer login, because members who [share a login](/docs/third-party/claude-desktop/admin-console-data#shared-computers) see each other's conversations
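
To check the MDM profile item in this list, you can compare the profile's keys against the allowed set. This is a minimal sketch, assuming you have already read the profile into a dictionary. `unexpected_keys` and the `example…` key names are hypothetical, so take the real app-behavior keys from the MDM page.

```python
def unexpected_keys(profile: dict, app_behavior_keys: set) -> list:
    """Return keys that are neither app-behavior keys nor forceLoginOrgUUID."""
    allowed = app_behavior_keys | {"forceLoginOrgUUID"}
    return sorted(key for key in profile if key not in allowed)


# Hypothetical key names: replace them with the keys from the MDM page.
APP_BEHAVIOR_KEYS = {"exampleUpdateKey"}
profile = {
    "forceLoginOrgUUID": "example-org-uuid",
    "exampleUpdateKey": True,
    "exampleProviderKey": "example-value",
}

print(unexpected_keys(profile, APP_BEHAVIOR_KEYS))  # ['exampleProviderKey']
```

An empty result suggests that the profile meets this requirement.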

**5. Onboard users**

Try these steps on a test device, then send them to your users:

1. Open Claude Desktop and sign in with your work email address.
2. When the app shows "Your organization's Claude settings have changed. Restart to apply them.", click **Restart**. If you [belong to another Claude organization](/docs/third-party/claude-desktop/admin-console-sign-in#users-in-more-than-one-claude-organization) and see **Switch and restart**, click that instead.
3. If the app asks, sign in to your inference provider or gateway.

**6. Check the result**

The account menu at the bottom of the sidebar shows your organization's name, and **Settings > Privacy** names your inference provider. If not, see [Troubleshoot setup](#troubleshoot-setup).

### Required hosts

In addition to the hosts listed on [Firewall rules](/docs/third-party/claude-desktop/firewall), devices need to reach these hosts:

* **At every launch and while the app runs**: `api.anthropic.com`. [Usage analytics](/docs/third-party/claude-desktop/admin-console-analytics#usage-analytics) reports go to this host too.
* **When a user signs in**: `claude.ai`, `assets-proxy.anthropic.com`, `captcha.claudeusercontent.com`, `hcaptcha.com`, `*.hcaptcha.com`, and `challenges.cloudflare.com`
* **When a user signs in with single sign-on**: also `api.workos.com`, `auth.workos.com`, and `sso.claude.com`
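
One way to test these hosts from a device is to open a TCP connection to each one. This is a minimal sketch, assuming port 443 and a direct connection with no explicit proxy. The function names are hypothetical, and the hosts on the Firewall rules page aren't included.

```python
import socket

ALWAYS = ["api.anthropic.com"]
# *.hcaptcha.com is a wildcard, so it can't be probed as a single name.
SIGN_IN = [
    "claude.ai",
    "assets-proxy.anthropic.com",
    "captcha.claudeusercontent.com",
    "hcaptcha.com",
    "challenges.cloudflare.com",
]
SSO = ["api.workos.com", "auth.workos.com", "sso.claude.com"]


def can_connect(host: str, port: int = 443, timeout: float = 5.0) -> bool:
    """Return True if a TCP connection opens. Port 443 is an assumption."""
    try:
        with socket.create_connection((host, port), timeout=timeout):
            return True
    except OSError:  # Covers DNS failures, refusals, and timeouts.
        return False


def unreachable_hosts(uses_sso: bool, probe=can_connect) -> list:
    """Return the required hosts that the probe can't reach."""
    hosts = ALWAYS + SIGN_IN + (SSO if uses_sso else [])
    return [host for host in hosts if not probe(host)]
```

Call `unreachable_hosts(uses_sso=True)` on a test device. An open connection shows only that something answered, not that a web filter lets the traffic through.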

### Share single sign-on between organizations

If no existing organization has verified the Primary Owner's email domain, the new organization starts with its own sign-in settings. Organizations with separate sign-in settings can't verify the same domain. To share single sign-on and verified domains, name the same Primary Owner:

* **An existing Claude organization has verified your domain**: name its Primary Owner for the new organization. The new organization uses the same single sign-on connection, SCIM directory, and verified domains. Your existing organization doesn't change.
* **You want several new organizations**: [verify the Primary Owner's email domain](https://support.claude.com/en/articles/13132885-set-up-single-sign-on-sso) in the first organization before you request the next one

You still choose, for each organization, how people join it and which identity provider groups it uses.

### Troubleshoot setup

To see where the app read its configuration from, go to **Help > Troubleshooting > Generate Diagnostic Report** in Claude Desktop. Then find the entry that matches what the user sees:

* **Standard Claude Desktop after clicking Restart**: check that you saved the **Connection** page. Then ask the user to quit and reopen the app, and restart when prompted.
* **A message at sign-in that the browser couldn't be verified**: allow `captcha.claudeusercontent.com`, `hcaptcha.com`, and `*.hcaptcha.com`
* **Can’t reach api.anthropic.com**: restore access to that host. The app retries in the background, or immediately if the user quits and reopens it.
* **Couldn’t load your organization’s configuration**: check for a proxy or web filter that answers in place of `api.anthropic.com`, for example with a 403 block page
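
To tell the last two cases apart, you can request the host from the affected device and look at what answers. This is a rough sketch, not an official diagnostic. It assumes that a block page is an HTML response with status 403, and the function names are hypothetical.

```python
import urllib.error
import urllib.request


def fetch_status(url: str = "https://api.anthropic.com/", timeout: float = 10.0):
    """Return (status, content type), or (None, None) if no HTTP response arrives."""
    try:
        with urllib.request.urlopen(url, timeout=timeout) as response:
            return response.status, response.headers.get_content_type()
    except urllib.error.HTTPError as error:  # An HTTP response with an error status.
        return error.code, error.headers.get_content_type()
    except OSError:  # DNS, TLS, proxy tunnel, or timeout failure.
        return None, None


def classify(status, content_type) -> str:
    """Map a response to a likely cause. The 403 + HTML rule is an assumption."""
    if status is None:
        return "no response"
    if status == 403 and content_type == "text/html":
        return "possible block page"
    return "host answered"
```

Run `classify(*fetch_status())` on the device. Python's proxy and certificate settings can differ from the app's, so treat the result as a hint.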

## Choose how users authenticate to your provider

Users authenticate to your provider separately from their Claude sign-in. Choose the method in the **Credential kind** field on the **Connection** page. Use an interactive sign-in wherever your provider offers one, so that you have no shared credential to distribute or rotate.

| Provider | Recommended credential kind | Fields to fill in |
| - | - | - |
| [LLM gateway](/docs/third-party/claude-desktop/gateway-sso), with your identity provider | **Interactive sign-in** | **Gateway SSO IdP (OIDC)**, with your issuer URL and client ID |
| [Gateway that runs its own sign-in](/docs/third-party/claude-desktop/gateway-sso#single-sign-on-configuration-keys), such as a [Claude apps gateway](https://code.claude.com/docs/en/claude-apps-gateway) | **Interactive sign-in** | Leave **Gateway SSO IdP (OIDC)** empty |
| [Amazon Bedrock](/docs/third-party/claude-desktop/bedrock#in-app-aws-sign-in), with IAM Identity Center | **Interactive sign-in** | **AWS SSO start URL**, **AWS SSO region**, **AWS SSO account ID**, and **AWS SSO role name** |
| [Google Cloud's Agent Platform](/docs/third-party/claude-desktop/vertex#in-app-google-sign-in), with Google accounts | **Interactive sign-in** | **Google OAuth client ID** and **Google OAuth client secret**, from your own Desktop-app OAuth client |
| [Google Cloud's Agent Platform](/docs/third-party/claude-desktop/vertex#in-app-workforce-identity-sign-in), with another identity provider | **Workforce Identity** | **Workforce Identity audience** and **Workforce Identity IdP (OIDC)** |
| [Microsoft Foundry](/docs/third-party/claude-desktop/foundry#in-app-entra-id-sign-in) | **Interactive sign-in** | **Entra ID tenant ID**, **Entra ID client ID**, and optionally **Entra ID sign-in flow** |
| [Bedrock Mantle](/docs/third-party/claude-desktop/mantle) | **Helper script** | **Helper script**, with the path of a script that prints the bearer token |
| [Claude Platform on AWS](/docs/third-party/claude-desktop/claude-platform-on-aws#configure-the-provider-in-the-enterprise-admin-console) | **Interactive sign-in** through IAM Identity Center | **AWS SSO start URL**, **AWS SSO region**, **AWS SSO account ID**, and **AWS SSO role name** |
| [Claude Models on Google Cloud (Anthropic managed)](/docs/third-party/claude-desktop/google-cloud-anthropic-managed#configure-the-provider-in-the-enterprise-admin-console), with in-app Google sign-in | **Interactive sign-in**, with Claude Desktop 19.28495.1 or later | **Google OAuth client ID** and **Google OAuth client secret**, from your own Desktop-app OAuth client |
| [Claude Models on Google Cloud (Anthropic managed)](/docs/third-party/claude-desktop/google-cloud-anthropic-managed#configure-the-provider-in-the-enterprise-admin-console), with the gcloud CLI | **Cloud vendor profile** | Leave **GCP credentials file path** empty to use each user's gcloud sign-in |

Claude Desktop stores the tokens from these sign-ins only on the user's device. If you allow [SSH hosts](/docs/third-party/claude-desktop/ssh-remote-sessions#inference-credentials-on-the-remote-host), Claude Desktop can pass the token in use to them. With an LLM gateway and your identity provider, the app sends the user's token to your gateway on every request, and your gateway validates it.
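
To illustrate part of that validation, this sketch checks the issuer, audience, and expiry claims. It assumes that the token is a JWT and that your gateway has already verified its signature against your identity provider's keys. The function name, issuer URL, and audience are hypothetical.

```python
def claims_are_valid(claims: dict, issuer: str, audience: str, now: float) -> bool:
    """Check iss, aud, and exp. Assumes the signature is ALREADY verified."""
    aud = claims.get("aud", [])
    # In a JWT, aud can be one string or a list of strings.
    audiences = [aud] if isinstance(aud, str) else aud
    return (
        claims.get("iss") == issuer
        and audience in audiences
        and now < claims.get("exp", 0)  # A missing exp is rejected.
    )


# Hypothetical values for illustration.
ISSUER = "https://idp.example.com"
claims = {"iss": ISSUER, "aud": "example-client-id", "exp": 2000}

print(claims_are_valid(claims, ISSUER, "example-client-id", now=1000))  # True
print(claims_are_valid(claims, ISSUER, "example-client-id", now=3000))  # False
```

These checks mean nothing without the signature check, so use a maintained JWT library for both in production.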

Depending on the provider, you can also choose these credential kinds:

* **Identity provider sign-in (OIDC)**: for example, for [Amazon Bedrock behind an authenticating proxy](/docs/third-party/claude-desktop/bedrock#sign-in-with-your-identity-provider)
* **Cloud vendor profile**: an AWS profile or Google Cloud credentials file that you deploy to each device
* **Helper script**: a [credential helper](/docs/third-party/claude-desktop/credential-helper), for a credential that comes from a tool on the device. The console stores the script's path, not the script. The script runs under the user's operating-system account. For where to install the script and how to enter its path for a fleet of macOS and Windows devices, see [Keep secrets out of the console](#keep-secrets-out-of-the-console).

## What you can configure

The console sets the same [configuration keys](/docs/third-party/claude-desktop/configuration) as MDM and bootstrap delivery, except as noted under [Limitations](#limitations). Find them under **Organization settings > Desktop 3P**:

| Page | Main settings |
| - | - |
| **Connection** | Inference provider, authentication, request headers, models, cost-estimate rates, and [**Desktop sign-in**](/docs/third-party/claude-desktop/admin-console-sign-in) |
| **Capabilities** | [Unified Claude](#unified-claude-in-the-admin-console) and Code, allowed folders and hosts, permission modes, tool policy, the [built-in browser](/docs/third-party/claude-desktop/browser#manage-the-built-in-browser-from-the-enterprise-admin-console), users' own skills and plugins, [skill scanning](/docs/third-party/claude-desktop/extensions#skill-scanning), [Design and Slides](/docs/third-party/claude-desktop/design-and-slides), organization instructions, and [**Claude.ai data import**](/docs/third-party/claude-desktop/import) |
| **Connectors** | Managed MCP servers, [built-in connectors](/docs/third-party/claude-desktop/built-in-connectors), users' own MCP servers, and desktop extensions |
| **Telemetry & updates** | [Telemetry to Anthropic](/docs/third-party/claude-desktop/admin-console-data#telemetry-defaults) (on by default), [usage analytics](/docs/third-party/claude-desktop/admin-console-analytics#usage-analytics), OpenTelemetry export, update policy, the [relaunch window and re-check interval](#configuration-updates), and [audit log export](/docs/third-party/claude-desktop/admin-console-analytics#export-audit-logs) |
| **Limits** | A per-user token limit and its window, and [automatic deletion of idle sessions](/docs/third-party/claude-desktop/data-storage#automatic-deletion-of-idle-sessions) |
| **Appearance** | Banner, end-user attribution, feature announcements, and deprecation warnings |
| **Plugins** | [Plugin marketplaces](/docs/third-party/claude-desktop/plugin-marketplaces). The app doesn't add Anthropic's or [Salesforce's](/docs/third-party/claude-desktop/connectors-salesforce) marketplaces on its own, so choose them from the **Add** menu, under **Curated by Anthropic** or **From partners**. |

When you remove the last entry from a saved **Allowed workspace folders** or **Allowed plugin MCP servers** list, the list stays set and empty, so it allows none. To lift the limit instead, select **Not set** in the same row.
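
The difference between an empty list and **Not set** can be modeled like this. It is a minimal sketch, assuming that `None` stands for **Not set** and that entries match exactly. `is_allowed` is a hypothetical name.

```python
def is_allowed(entry: str, allowlist) -> bool:
    """Model an allowlist. None is an assumed stand-in for Not set."""
    if allowlist is None:
        return True  # Not set: this list imposes no limit.
    return entry in allowlist  # Exact match is a simplifying assumption.


print(is_allowed("wiki", None))      # True
print(is_allowed("wiki", ["wiki"]))  # True
print(is_allowed("wiki", []))        # False: set and empty allows none
```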

A setting takes effect only on Claude Desktop releases that support it, so a device on an earlier release gets a new restriction only after it updates. The [configuration changelog](/docs/third-party/claude-desktop/configuration-changelog) lists the release that added each key.
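
Before you rely on a new restriction, you can list the devices that run an earlier release. This is a minimal sketch, assuming that you can export an inventory of app versions and that each version is dot-separated numbers. The device names and function names are hypothetical.

```python
def parse_version(version: str) -> tuple:
    """Turn '20.3155.0' into (20, 3155, 0) so parts compare as numbers."""
    return tuple(int(part) for part in version.split("."))


def devices_to_update(inventory: dict, minimum: str) -> list:
    """Return the devices whose release is earlier than the minimum."""
    floor = parse_version(minimum)
    return sorted(name for name, v in inventory.items() if parse_version(v) < floor)


# Hypothetical inventory.
inventory = {"mac-01": "20.10192.0", "win-02": "19.9903.0"}

print(devices_to_update(inventory, "20.3155.0"))  # ['win-02']
```

Compare the parts as numbers, because a text comparison sorts `20.10192.0` before `20.3155.0`.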

### Keep secrets out of the console

Don't enter API keys, bearer tokens, or passwords in the console. The console has no field for them. It refuses to save any API key, token, or secret that it recognizes anywhere in the configuration, except the [client secret of a Google Desktop-app OAuth client](/docs/third-party/claude-desktop/admin-console-data#content-and-credentials) in the settings for Google sign-in to your provider or to a managed MCP server.

Use request headers only for routing and tenant values, because the console stores each header value and delivers it to users' apps.

To supply a secret, install a helper script on every device, in a folder that only administrators can change. Enter the script's full path in the matching field:

* **A credential or header for model requests**: the [**Helper script**](/docs/third-party/claude-desktop/credential-helper#what-the-helper-must-do) field, with that credential kind
* **A header for your OpenTelemetry collector**: the [**OTLP headers helper script**](/docs/third-party/claude-desktop/telemetry-export#set-up-the-export) field
* **A header for a managed MCP server**: the **Headers helper script** field
* **An MCP server's confidential OAuth client secret**: the **Client secret helper script** field
* **Environment variables for a local MCP server**: the **Environment helper script** field
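
As a starting point for the first case, this sketch gets a token from a tool on the device and prints it. The `corp-token` command and its path are hypothetical. Check the credential helper page for the exact requirements.

```python
import subprocess
import sys

# Hypothetical tool that prints a short-lived token for the current user.
TOKEN_COMMAND = ["/usr/local/bin/corp-token", "print"]


def fetch_token(command: list) -> str:
    """Run the tool and return its output without surrounding whitespace."""
    result = subprocess.run(
        command, capture_output=True, text=True, timeout=30, check=True
    )
    return result.stdout.strip()


def main(command: list = TOKEN_COMMAND) -> int:
    """Print the token and return an exit code."""
    try:
        token = fetch_token(command)
    except (OSError, subprocess.SubprocessError) as error:
        # Log only the error type, so no secret reaches standard error.
        print(f"cred-helper failed: {type(error).__name__}", file=sys.stderr)
        return 1
    if not token:
        print("cred-helper failed: empty token", file=sys.stderr)
        return 1
    print(token)
    return 0
```

To use it as a script, end the file with `sys.exit(main())`. The console holds only the script's path.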

On Windows, use a folder under `C:\Program Files`, and enter the full path with its drive letter, for example `C:\Program Files\Corp\cred-helper.cmd`.
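
You can check a Windows path against this guidance before you enter it. This is a minimal sketch with a hypothetical function name. It inspects only the text of the path, not the folder's permissions, and needs Python 3.9 or later.

```python
from pathlib import PureWindowsPath


def is_recommended_path(path: str) -> bool:
    """Return True for a full path with a drive letter under C:\\Program Files."""
    candidate = PureWindowsPath(path)
    return (
        candidate.is_absolute()  # Requires both a drive and a root.
        and ".." not in candidate.parts  # Rejects paths that climb out.
        and candidate.is_relative_to(r"C:\Program Files")
    )


print(is_recommended_path(r"C:\Program Files\Corp\cred-helper.cmd"))  # True
print(is_recommended_path(r"\Program Files\Corp\cred-helper.cmd"))    # False
```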

For a fleet of macOS and Windows devices, give each operating system its own path:

* **Helper script**: put the macOS path in **Helper script** and the Windows path in **Helper script (Windows)**
* **Headers helper script**, **Environment helper script**, **Command**, and **Arguments**: enter the Windows value in the MCP server entry's own field. Then click **macOS** under **Per operating system** in the same entry, and enter the whole macOS value in the field with the same name. Do the same under **Linux** for Linux devices. [Short-lived credentials with a headers helper](/docs/third-party/claude-desktop/managed-mcp-servers#short-lived-credentials-with-a-headers-helper) says which devices to update first, and where to install a local server's files.
* **Client secret helper script**: an entry holds one path for this script, so add one entry for each operating system, as [Connect to Box](/docs/third-party/claude-desktop/connectors-box) shows.
* **OTLP headers helper script**: the field holds one path. To give Windows users their own path, set the field in a [permission policy](#per-group-permission-policies) for the group of Windows users.

The [`managedMcpServers` schema](/docs/third-party/claude-desktop/configuration#managedmcpservers) describes the output of each MCP script. For an MCP server that supports OAuth, set **OAuth** on the **Connectors** page to **Auto-register (dynamic client registration)** or **Bring your own client**, and each user signs in through the browser. [Set up sign-in for managed MCP servers](/docs/third-party/claude-desktop/mcp-sign-in) explains whether the server also needs a client secret.

### Per-group permission policies

To give one group different settings, go to **Organization settings > People > Permission policies** after you save the **Connection** page. Click **Add permission policy**, pick a group, and set only the settings that should differ. Each group, including a group synced from your identity provider, can have one policy.

A policy can change most settings, with these limits:

* **Connection**: a policy can give the group its own connection. In the policy, click **Edit** next to **Inference provider**. The fields start as a copy of the organization-wide connection, but without the values of request headers. Change the fields that should differ, and enter the header values. The group then uses only this policy's connection and model settings, so later changes on the **Connection** page, other than to **Disabled models**, don't reach the group.
* **Model list**: a policy can narrow the organization-wide list but can't add to it. A policy with its own connection has its own model list.
* **Disabled models**: a policy can turn off more models in Claude Desktop, but can't remove an entry from the organization-wide list. That list also applies to a policy with its own connection. For each model in such a policy that should be off, check that an entry in the list [matches its model ID](/docs/third-party/claude-desktop/models#turn-off-single-models). Otherwise, the group can still use the model.
* **Managed MCP servers**: a policy can narrow the organization-wide list but can't add to it
* **Plugin marketplaces**: a policy can give the group its own marketplaces, either in addition to the organization-wide list or instead of that list. In the policy, click **Edit** next to **Plugin marketplaces**. The **Also include the organization’s marketplaces** checkbox decides what the group gets:
  * **Selected**: the group gets the marketplaces in the policy and the marketplaces in the organization-wide list. When you add a marketplace to the organization-wide list later, the group gets that marketplace too. When you create a new list in a policy, the list is empty and the checkbox is selected.
  * **Cleared**: the group gets only the marketplaces in the policy. If the policy's list is empty when you clear the checkbox, the console copies the organization-wide marketplaces into the list. Remove the marketplaces that the group shouldn't get.

If you copied the organization-wide marketplaces into a policy, and the group should get all of them, update that policy once. Select the **Also include the organization’s marketplaces** checkbox, remove the copies from the policy's list, and click **Save changes**.

If the same marketplace is in both lists, the group gets that marketplace with the settings from the policy's list. Keep a copy in the policy only if the group needs different settings for that marketplace.

Policies are ranked in the order shown on the page, and you drag them to change the ranking. When a user has several policies, these rules apply:

* **Most settings**: each comes from the highest-ranked policy that sets it, or else from the organization-wide settings
* **Connection**: the user gets the connection of the highest-ranked policy that sets **Inference provider** or another connection setting, such as a request header. For example, the first policy adds one request header, and the second policy has its own connection. A user in both groups gets the organization-wide connection with that header, and none of the second policy's connection or model settings.
* **Model settings, such as the model list**: if the user's connection comes from a policy with its own connection, all model settings come from that policy. Otherwise, each one comes from the highest-ranked policy that sets it, or else from the organization-wide settings. The model list and **Disabled models** count as one setting, so if a policy sets either one, the user can get a model that a lower-ranked policy leaves out or turns off. The organization-wide **Disabled models** list applies in every case.
* **Managed MCP servers**: the user gets every server that any of their policies selects
* **Plugin marketplaces**: the highest-ranked policy that sets **Plugin marketplaces** decides whether the user also gets marketplaces from other policies and from the organization-wide list.
  * If the **Also include the organization’s marketplaces** checkbox is cleared in that policy, the user gets only the marketplaces in that policy.
  * If the checkbox is selected in that policy, the user gets the marketplaces in that policy, then the marketplaces in each lower-ranked policy that also has the checkbox selected, and then the organization-wide marketplaces. If the same marketplace is in several of these lists, even with a different **Ref**, the user gets that marketplace with the settings from the first of them.
  * Give each [marketplace](/docs/third-party/claude-desktop/plugin-marketplaces) a different `name` in its `marketplace.json` file, because Claude Desktop installs only one marketplace of each name.
* **Organization plugin settings**: these tool permissions follow the rule for most settings, unless the user gets marketplaces from several policies. In that case, the permissions in all of the user's policies apply.
  * If several policies set permissions for the same server, only the permissions in the highest-ranked of these policies apply to that server. A block that a lower-ranked policy sets for a tool of that server then has no effect.
  * If one of the policies that the user gets marketplaces from doesn't set **Organization plugin settings**, the organization-wide permissions also apply, but only to servers for which none of the user's policies sets permissions.
* **OpenTelemetry settings, token limit, banner, Auto mode rules, and Claude.ai data import settings**: for each of these, only the highest-ranked policy that sets any part of it applies. The parts that this policy leaves unset keep the organization-wide value.

For example, the first policy turns Code off and selects the wiki server, and the second sets a token limit and selects the tickets server. A user in both groups has Code off, the token limit, and both servers.
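
This sketch models three of these rules (most settings, managed MCP servers, and plugin marketplaces) and reproduces the example. It is an illustration, not the console's implementation. The dictionary layout, field names, and token limit value are hypothetical, and it assumes that a user whose policies select no servers gets the organization-wide list.

```python
def resolve_settings(org: dict, policies: list) -> dict:
    """Take each setting from the highest-ranked policy that sets it."""
    settings = dict(org["settings"])
    for policy in reversed(policies):  # Highest rank is first, so apply it last.
        settings.update(policy.get("settings", {}))
    return settings


def resolve_servers(org: dict, policies: list) -> list:
    """Return every organization-wide server that any policy selects."""
    selections = [p["servers"] for p in policies if "servers" in p]
    if not selections:
        return list(org["servers"])  # Assumption: fall back to the full list.
    chosen = set().union(*selections)
    return [server for server in org["servers"] if server in chosen]


def resolve_marketplaces(org: dict, policies: list) -> dict:
    """Let the highest-ranked policy that sets marketplaces decide the merge."""
    setting = [p for p in policies if "marketplaces" in p]
    if setting and not setting[0]["include_org"]:
        return dict(setting[0]["marketplaces"])  # Checkbox cleared.
    lists = [p["marketplaces"] for p in setting if p["include_org"]]
    merged = {}
    for marketplaces in lists + [org["marketplaces"]]:
        for name, config in marketplaces.items():
            merged.setdefault(name, config)  # The first list wins.
    return merged


# Hypothetical data, with policies in ranked order.
org = {
    "settings": {"code": True, "token_limit": None},
    "servers": ["wiki", "tickets", "crm"],
    "marketplaces": {"shared": {"ref": "main"}},
}
policies = [
    {"settings": {"code": False}, "servers": ["wiki"]},
    {"settings": {"token_limit": 500000}, "servers": ["tickets"],
     "marketplaces": {"shared": {"ref": "beta"}}, "include_org": True},
]

print(resolve_settings(org, policies))      # {'code': False, 'token_limit': 500000}
print(resolve_servers(org, policies))       # ['wiki', 'tickets']
print(resolve_marketplaces(org, policies))  # {'shared': {'ref': 'beta'}}
```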

If you turn off a feature on the **Capabilities** or **Connectors** page, a group whose policy keeps that feature on still has the feature. To turn the feature off for those groups too, click **Turn off for everyone** under the switch, and then click **Save changes**. The switches under **Allowed surfaces**, such as the one for Code, don't have this button. To turn one of those off for such a group, change the group's policy.

#### Plugin levels for one group

To change how individual plugins install for a group without copying their marketplace, use the policy's **Installation by plugin** tables. The tables appear under the policy's **Plugin marketplaces** while the **Also include the organization’s marketplaces** checkbox is selected, one for each organization-wide marketplace that the policy doesn't list itself.

Enter a plugin's name from `marketplace.json`, and choose its [level](/docs/third-party/claude-desktop/plugin-marketplaces#set-a-level-for-each-plugin), such as **Required**. The other plugins keep their organization-wide level. If the tables of a user's groups set different levels for a plugin, the level that comes first in this order applies: **Required**, **Added by default**, **Available**, **Not available**.

Update every device to Claude Desktop 20.3155.0 or later first, because an earlier version adds no plugins from a marketplace that has such a level.
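
The order of levels can be sketched as follows, assuming one dictionary per group table. The function name and plugin names are hypothetical.

```python
# Earlier entries win when group tables disagree.
PRECEDENCE = ["Required", "Added by default", "Available", "Not available"]


def plugin_level(plugin: str, org_level: str, group_tables: list) -> str:
    """Return the level that applies to one plugin for one user."""
    levels = [table[plugin] for table in group_tables if plugin in table]
    if not levels:
        return org_level  # No table names the plugin.
    return min(levels, key=PRECEDENCE.index)


# Hypothetical tables for a user in two groups.
tables = [{"linter": "Not available"}, {"linter": "Added by default"}]

print(plugin_level("linter", "Available", tables))  # Added by default
print(plugin_level("notes", "Available", tables))   # Available
```

So **Not available** in one group's table doesn't hide a plugin from a user whose other group's table sets any other level for it.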

### Unified Claude in the admin console

[Unified Claude](/docs/third-party/claude-desktop/unified-claude) combines chats and longer tasks into one experience. It is [on by default](/docs/third-party/claude-desktop/unified-claude#enabling-unified-claude) in current versions of Claude Desktop.

To turn it on or off, go to **Organization settings > Desktop 3P > Capabilities**, use the **Unified Claude** switch under **Allowed surfaces**, and click **Save changes**. The switch sets [`desktopHome`](/docs/third-party/claude-desktop/configuration#desktophome) to `standard` or `off`. Turning it off turns off the Claude tab and doesn't affect Code. A group's policy has its own switch.

> [!WARNING]
>
> The **Unified Claude** switch replaces the earlier **Chat** and [**Advanced file analysis**](/docs/third-party/claude-desktop/chat#advanced-file-analysis) switches, and the switch that set `coworkTabEnabled`, which the console no longer shows. If you haven't saved the **Unified Claude** switch, your earlier settings decide what members get in current versions of Claude Desktop:
>
> * **Chat or tasks were on**: members get Unified Claude, with tasks, even if you turned off the switch that set `coworkTabEnabled`.
> * **Only Code was on, with chats and tasks turned off**: members keep only Code. The console keeps Unified Claude off for them, with no end date. You don't need to do anything.
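
The decision can be summarized in a short sketch. It assumes that `None` means you haven't saved the switch, and the function and parameter names are hypothetical.

```python
def unified_claude_on(saved_desktop_home, chat_was_on: bool, tasks_were_on: bool) -> bool:
    """Model whether members get Unified Claude. None means never saved (assumed)."""
    if saved_desktop_home is not None:
        return saved_desktop_home == "standard"  # The saved switch decides.
    return chat_was_on or tasks_were_on  # Otherwise, the earlier settings decide.


print(unified_claude_on(None, chat_was_on=True, tasks_were_on=False))   # True
print(unified_claude_on(None, chat_was_on=False, tasks_were_on=False))  # False
print(unified_claude_on("off", chat_was_on=True, tasks_were_on=True))   # False
```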

### Localhost base URLs

The **Gateway base URL**, **Bedrock base URL**, and **Vertex AI base URL** fields on the **Connection** page take an `https://` URL. They also accept `localhost`, `127.0.0.1`, or `[::1]` over `https://` or `http://`. A localhost address requires Claude Desktop 1.52386.0 or later on every device.

Use a localhost address only when you run a proxy or tunnel to your provider on every device, because Claude Desktop sends model requests to whatever program answers at that address.
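
The scheme and host rule can be sketched as a check on a URL before you enter it. This models only the rule stated here, and the console may apply other checks. The function name and example URLs are hypothetical.

```python
from urllib.parse import urlsplit

# urlsplit reports [::1] without its brackets.
LOCAL_HOSTS = {"localhost", "127.0.0.1", "::1"}


def follows_base_url_rule(url: str) -> bool:
    """Allow https:// for any host, and http:// only for localhost addresses."""
    parts = urlsplit(url)
    if not parts.hostname:
        return False
    if parts.scheme == "https":
        return True
    return parts.scheme == "http" and parts.hostname in LOCAL_HOSTS


print(follows_base_url_rule("https://gateway.example.com"))  # True
print(follows_base_url_rule("http://[::1]:8080"))            # True
print(follows_base_url_rule("http://gateway.example.com"))   # False
```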

## Manage your deployment

Follow the guide for your task:

* [Limit Claude Desktop to your organization](/docs/third-party/claude-desktop/admin-console-sign-in#limit-claude-desktop-to-your-organization), or [keep a device on its managed profile](/docs/third-party/claude-desktop/admin-console-sign-in#keep-a-device-on-its-managed-profile)
* Manage [blocked accounts](/docs/third-party/claude-desktop/admin-console-sign-in#block-other-accounts-in-claude-desktop) and [users in more than one organization](/docs/third-party/claude-desktop/admin-console-sign-in#users-in-more-than-one-claude-organization)
* [Migrate an existing fleet](/docs/third-party/claude-desktop/admin-console-migration#migrate-an-existing-fleet-to-the-admin-console), or [import a configuration file](/docs/third-party/claude-desktop/admin-console-migration#start-from-an-existing-configuration-file)
* Use the console on [devices with a managed profile](/docs/third-party/claude-desktop/admin-console-migration#devices-with-a-managed-profile)
* View [usage analytics](/docs/third-party/claude-desktop/admin-console-analytics#usage-analytics) and [audit administrator changes](/docs/third-party/claude-desktop/admin-console-analytics#audit-administrator-changes)
* Review the [telemetry defaults](/docs/third-party/claude-desktop/admin-console-data#telemetry-defaults) and the [configuration kept on devices](/docs/third-party/claude-desktop/admin-console-data#configuration-kept-on-devices)
* [Manage the configuration with the Admin API](/docs/third-party/claude-desktop/admin-console-api)
* Apply some of the same settings to [Claude Code in the terminal](/docs/third-party/claude-desktop/admin-console-claude-code) and [Claude for Microsoft 365](/docs/office-agents/admin-console)

### Configuration updates

The app picks up changes at launch. A running app also checks about every 10 minutes by default, and after the device wakes:

* **Some settings, such as the token limit and the banner**: these apply without a relaunch.
  * In Claude Desktop 20.10192.0 or later, so do turning Auto mode on or off, and turning on artifacts, Design, or Slides.
  * In Claude Desktop 20.12914.0 or later, a change to the model list, turning off Design or Slides, and adding a workspace folder that Claude can write in also apply without a relaunch. Removing a workspace folder or making it read-only starts to apply before the relaunch, and can interrupt running sessions.
  * In Claude Desktop 20.24353.0 or later, [more changes apply without a relaunch](/docs/third-party/claude-desktop/bootstrap#when-configuration-changes-take-effect), such as changes to your organization's instructions, to the allowed SSH hosts, and to many managed MCP servers. Some changes to the allowed and blocked plugin MCP servers start to apply before the relaunch.
  * If another change needs a relaunch, a feature that you turn on, a changed model list, and an added folder wait for that relaunch.
* **Other settings**: the user has 24 hours to relaunch. The app then requires a restart, and restarts itself after 2 minutes of inactivity. In Claude Desktop 20.12914.0 or later, this restart can wait up to six hours longer [for the user's unfinished work](/docs/third-party/claude-desktop/bootstrap#when-configuration-changes-take-effect). Other than the model list, connection and credential settings never change in a running session.

To change the 24 hours, set **Configuration relaunch window** on the **Telemetry & updates** page to a value from 0 to 336 hours. With 0, the app requires the restart as soon as it sees the change.
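
To estimate when a change that needs a relaunch takes hold, you can add up these intervals. This is a rough sketch, assuming that the window starts when the app sees the change and that the user is inactive when it ends. The function name and date are hypothetical.

```python
from datetime import datetime, timedelta


def restart_times(seen_at: datetime, window_hours: int = 24) -> tuple:
    """Return (restart required, earliest self-restart, self-restart if deferred)."""
    if not 0 <= window_hours <= 336:
        raise ValueError("window_hours must be from 0 to 336")
    required = seen_at + timedelta(hours=window_hours)  # Assumed start point.
    earliest = required + timedelta(minutes=2)  # After 2 minutes of inactivity.
    deferred = earliest + timedelta(hours=6)  # Full wait for unfinished work.
    return required, earliest, deferred


for moment in restart_times(datetime(2025, 1, 6, 9, 0)):
    print(moment)
# 2025-01-07 09:00:00
# 2025-01-07 09:02:00
# 2025-01-07 15:02:00
```

The app sees a change only at its next check, so also allow for the re-check interval, about 10 minutes by default.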

If a change affects where users' apps connect or sign in, or what can run on their devices, Owners receive an email alert that identifies the administrator who made the change. This includes adding, removing, or reordering permission policies.

### When the Claude sign-in expires

About once a month, a user's Claude sign-in expires, and the app asks them to sign in again at its next launch.

A running app keeps its current settings, and conversations continue. Until the user signs in again, the app doesn't download configuration changes or report usage analytics. Claude Desktop 2.42304.0 or later shows **Your sign-in has expired** or **Your session has expired**, with a **Sign in again** button.

### Remove users

A user leaves your configuration by choosing **Log out** from the account menu. To move every device off the console, see [Return a fleet to MDM](/docs/third-party/claude-desktop/admin-console-migration#return-a-fleet-to-mdm).

When you remove a user from the organization, Anthropic revokes their Claude Desktop sign-in to that organization. A running app isn't interrupted. At its next launch, the app can't download your configuration. The user returns to standard Claude Desktop with **Return to Claude.ai sign-in**, or with **Restart** on a **Restart required** prompt.

> [!NOTE]
>
> Removing a user doesn't end their access to your inference provider. To stop model requests from an app that is still running, also end their access at your provider or identity provider.

If a removed user's device blocks other accounts, it keeps doing so until the block [ends or someone removes it](/docs/third-party/claude-desktop/admin-console-sign-in#unblock-other-accounts-in-claude-desktop).

## Limitations

* The [Claude API](/docs/third-party/claude-desktop/claude-api) is not available as the inference provider with the admin console.
* [Claude Platform on AWS](/docs/third-party/claude-desktop/claude-platform-on-aws#configure-the-provider-in-the-enterprise-admin-console) and [Claude Models on Google Cloud (Anthropic managed)](/docs/third-party/claude-desktop/google-cloud-anthropic-managed#configure-the-provider-in-the-enterprise-admin-console) require Claude Desktop 19.9903.0 or later. Claude Code outside Claude Desktop doesn't use these two connections, and the Claude for Microsoft 365 add-in can't connect through them.
* If a device can't reach `api.anthropic.com` at launch, the app can't connect to your inference provider until it downloads the configuration. An app that is already running keeps working if the connection to Anthropic drops.
* Bootstrap keys and settings that only make sense on the device, such as disabling claude.ai sign-in, are not available in the console.
* The console can't hold [`modelCatalogEnabled`](/docs/third-party/claude-desktop/configuration#modelcatalogenabled), [`modelCatalogUrl`](/docs/third-party/claude-desktop/configuration#modelcatalogurl), [`deploymentDisplaySubtitle`](/docs/third-party/claude-desktop/configuration#deploymentdisplaysubtitle), or [`deploymentLogo`](/docs/third-party/claude-desktop/configuration#deploymentlogo). In Claude Desktop 20.10192.0 or later, an app managed from the console [fetches the model catalog](/docs/third-party/claude-desktop/telemetry#model-catalog) from Anthropic, and you can't turn the fetch off or use a mirror. Before Claude Desktop 20.10192.0, such an app never fetches the catalog.