# Admin console analytics and audit logs
Source: https://claude.com/docs/third-party/claude-desktop/admin-console-analytics

Turn on usage analytics to see each user's Claude Desktop sessions, tokens, and estimated cost, and keep an audit record of administrator changes.

In the [Enterprise Admin Console](/docs/third-party/claude-desktop/admin-console), you can see how much each user uses Claude Desktop and keep an [audit record of administrator changes](#audit-administrator-changes).

## Usage analytics

Usage analytics counts sessions and tokens in the Claude and Code tabs. It is off by default, and you can't turn it on if your organization is HIPAA-ready or has customer-managed encryption keys.

**1. Turn on reporting**

As an Owner or Primary Owner, go to **Organization settings > Desktop 3P > Telemetry & updates** and turn on the **Report desktop usage to this organization** switch. A running app starts reporting at its next configuration check (every 10 minutes by default).

**2. View usage**

Go to **Organization settings > Desktop 3P > Desktop usage**, or click **Analytics** in the user menu on claude.ai. Members with the Primary Owner, Owner, or Admin role can open the page, and so can members whose role from the **Admin roles** page includes the **Analytics** permission.
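
Turning on reporting and viewing usage have different requirements. This minimal sketch restates both rules so that you can compare them. The role and permission names come from this page, and the function and parameter names are hypothetical, not part of any Anthropic API.

```python
# Role and permission names come from this page.
SWITCH_ROLES = {"Primary Owner", "Owner"}
VIEWER_ROLES = {"Primary Owner", "Owner", "Admin"}


# Hypothetical helper: who can turn on the reporting switch.
def can_turn_on_reporting(
    role: str, hipaa_ready: bool, customer_managed_keys: bool
) -> bool:
    # Either organization setting rules out usage analytics for every role.
    if hipaa_ready or customer_managed_keys:
        return False
    return role in SWITCH_ROLES


# Hypothetical helper: who can open the Desktop usage page.
def can_view_usage(role: str, permissions: frozenset = frozenset()) -> bool:
    # `permissions` stands for the permissions of a role from the Admin roles page.
    return role in VIEWER_ROLES or "Analytics" in permissions


print(can_turn_on_reporting("Admin", False, False))  # False
print(can_view_usage("Admin"))  # True
```

An Admin, for example, can read the counts but needs an Owner or Primary Owner to turn reporting on.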

### Read the Desktop usage page

Choose a period at the top of the page. The **Team** table has a row for each member who reported usage or [downloaded your settings in Claude Code](#claude-code-settings-downloads) in that period. Each row shows the member's name, email, sessions, tokens, last active day, and last settings download.

* **Tokens**: totals leave out cached tokens. Your provider also bills cached tokens, so the totals can be lower than the token counts on your bill.
* **Cost**: when the period's reports include cost estimates, switch the page from **Tokens** to **Cost** to see estimated cost in US dollars. If you click a member's row to show only that member's usage, the page doesn't show cost.
* **CSV file**: click **Export** to download the input, output, and cached token counts, plus any estimated cost, for each member who matches the table's search
* **Accuracy**: the counts are approximate. For example, an app that stops unexpectedly can lose its last few minutes of counts.
* **Dates**: days are in UTC, except the times of Claude Code settings downloads, which are in your browser's time zone
* **Code tab**: the page labels it **Claude Code**

### What a usage report contains

The app sends the counts to Anthropic every few minutes during use and when it quits. Anthropic stores the counts for your organization and ties each report to the user's Claude account.

Each report contains only the following:

| Data | Example |
| - | - |
| A session count: one for each conversation in the Claude or Code tab | `1` |
| Token counts for each conversation and model: input, output, cache read, and cache write | `1300` input tokens |
| An estimated cost in US dollars for each conversation and model. The app calculates the estimate on the device, at Anthropic list prices or at the rates you set under **Models** on the **Connection** page, and labels which it used (`list` or `managed`). A model ID that the app can't match to a Claude model (such as a gateway alias) has no estimate unless you [set a rate](/docs/third-party/claude-desktop/configuration#inferencemodelpricing) for that exact ID | `0.0133`, `list` |
| The tab the activity happened in | `cowork` |
| The model identifier, exactly as your provider or configuration identifies the model. For Amazon Bedrock, the identifier can be an inference profile ARN, which includes your AWS region and account ID. Claude Desktop 1.52386.0 and later mask the account ID before sending. For Google Cloud, the identifier can be a resource path that includes your project ID | `claude-sonnet-5` |
| The date and time of the counted activity | `2026-08-27T21:00:01Z` |
| A random identifier for the conversation | `local_c34fa9b2-…` |
| A random identifier for the app installation. Crash reports and product analytics carry the same identifier | `49819623-…` |
| The app version, the operating system type and version, the processor architecture, and a fixed product label | `1.49585.0`, `darwin`, `24.6.0`, `arm64`, `claude-desktop` |
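
The cost row has three outcomes: a `list` estimate, a `managed` estimate, or no estimate. This sketch shows one way those outcomes could arise, and it isn't the app's implementation. Its rates are per million tokens, like Anthropic's list prices, and a rate you set applies to that exact model ID. The model IDs, rates, and function name are hypothetical.

```python
from decimal import Decimal

TOKEN_KINDS = ("input", "output", "cache_read", "cache_write")

# Placeholder rates in US dollars per million tokens.
EXAMPLE_RATES = {
    "input": Decimal("2"),
    "output": Decimal("10"),
    "cache_read": Decimal("0.2"),
    "cache_write": Decimal("2.5"),
}


def estimate_cost(model_id, tokens, managed_rates, list_rates):
    """Return (cost, label), or None when no rate matches the model ID."""
    # A rate set for this exact ID gives a managed estimate.
    if model_id in managed_rates:
        rates, label = managed_rates[model_id], "managed"
    elif model_id in list_rates:
        rates, label = list_rates[model_id], "list"
    else:
        return None  # for example, a gateway alias with no rate set
    total = sum(Decimal(tokens.get(kind, 0)) * rates[kind] for kind in TOKEN_KINDS)
    return total / 1_000_000, label


usage = {"input": 1300, "output": 400, "cache_read": 9000}
list_rates = {"example-model": EXAMPLE_RATES}

print(estimate_cost("example-model", usage, {}, list_rates))
print(estimate_cost("my-alias", usage, {}, list_rates))  # None
print(estimate_cost("my-alias", usage, {"my-alias": EXAMPLE_RATES}, list_rates))
```

With the placeholder rates, the example usage comes to (1300 × 2 + 400 × 10 + 9000 × 0.2) / 1,000,000 = 0.0084 US dollars.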

The reports never contain prompts, responses, file names or contents, tool names, tool inputs or outputs, folder or project names, connector names, or host names.
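
The model identifier can include details about your cloud account, so you might want to check your identifiers before you turn on reporting. This minimal sketch lists the details that an identifier includes. It assumes the standard colon-separated ARN layout and a Google Cloud path with a `projects/PROJECT_ID` segment. The function name and sample identifiers are hypothetical.

```python
def cloud_details(model_id: str) -> dict:
    """Hypothetical helper: list the cloud account details in a model identifier."""
    if model_id.startswith("arn:"):
        # ARN layout: arn:partition:service:region:account-id:resource.
        # Split at most five times because the resource can contain colons.
        _, _, _, region, account_id, _ = model_id.split(":", 5)
        return {"aws_region": region, "aws_account_id": account_id}
    segments = model_id.split("/")
    # Assumption: the project ID is the segment after "projects".
    if "projects" in segments[:-1]:
        return {"gcp_project_id": segments[segments.index("projects") + 1]}
    return {}


# Made-up identifiers for illustration.
BEDROCK_ID = "arn:aws:bedrock:us-east-1:111122223333:inference-profile/example:0"
GCP_ID = "projects/example-project/locations/us-east5/models/example"

print(cloud_details(BEDROCK_ID))
print(cloud_details(GCP_ID))  # {'gcp_project_id': 'example-project'}
print(cloud_details("claude-sonnet-5"))  # {}
```

The sketch reads the identifier as you configured it, before any masking of the AWS account ID that the app applies.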

### Claude Code settings downloads

Usage analytics also shows, for each member, whether Claude Code outside Claude Desktop has downloaded your organization's settings. Claude Code in a terminal, an IDE, or a script downloads your settings at sign-in, at each start, and every hour while a session is open. While the **Report desktop usage to this organization** switch is on, Anthropic records these downloads for members whom you [allow to sign in from Claude Code](/docs/third-party/claude-desktop/admin-console-claude-code#turn-on-sign-in-from-claude-code).

* **What each record contains**: the member's Claude account ID, your organization's ID and inference provider, the time, the Claude Code version, and fixed labels such as the product name and the plan type. A record doesn't identify the computer.
* **Where the records appear**: members who can open the **Desktop usage** page see the records in the **Claude Code in terminals and IDEs** column of the **Team** table and in the table's CSV file. The session and token counts on the **Desktop usage** page don't include Claude Code outside Claude Desktop.
* **What a download shows**: only that Claude Code received your settings, not that the settings apply on the member's computer or that a hook ran. To check your settings and hooks, see [Check that your settings apply](/docs/third-party/claude-desktop/admin-console-claude-code#check-that-your-settings-apply).
* **How long Anthropic keeps a record**: 365 days
* **How to stop and delete the records**: see [Stop reporting and delete usage data](#stop-reporting-and-delete-usage-data)
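
One possible use of these records is to find members whose Claude Code hasn't downloaded your settings recently. This sketch assumes that you have already parsed each member's last download into a time-zone-aware `datetime`. The function name, the seven-day threshold, and the sample data are hypothetical.

```python
from datetime import datetime, timedelta, timezone


def stale_downloads(last_download: dict, now: datetime, max_age: timedelta) -> list:
    """Return members with no recorded download, or one older than max_age."""
    # Aware datetimes compare correctly even when their time zones differ.
    return sorted(
        member
        for member, when in last_download.items()
        if when is None or now - when > max_age
    )


# Made-up data. The fixed offset stands in for your browser's time zone.
browser_zone = timezone(timedelta(hours=-7))
now = datetime(2026, 8, 27, 21, 0, tzinfo=timezone.utc)
last_download = {
    "a@example.com": datetime(2026, 8, 27, 13, 30, tzinfo=browser_zone),
    "b@example.com": datetime(2026, 8, 10, 9, 0, tzinfo=browser_zone),
    "c@example.com": None,  # no download recorded
}

# The seven-day threshold is an assumption; choose one that fits your team.
print(stale_downloads(last_download, now, timedelta(days=7)))
# ['b@example.com', 'c@example.com']
```

An old or missing download can simply mean that the member hasn't started Claude Code lately, so treat the result as a list to follow up on.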

### Stop reporting and delete usage data

Go to **Organization settings > Desktop 3P > Telemetry & updates**:

* **To stop reporting**: turn off the **Report desktop usage to this organization** switch. Users' apps stop reporting at their next configuration check and discard any counts they haven't sent, and Anthropic stops recording Claude Code settings downloads. Turning the switch off hides the counts on the **Desktop usage** page, but doesn't delete counts or records that Anthropic has already stored.
* **To delete stored counts and download records**: click **Delete** next to **Stored usage data**, and then click **Delete usage data**. Anthropic keeps a record of the request, with your organization's ID, the administrator's account ID, and the time.

If you remove a user from the organization, the **Desktop usage** page still includes the user's counts in your totals but shows them without a name or email.
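
Stopping and deleting are separate actions that affect different data. This simplified model illustrates the difference and doesn't describe how Anthropic stores the data. All class, field, and method names are hypothetical, and the model assumes that apps stop immediately instead of at their next configuration check.

```python
from dataclasses import dataclass, field


@dataclass
class UsageModel:
    """Hypothetical model of the two actions, for illustration only."""

    reporting: bool = True
    unsent: list = field(default_factory=list)  # counts still on users' devices
    stored: list = field(default_factory=list)  # counts Anthropic already has
    deletion_requests: list = field(default_factory=list)

    def stop_reporting(self) -> None:
        # Simplification: real apps stop at their next configuration check.
        self.reporting = False
        self.unsent.clear()  # unsent counts are discarded; stored counts remain

    def delete_stored(self, admin_account_id: str) -> None:
        self.stored.clear()
        self.deletion_requests.append(admin_account_id)  # the request is recorded

    def visible_counts(self) -> list:
        # Turning the switch off hides stored counts without deleting them.
        return list(self.stored) if self.reporting else []


model = UsageModel(unsent=[120], stored=[1300, 400])
model.stop_reporting()
print(model.visible_counts(), model.stored)  # [] [1300, 400]
model.delete_stored("example-admin-id")
print(model.stored)  # []
```

An empty **Desktop usage** page therefore doesn't show that the stored data is gone. The delete action removes it.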

## Audit administrator changes

The Compliance API's [Activity Feed](https://platform.claude.com/docs/en/manage-claude/compliance-activity-feed) keeps an audit record of activity such as Claude sign-ins, member role changes, and saves of the Claude Desktop configuration and permission policies. Turning on the **Compliance API** switch starts recording in every organization under the same parent organization, so first check [what it captures](https://platform.claude.com/docs/en/manage-claude/compliance-faq#data-coverage-and-retention) in your other organizations.

1. As the Primary Owner, switch to your deployment's organization and go to [**Organization settings > API**](https://claude.ai/admin-settings/api-access).
2. Turn on the **Compliance API** switch.
3. [Create a key](https://platform.claude.com/docs/en/manage-claude/compliance-api-access) with the `read:compliance_activities` scope.
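
After you complete these steps, you can use the key to read the feed. This minimal sketch makes one request. The `COMPLIANCE_API_KEY` variable name is hypothetical. For the request details, see the Activity Feed documentation.

```python
import json
import os
import urllib.request

ACTIVITIES_URL = "https://api.anthropic.com/v1/compliance/activities"


def build_request(api_key: str) -> urllib.request.Request:
    # Use a key with the read:compliance_activities scope.
    return urllib.request.Request(
        ACTIVITIES_URL,
        headers={
            "Authorization": f"Bearer {api_key}",
            "anthropic-version": "2026-10-21",
        },
        method="GET",
    )


def fetch_activities(api_key: str):
    # The response body is JSON. This sketch doesn't handle pagination.
    with urllib.request.urlopen(build_request(api_key), timeout=30) as response:
        return json.load(response)


# Hypothetical variable name; reading it keeps the key out of source code.
key = os.environ.get("COMPLIANCE_API_KEY")
if key:
    print(json.dumps(fetch_activities(key), indent=2))
```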

### Export audit logs

A member with the Owner or Primary Owner role can export your organization's audit logs as a zipped CSV file of events, such as invitations, role changes, and group changes. You don't need to turn on the [**Compliance API**](#audit-administrator-changes) switch or create an API key.

1. Go to **Organization settings > Desktop 3P > Telemetry & updates** and click **Export logs** under **Compliance**.
2. Choose dates within the past 180 days, then click **Export**. You receive an email with a download link that expires after 24 hours.

> [!NOTE]
>
> The file leaves out some administrator changes, such as new API keys and saves of the Claude Desktop configuration and permission policies. The [Activity Feed](#audit-administrator-changes) records these changes, starting when the Primary Owner turns on the **Compliance API** switch.