# Manage the configuration with the Admin API
Source: https://claude.com/docs/third-party/claude-desktop/admin-console-api

Read and replace your Enterprise Admin Console configuration as one JSON document, so you can keep it in version control and apply it from a pipeline.

The Admin API exposes the same configuration that you edit in the [Enterprise Admin Console](/docs/third-party/claude-desktop/admin-console).

## Create an Admin API key

1. As the Primary Owner, sign in at [claude.ai](https://claude.ai) and switch to your Claude Desktop deployment's organization.
2. Go to **Organization settings > API** and click **Create key**.
3. Name the key. Select the `read:desktop_config` scope to read the configuration and `write:desktop_config` to replace it. If the scopes are missing, check that you are in the right organization.
4. Copy the key, because you can't view it again.

The examples run in your terminal, use `curl` and `jq`, and read the key from the `ANTHROPIC_ADMIN_KEY` environment variable. They pass `--fail-with-body`, which needs curl 7.76 or later. With an older curl, use `--fail`, which discards the response body and the error message in it.
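
If your pipeline runs on machines with different curl versions, you can choose the flag at run time. This is a minimal sketch: `fail_flag` is a hypothetical helper, and it assumes a version string in `major.minor.patch` form.

```bash theme={null}
# Hypothetical helper: print the failure flag that suits a curl version.
# Assumes a version string such as 7.81.0.
fail_flag() {
  major=${1%%.*}
  rest=${1#*.}
  minor=${rest%%.*}
  if [ "$major" -gt 7 ] || { [ "$major" -eq 7 ] && [ "$minor" -ge 76 ]; }; then
    echo "--fail-with-body"
  else
    echo "--fail"
  fi
}
```

The version number is the second word of the first line of `curl --version`, so you could call it as `fail_flag "$(curl --version | awk 'NR == 1 {print $2}')"`.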

## Read the configuration

Save the configuration to `desktop-config.json`:

```bash theme={null}
curl -sS --fail-with-body https://api.anthropic.com/v1/organizations/desktop_config \
  -H "x-api-key: $ANTHROPIC_ADMIN_KEY" \
  -H "anthropic-version: 2023-06-01" \
  -o desktop-config.json.tmp \
  && mv desktop-config.json.tmp desktop-config.json
```

If the server returns an error, `mv` doesn't run, so your saved copy is kept and the error message is in `desktop-config.json.tmp`.

The response has these fields:

| Field | Contents |
| - | - |
| `config` | The organization-wide configuration, in the nested [v2 bootstrap format](/docs/third-party/claude-desktop/bootstrap#response-schema). [Header values](#stored-header-values) appear as a placeholder. |
| `status` | `active` or [`disabled`](#disable-the-configuration) |
| `group_settings` | An object whose `entries` list holds the [per-group permission policies](/docs/third-party/claude-desktop/admin-console#per-group-permission-policies) in rank order, highest first, each with a `group_id` and its `config`. A `group_id` that matches no group is accepted and applies to nobody until a group with that ID exists. |
| `adds`, in an entry of `group_settings` | Optional. By default, a `plugins.marketplaces` list in the entry's `config` replaces the organization-wide list for the group. To give the group the marketplaces from both lists, set `adds` to `["plugins.marketplaces"]`. |
| `version` | An integer that increases with every change. |
| `checksum` | A digest of `config` and `group_settings` as returned. It leaves out `status`, so compare `version` to detect changes. |
| `updated_at` | The time of the last change. |
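
To detect a change between two reads, such as the copy in version control and a fresh one, compare their `version` fields. This is a minimal sketch: `config_changed` is a hypothetical helper, and its exit codes are an arbitrary choice.

```bash theme={null}
# Hypothetical helper: compare the version field of two saved reads.
# Returns 0 if the versions differ, 1 if they match, 2 if either is missing.
config_changed() {
  old=$(jq -er '.version' "$1") || return 2
  new=$(jq -er '.version' "$2") || return 2
  [ "$old" != "$new" ]
}
```

For example, with `latest.json` as a hypothetical name for the fresh read: `config_changed desktop-config.json latest.json && echo "Configuration changed"`.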

## Replace the configuration

A write replaces the whole document and accepts only these fields:

* **`config`, `status`, and `group_settings`**: send all three in full, including the parts you aren't changing.
* **`expected_version`**: optional. Send the `version` you read, or `0` if nothing is saved yet. The write fails with `409` if anyone changed the configuration after you read it. Without this field, the last writer wins.

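Sending `version`, `checksum`, or `updated_at` returns `400`, so the following `jq` command drops them and copies `version` into `expected_version`. It exits with an error if the saved file has no `version`: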

```bash theme={null}
jq -e 'select(.version != null) | {config, status, group_settings, expected_version: .version}' \
  desktop-config.json > update.json
# Edit update.json, then:
curl -sS --fail-with-body -X POST https://api.anthropic.com/v1/organizations/desktop_config \
  -H "x-api-key: $ANTHROPIC_ADMIN_KEY" \
  -H "anthropic-version: 2023-06-01" \
  -H "content-type: application/json" \
  -d @update.json
```

A successful write returns the stored document. Sending `update.json` unedited doesn't create a new version.
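
When nothing is saved yet, a read returns `404`, so there is no document to start from. A first write could be built as in this sketch. `first_write_body` is a hypothetical helper, its first argument is a file you write yourself in the v2 bootstrap format, and its second is a file that holds the `entries` list of per-group permission policies, each with a `group_id` and its `config`.

```bash theme={null}
# Hypothetical helper: wrap a hand-written config file and entries list in a first-write body.
first_write_body() {
  jq --slurpfile entries "$2" '{config: ., status: "active", group_settings: {entries: $entries[0]}, expected_version: 0}' "$1"
}
```

For example, `first_write_body config.json entries.json > update.json`, where `config.json` and `entries.json` are hypothetical file names. With `expected_version` set to `0`, the write fails with `409` if someone saves a configuration first.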

A write goes through the same server checks as a save in the admin console, but the console runs additional checks before it saves. A write can therefore store a connection that users' apps can't use. Put every setting your provider requires in `config`, including [how users authenticate](/docs/third-party/claude-desktop/admin-console#choose-how-users-authenticate-to-your-provider).
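
A pipeline can add its own check before it writes. This sketch only confirms that the settings you name are present; it doesn't reproduce the console's checks. `require_settings` is a hypothetical helper, and it assumes the setting names contain no dots other than the path separators.

```bash theme={null}
# Hypothetical helper: report settings under config that are missing or null.
# Assumes each setting is a dot-separated path, such as inference.baseUrl.
require_settings() {
  file=$1
  shift
  missing=0
  for setting in "$@"; do
    if ! jq -e --arg s "$setting" \
      '.config | getpath($s | split(".")) != null' "$file" > /dev/null; then
      echo "missing: config.$setting" >&2
      missing=1
    fi
  done
  return "$missing"
}
```

For example, `require_settings update.json inference.baseUrl` fails when `config.inference.baseUrl` isn't set. Which settings to list depends on your provider.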

Users' apps [pick up the change](/docs/third-party/claude-desktop/admin-console#configuration-updates) the same way they pick up a change saved in the console. Owners receive an email alert when a write changes the `status`, where users' apps connect or sign in, or what can run on their devices. The alert names the key by its ID (`apikey_…`).
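
You can also script the edit to `update.json`. This sketch sets `adds` on one group's entry so that the group gets the marketplaces from both lists. `add_marketplaces` is a hypothetical helper, and it assumes `group_id` is a string.

```bash theme={null}
# Hypothetical helper: print the document with adds set on one group's entry.
# Assumes group_id is a string. Fails if no entry has that group_id.
add_marketplaces() {
  jq --arg id "$2" '
    if any(.group_settings.entries[]; .group_id == $id) then
      (.group_settings.entries[] | select(.group_id == $id) | .adds)
        = ["plugins.marketplaces"]
    else
      error("no entry for group " + $id)
    end' "$1"
}
```

Write to a temporary file so that a failure leaves the original intact, for example `add_marketplaces update.json "$GROUP_ID" > update.tmp && mv update.tmp update.json`, where `GROUP_ID` is a hypothetical variable holding the group's ID.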

### Stored header values

Header values you save are never returned. In every `headers` or `customHeaders` map, each stored value reads as the placeholder `[stored on server - enter a new value to replace]`. Sending the placeholder back keeps the stored value.

Send the actual value in these cases, or the write fails with `400`:

* Nothing is stored under that header name yet (a first write, or a renamed header or server)
* The same write changes where those headers are sent, for example with a new `baseUrl`
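
Before a write like these, you can list the headers that still hold the placeholder and fill in their values. This is a minimal sketch: both helpers and the `HEADER_VALUE` environment variable are hypothetical.

```bash theme={null}
# Hypothetical helper: print the path of every placeholder as a JSON array.
list_stored_headers() {
  jq -c --arg ph '[stored on server - enter a new value to replace]' \
    'paths(. == $ph)' "$1"
}

# Hypothetical helper: print the document with the value at path $2 replaced.
# The value comes from the hypothetical HEADER_VALUE environment variable,
# which keeps it out of jq's command-line arguments.
set_header_value() {
  jq --argjson p "$2" \
    'setpath($p; env.HEADER_VALUE // error("HEADER_VALUE is not set"))' "$1"
}
```

Pass a path printed by `list_stored_headers` as the second argument to `set_header_value`. Its output contains the actual header value, so keep that file out of version control.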

### Disable the configuration

> [!WARNING]
>
> Setting `status` to `disabled` stops serving the configuration to users' apps, as if none had been saved. A running app isn't interrupted. At its next launch it shows a **Restart required** prompt whose **Restart** button returns the device to standard Claude Desktop, signed out. New sign-ins also stay in standard Claude Desktop.

To serve the configuration again, send a write with `status` set to `active`, or go to **Organization settings > Desktop 3P > Connection** and click **Turn on** in the banner. Users who clicked **Restart** must then [sign in again](/docs/third-party/claude-desktop/admin-console#user-sign-in-steps).
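
Changing only `status` still takes a full write. This sketch builds that body from a fresh read and leaves `config` and `group_settings` unchanged. `status_update` is a hypothetical helper.

```bash theme={null}
# Hypothetical helper: print a write body that changes only status.
status_update() {
  case "$2" in
    active|disabled) ;;
    *) echo "status must be active or disabled" >&2; return 2 ;;
  esac
  jq -e --arg s "$2" \
    'select(.version != null)
     | {config, status: $s, group_settings, expected_version: .version}' "$1"
}
```

For example, run `status_update desktop-config.json active > update.json`, then send `update.json` as described under [Replace the configuration](#replace-the-configuration).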

## Admin API errors

| Status | Meaning |
| - | - |
| `400` | The server refused the document. The message names the field and the rule, for example `config.inference.baseUrl: must not embed credentials in the URL`. Nothing is stored. |
| `401` | The key in `x-api-key` is unknown, deleted, disabled, or expired. |
| `403` | The key lacks the scope the request needs, or isn't an organization-level key. For a missing scope, the message lists the scopes the key has and the one required. |
| `404` | The key was created in an organization other than your Claude Desktop deployment's, the `x-api-key` header is missing or its key is malformed, or (on a read) no configuration has been saved yet. |
| `409` | `expected_version` is not the current version. Read the configuration again and reapply your change. |
| `429` | Admin API requests share a per-organization limit of 100 requests per minute, as described under [Rate limits](https://platform.claude.com/docs/en/manage-claude/user-management#rate-limits). Retry after the number of seconds in the `retry-after` header. |
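
A pipeline could handle these statuses as in this sketch. `post_config` is a hypothetical helper; the file names, exit codes, three-attempt limit, and 60-second fallback delay are assumptions.

```bash theme={null}
# Hypothetical helper: send a write body and retry only on 429.
# Assumptions: three attempts, and a 60-second wait if retry-after is absent.
post_config() {
  attempt=1
  while [ "$attempt" -le 3 ]; do
    code=$(curl -sS -X POST https://api.anthropic.com/v1/organizations/desktop_config \
      -H "x-api-key: $ANTHROPIC_ADMIN_KEY" \
      -H "anthropic-version: 2023-06-01" \
      -H "content-type: application/json" \
      -d @"$1" -D headers.txt -o response.json -w '%{http_code}') || return 1
    case "$code" in
      2??) return 0 ;;
      409)
        echo "Configuration changed: read it again and reapply your change" >&2
        return 3 ;;
      429)
        # Adding 0 converts the value to a number and drops the trailing CR.
        delay=$(awk 'tolower($1) == "retry-after:" {print $2 + 0}' headers.txt)
        if [ "$attempt" -lt 3 ]; then sleep "${delay:-60}"; fi ;;
      *)
        cat response.json >&2
        return 1 ;;
    esac
    attempt=$((attempt + 1))
  done
  echo "Still rate limited after 3 attempts" >&2
  return 1
}
```

After `post_config update.json` succeeds, `response.json` holds the stored document. The helper doesn't retry a `409`, because the same body would fail again until it carries the current version.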