# Manage Claude Code in the terminal from the Enterprise Admin Console
Source: https://claude.com/docs/third-party/claude-desktop/admin-console-claude-code

Stop deploying managed-settings.json. Apply Enterprise Admin Console settings to Claude Code in the terminal and in VS Code when developers sign in.

The [Enterprise Admin Console](/docs/third-party/claude-desktop/admin-console) can administer settings for Claude Code in the terminal and in VS Code. Each developer signs in to your organization from Claude Code, and Claude Code applies your settings as managed settings and sends model requests to the provider on your **Connection** page.

With the console, you can stop deploying `managed-settings.json`. You move most of its settings into the console and remove the file from developers' computers. Developers then get your settings when they sign in.

## Setup steps

Check the [requirements](#before-you-start), then follow these steps in order:

1. [Review the settings you already saved](#review-the-settings-you-already-saved).
2. [Prepare your connection](#prepare-your-connection) to your provider or gateway.
3. If developers' computers have Claude Code managed settings, [move them into the console](#move-your-managed-settings-into-the-console).
4. [Turn on sign-in from Claude Code](#turn-on-sign-in-from-claude-code), for a pilot group first if you can. If you can't limit sign-in to a group, choose a few developers as your pilot.
5. If developers' computers have Claude Code managed settings, [remove them](#remove-the-managed-settings-from-the-computers) from the pilot developers' computers. If you need to keep some, [keep managed settings beside the console](/docs/third-party/claude-desktop/admin-console-claude-code-reference#keep-managed-settings-beside-the-console) instead.
6. On the same day, [send the pilot developers the sign-in instructions](#send-developers-the-sign-in-instructions).
7. [Check that your settings apply](#check-that-your-settings-apply). Then turn on sign-in for everyone else, repeat step 5 on their computers, and send them the instructions.
8. Optionally, [require the sign-in with a small managed settings file](#require-the-sign-in-with-managed-settings).

## How console settings reach Claude Code

While a developer is signed in to your organization from Claude Code, Claude Code does the following on the developer's computer:

* It sends its model requests to your connection, which is the provider or gateway on your **Connection** page
* It follows your console settings, and the developer's own settings files can't override them

Signing in is each developer's choice. If a developer doesn't sign in, or signs in with other credentials, your settings aren't applied in the terminal or in VS Code. The console can't require the sign-in. A small managed settings file on the developer's computer can, but that file also stops Claude Desktop from working on that computer. See [Require the sign-in with managed settings](#require-the-sign-in-with-managed-settings).

While a terminal uses your connection, model requests and their content go from the developer's terminal to your provider or gateway, or to your provider's base URL if you set one. If you set an OpenTelemetry collector, the terminal also sends it telemetry, with the content that you selected. Claude Code contacts Anthropic for the sign-in, for your settings, and for a few other things, such as its own telemetry. For details, see [Where data goes](/docs/third-party/claude-desktop/admin-console-claude-code-reference#where-data-goes).

## Which settings take priority

Claude Code can get settings from three places, listed here from lowest to highest priority:

1. **The developer's own settings files.**
2. **Your console settings.** They arrive when the developer signs in to your organization.
3. **The computer's managed settings.** These are Claude Code settings that you deploy to the developer's computer: a `managed-settings.json` file, an MDM profile on macOS, or a registry policy on Windows. The configuration profile that you deploy for Claude Desktop doesn't count. A registry policy under `HKCU` doesn't count either. A sign-in replaces that policy's settings, except its retention period (`cleanupPeriodDays`).

Each developer's computer has one of the following:

* **No Claude Code managed settings**: a developer signs in, and your settings apply
* **Claude Code managed settings**: Claude Code in the terminal and in VS Code ignores your console completely. Even one setting counts, such as a proxy variable.
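
As a minimal sketch of how little it takes, a deployed `managed-settings.json` like this one would be enough for Claude Code in the terminal and in VS Code to ignore your console. The proxy address is a hypothetical placeholder.

```json
{
  "env": {
    "HTTPS_PROXY": "http://proxy.example.com:8080"
  }
}
```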

To make a computer with managed settings follow your console, do one of these:

* **Remove its Claude Code managed settings**: first [move the settings into the console](#move-your-managed-settings-into-the-console), and then [remove all of them](#remove-the-managed-settings-from-the-computers). After that, you deploy no Claude Code settings to the computer.
* **Keep them, and name your organization in them**: do this if you need a setting that the console can't set, or if you want to require the sign-in. See [Keep managed settings beside the console](/docs/third-party/claude-desktop/admin-console-claude-code-reference#keep-managed-settings-beside-the-console), which also covers [computers that need an API key](/docs/third-party/claude-desktop/admin-console-claude-code-reference#name-your-organization-on-computers-that-need-an-api-key).

## Before you start

Ensure that:

* You're an Owner or Primary Owner of the organization
* You saved the **Connection** page under **Organization settings > Desktop 3P**, with a provider other than Claude Platform on AWS or Claude Models on Google Cloud (Anthropic managed)
* Your developers are members of your organization, as your Claude Desktop users are
* Your developers have Claude Code 2.1.336 or later, and the same version of the VS Code extension. Earlier versions ignore the console or follow only part of it. In-app Google, Workforce Identity, and Entra ID sign-ins need later versions, so [prepare in-app sign-in](#prepare-in-app-sign-in-to-your-cloud-provider) before developers update.
* Developers on Claude Code's [`stable` release channel](https://code.claude.com/docs/en/setup#configure-release-channel) switch to `latest`, unless `stable` has reached the version that you need. `stable` is about a week behind `latest`. Homebrew's `claude-code` cask and the apt, dnf, and apk install commands in Claude Code's docs use `stable`.
* If you use a **Helper script** on the **Connection** page or an **OTLP headers helper script** on the **Telemetry & updates** page, you [installed it for Claude Code in the terminal](/docs/third-party/claude-desktop/credential-helper#install-the-helper-for-claude-code-in-the-terminal). A script that works in Claude Desktop can fail in the terminal.
* The developer's terminal can reach `api.anthropic.com`, `platform.claude.com`, and your OpenTelemetry collector, if you set one
* The developer's browser can reach `claude.com`, `claude.ai`, `assets-proxy.anthropic.com`, `platform.claude.com`, `captcha.claudeusercontent.com`, `hcaptcha.com`, `*.hcaptcha.com`, and `challenges.cloudflare.com`. If your organization uses single sign-on, the browser also needs to reach `api.workos.com`, `auth.workos.com`, and `sso.claude.com`.
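
To move from `stable` to `latest`, a developer could add something like this to their own settings file. This sketch assumes that the `autoUpdatesChannel` setting selects the release channel for their install, so confirm it against the release channel page linked in the list above.

```json
{
  "autoUpdatesChannel": "latest"
}
```

Installs from Homebrew, apt, dnf, or apk are updated by the package manager, so this setting alone may not change their channel.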

## Review the settings you already saved

Claude Code follows some of the fields on the **Desktop 3P** pages. The values that you saved for Claude Desktop also apply in the terminal. Go to **Organization settings > Desktop 3P**, and check that each value also works for developers.

These fields can change what developers can do, or what you collect from them:

* **OTLP endpoint**, on the **Telemetry & updates** page: if you filled this in, terminals also send OpenTelemetry data to your collector. This includes what you selected under **Content capture**, such as prompts and responses. A different collector that the computer's managed settings name [stops getting that data](/docs/third-party/claude-desktop/admin-console-claude-code-reference#managed-settings-beside-the-console). Claude Code doesn't ask developers first, so [tell them](#send-developers-the-sign-in-instructions). To exclude terminals, add `"env": {"CLAUDE_CODE_ENABLE_TELEMETRY": "0"}` to your [JSON on the **Claude Code** page](#add-claude-code-settings-as-json). This also stops export to a collector that the computer's managed settings name.
* **Allowed egress hosts**, on the **Capabilities** page: if you filled this in, Claude's shell commands run in a sandbox on macOS, Linux, and WSL2. A command that needs a host outside your list, such as a package install, fails. A list that has a `*` entry, or only the entries **Package managers** and **Public web pages (web fetch)**, has no effect in the terminal.
* **Built-in tool policy**, on the **Capabilities** page: if you set an entry to `ask`, Claude Code asks the developer before each call that matches it. In a script that runs `claude -p`, nobody can answer, so Claude Code refuses the call.
* **Allowed plugin MCP servers**, on the **Connectors** page: if you filled this in, Claude Code ignores the MCP servers that developers or their projects set up themselves
* **Allow local MCP servers**, on the **Connectors** page: if this is off, Claude Code 2.1.335 or later doesn't start the local (stdio) MCP servers that developers, projects, and plugins add. Those servers disappear from `/mcp` in Claude Code, so tell developers. A hook that checks tool calls through one of those servers stops checking the calls. The switch doesn't cover servers at a URL, including a `localhost` address. To keep a local server running, or to stop local servers on earlier versions, see [Keep a local MCP server running](/docs/third-party/claude-desktop/admin-console-claude-code-reference#keep-a-local-mcp-server-running).
* **Block nonessential telemetry**, on the **Telemetry & updates** page: if this is on, Claude Code turns off its automatic updates
* **Model list**, on the **Connection** page: developers can pick only the models on your list
* **Credential kind**, on the **Connection** page: if Claude Desktop signs users in to Google Cloud or Microsoft Foundry, Claude Code requires the same sign-in in place of the developer's own cloud credentials, depending on the Claude Code version and your sign-in flow. See [Prepare in-app sign-in to your cloud provider](#prepare-in-app-sign-in-to-your-cloud-provider).
* **Bedrock base URL**, or the same field for another cloud provider, on the **Connection** page: if you filled this in, Claude Code sends model requests to that address. Whoever runs that address receives developers' prompts and the token or signature that authorizes each request. See [Check the base URL of a cloud provider](#check-the-base-url-of-a-cloud-provider).
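
The **OTLP endpoint** exclusion in the list above can be sketched as a complete JSON object for the **Claude Code** page. This assumes that the JSON has no other settings yet.

```json
{
  "env": {
    "CLAUDE_CODE_ENABLE_TELEMETRY": "0"
  }
}
```

If your JSON already has an `env` object, add the variable to that object instead of adding a second `env` key.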

For the full list of fields that Claude Code follows, see [Console settings that Claude Code follows](/docs/third-party/claude-desktop/admin-console-claude-code-reference#console-settings-that-claude-code-follows).

### Add Claude Code settings as JSON

The **Claude Code** page takes JSON in the same format as `managed-settings.json`. Use it for restrictions that have no console field, such as deny rules or a list of blocked models.

Go to **Organization settings > Products > Claude Code**, enter the settings as a JSON object, and click **Save changes**. This example denies reads of the `secrets` folder in the current directory, blocks one model, and turns off workflows:

```json
{
  "permissions": {
    "deny": ["Read(./secrets/**)"]
  },
  "deniedModels": ["claude-opus-4-6"],
  "disableWorkflows": true
}
```

Unlike `managed-settings.json`, the JSON takes only [a fixed list of settings](/docs/third-party/claude-desktop/admin-console-claude-code-reference#settings-that-claude-code-applies), and Claude Code ignores the rest. Apart from [`hooks` and `statusLine`](/docs/third-party/claude-desktop/admin-console-claude-code-hooks#add-hooks-and-a-status-line-as-json), no setting in the JSON can run a command or grant a permission. Allow rules and the default permission mode in the JSON don't apply. No setting in the JSON can sign in, choose a provider, or choose a model.
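
This sketch shows what that limit can mean for JSON copied from an existing `managed-settings.json`. The allow rule, the `acceptEdits` mode, and the model ID are hypothetical values chosen for illustration.

```json
{
  "permissions": {
    "deny": ["Read(./secrets/**)"],
    "allow": ["Bash(npm run lint)"],
    "defaultMode": "acceptEdits"
  },
  "model": "example-model-id"
}
```

Under the rules above, only the `deny` rule would apply. `allow` and `defaultMode` don't apply, and `model` can't choose a model.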

A warning under the editor names the settings that Claude Code ignores. To see what a developer's version of Claude Code ignored, [check that your settings apply](#check-that-your-settings-apply).

The hooks and restrictions in the JSON also apply in Code sessions in Claude Desktop, whether or not developers sign in from Claude Code. This requires Claude Desktop 19.56994.0 or later. Before developers update, check these points:

* **Hooks that you already saved**: they start to run in Code sessions. If `onFailure` is `block`, install the hook's program on every computer that runs Claude Desktop, or Claude Code blocks each tool call that the hook matches.
* **`allowManagedHooksOnly` and `disableAllHooks`**: in Code sessions, these settings also turn off the hooks of the plugins that you deliver through Claude Desktop. To keep such a hook with `allowManagedHooksOnly`, add it to the JSON.
* **`disableSideloadFlags`**: if this is `true` in the JSON, Code sessions start without the plugins that you deliver through Claude Desktop, so the plugins' hooks stop too
* **Computers with Claude Code managed settings**: add `"parentSettingsBehavior": "merge"` to those settings. Otherwise, Claude Code [ignores most of the JSON in Code sessions](/docs/third-party/claude-desktop/code#merge-the-two-policies). If those settings also set `allowManagedHooksOnly` to `true`, add your hooks to them too, because the JSON's hooks don't run in Code sessions there.
* **SSH and WSL sessions**: they follow only the fields on the **Desktop 3P** pages and, in Claude Desktop 20.24353.0 or later, some variables in `env`
* **Telemetry and Web Fetch variables in `env`**: in Claude Desktop 20.24353.0 or later, Code sessions follow `DISABLE_TELEMETRY`, `DO_NOT_TRACK`, `DISABLE_ERROR_REPORTING`, `CLAUDE_CODE_DISABLE_NONESSENTIAL_TRAFFIC`, and `CLAUDE_CODE_DISABLE_WEB_FETCH`. These variables also apply in SSH and WSL sessions, unless a launcher on the host drops them, and beside managed settings that don't set `"merge"`. If you haven't set `otlpEndpoint`, Code sessions outside SSH and WSL also follow `CLAUDE_CODE_ENABLE_TELEMETRY` and the `OTEL_LOG_` variables that you set to `0`, unless the computer's managed settings set the same variable.
* **Feature switches and limits in `env`**: in Claude Desktop 20.24353.0 or later, Code sessions outside SSH and WSL follow the variables that turn off a feature, such as `CLAUDE_CODE_DISABLE_BACKGROUND_TASKS`, and the timeouts and size limits, such as `BASH_MAX_TIMEOUT_MS`
* **Tasks and chats in the Claude tab**: they follow only the fields on the **Desktop 3P** pages and, in Claude Desktop 20.24353.0 or later, some variables in `env` that reduce telemetry to Anthropic. For example, if you use the Claude API and set `DISABLE_TELEMETRY` to `1`, your Claude Code metrics in Claude Console leave out new tasks and chats. To stop product analytics, turn on the **Block nonessential telemetry** switch on the **Telemetry & updates** page.
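
A minimal sketch of the `env` variables in the list above, assuming Claude Desktop 20.24353.0 or later. The choice of variables and the timeout of 600000 ms (10 minutes) are illustrative.

```json
{
  "env": {
    "DISABLE_TELEMETRY": "1",
    "DISABLE_ERROR_REPORTING": "1",
    "CLAUDE_CODE_DISABLE_BACKGROUND_TASKS": "1",
    "BASH_MAX_TIMEOUT_MS": "600000"
  }
}
```

The first two variables would also reach SSH and WSL sessions, unless a launcher on the host drops them. In Claude Desktop, the last two would apply only in Code sessions outside SSH and WSL.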

In Claude Desktop 20.24353.0 or later, these settings in the JSON also apply in Claude Desktop, including values that you saved earlier:

* **`strictKnownMarketplaces` and `blockedMarketplaces`**: when a user adds a plugin marketplace in the app, Claude Desktop refuses a marketplace that these lists don't allow. A marketplace that the user added earlier stays. Its plugins keep working in the Claude tab, but Code sessions on the computer don't load them. In the Code tab, a computer's own managed settings can [replace these lists](/docs/third-party/claude-desktop/code#merge-the-two-policies).
* **`autoMemoryEnabled`**: if this is `false`, Claude Code's own memory is off in Code sessions on the computer
* **`claudeMd`**: Claude follows this text as instructions in Code sessions on the computer
* **`companyAnnouncements`**: the Code tab shows the announcement, except in SSH sessions
* **`disableMobileSimulatorTools`**: if this is `true`, Claude doesn't get its [iOS Simulator](/docs/third-party/claude-desktop/code#ios-simulator) tools
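
These settings could look like this in the JSON. The repository, instructions, and announcement are hypothetical. The value shapes (marketplace entries as objects, `claudeMd` as a string, `companyAnnouncements` as a list of strings) are assumptions, so check them against the Claude Code settings reference before you save.

```json
{
  "strictKnownMarketplaces": [
    { "source": "github", "repo": "example-org/example-plugins" }
  ],
  "autoMemoryEnabled": false,
  "claudeMd": "Example instruction: run the tests before you commit.",
  "companyAnnouncements": ["Example announcement for developers"],
  "disableMobileSimulatorTools": true
}
```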

> [!WARNING]
>
> You can also [add hooks and a status line](/docs/third-party/claude-desktop/admin-console-claude-code-hooks#add-hooks-and-a-status-line-as-json). Both settings run commands on the developer's computer, and Claude Code doesn't ask the developer first. Values that you already saved for these two settings apply as soon as a developer has Claude Code 2.1.336 or later. Check the JSON on the **Claude Code** page and in each group's policy.
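
When you review saved JSON, look for entries like the ones in this sketch. It assumes the usual Claude Code format for `hooks` and `statusLine`, and both program paths are hypothetical.

```json
{
  "hooks": {
    "PreToolUse": [
      {
        "matcher": "Bash",
        "hooks": [
          { "type": "command", "command": "/usr/local/bin/example-check-tool-call" }
        ]
      }
    ]
  },
  "statusLine": {
    "type": "command",
    "command": "/usr/local/bin/example-status-line"
  }
}
```

Each `command` value would run on the developer's computer, so the programs need to exist there at those paths.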

## Prepare your connection

Ensure that your developers have access to your provider. The sign-in to your organization tells Claude Code where to send requests, but it doesn't give the developer access. What each developer needs depends on your connection:

* **A gateway, or an [Amazon Bedrock proxy that uses Identity provider sign-in (OIDC)](/docs/third-party/claude-desktop/bedrock#sign-in-with-your-identity-provider)**: each developer must be able to sign in to the gateway or proxy. [Prepare your gateway](#prepare-your-gateway).
* **In-app Google, Workforce Identity, or Entra ID sign-in**: [prepare in-app sign-in to your cloud provider](#prepare-in-app-sign-in-to-your-cloud-provider)
* **Any other cloud provider connection**: each developer needs cloud credentials

If you set a base URL for a cloud provider, or you use AWS GovCloud, also complete the matching check:

> **Check the base URL of a cloud provider**
>
> If you filled in **Bedrock base URL**, or the same field for another cloud provider, Claude Code sends model requests to that address, as Claude Desktop does. Versions before 2.1.336 use the provider set on the computer, and don't start if the computer sets none.
>
> Check these points:
>
> * **Who runs the address**: whoever runs it receives developers' prompts and whatever authorizes each request. That's a token from your **Helper script** or identity provider, a Google Cloud or Azure token, or an AWS signature and session token. It can come from a developer's own cloud sign-in.
> * **Redirects**: enter the final address, because Claude Code doesn't follow a redirect of a model request to another server
> * **The approval prompt**: each developer [approves the address](#what-developers-see-at-sign-in) before an interactive terminal session uses it. Tell developers to expect the prompt.
> * **Sign-in through your identity provider**: if developers sign in to the address this way, [prepare your gateway](#prepare-your-gateway) first
> * **Managed settings on developers' computers**: a cloud credential or custom request headers in the managed settings can stop Claude Code from using your connection. See [Managed settings that conflict with the console](/docs/third-party/claude-desktop/admin-console-claude-code-reference#managed-settings-that-conflict-with-the-console).

> **Check the hosts for AWS GovCloud**
>
> If you use Amazon Bedrock in AWS GovCloud with no **Bedrock base URL**, ensure that the developer's terminal can reach the FIPS endpoints, `bedrock-runtime-fips.<region>.amazonaws.com` and `bedrock-fips.<region>.amazonaws.com`. Claude Desktop uses the same endpoints. Versions before 2.1.336 use `bedrock-runtime.<region>.amazonaws.com` and `bedrock.<region>.amazonaws.com`, so allow both sets of hosts while developers update.

### Prepare your gateway

Follow these steps if your **Connection** page uses a gateway, or an Amazon Bedrock proxy with **Identity provider sign-in (OIDC)** as the **Credential kind**. An Amazon Bedrock proxy is a server that you enter as the **Bedrock base URL**, other than Amazon Bedrock's own endpoints. With **Identity provider sign-in (OIDC)**, developers sign in to the proxy with `/login` in Claude Code, and they need no AWS credentials.

1. If developers sign in through your identity provider, [register the redirect URI for the terminal](#register-the-redirect-uri-for-the-terminal).
2. If your sign-in flow is `broker`, Claude Code in the terminal can't use your gateway or Amazon Bedrock proxy until you [allow browser sign-in](/docs/third-party/claude-desktop/entra-broker#allow-browser-sign-in-where-your-gateway-uses-the-entra-broker). Follow those steps now, but leave the last one, **Turn on both switches**, until you [turn on sign-in from Claude Code](#turn-on-sign-in-from-claude-code).

### Prepare in-app sign-in to your cloud provider

Follow this section if Claude Desktop signs your users in to your cloud provider with [in-app Google sign-in](/docs/third-party/claude-desktop/vertex#in-app-google-sign-in), [in-app Workforce Identity sign-in](/docs/third-party/claude-desktop/vertex#in-app-workforce-identity-sign-in), or [in-app Entra ID sign-in](/docs/third-party/claude-desktop/foundry#in-app-entra-id-sign-in). Claude Code uses the same fields on your **Connection** page as Claude Desktop, and signs developers in from these versions:

* **In-app Google sign-in**: 2.1.340 and later
* **In-app Workforce Identity or Entra ID sign-in**: 2.1.345 and later, unless the sign-in flow is `broker` and you haven't allowed browser sign-in

Where Claude Code signs developers in, it refuses each prompt until the developer signs in with `/login`, and the developer's own cloud credentials don't sign model requests. With in-app Workforce Identity or Entra ID sign-in, Claude Code then also sends the developer's access token to your OpenTelemetry collector if **Collector authentication** is **Reuse the inference credential**. Before developers get this change, [tell them what changes](/docs/third-party/claude-desktop/admin-console-claude-code-reference#what-in-app-sign-in-changes-for-developers).

Set up your sign-in before developers update to the Claude Code version that has it:

> **In-app Google sign-in**
>
> On the **Connection** page, this sign-in is **Vertex AI** with **Interactive sign-in**.
>
> * **Version**: Claude Code 2.1.340 or later. On earlier versions, each developer needs their own Google Cloud credentials instead.
> * **Account**: each developer signs in with a Google account that has access to your project
> * **Network**: the developer's terminal must reach `oauth2.googleapis.com`, and the developer's browser must reach `accounts.google.com`
> * **Registration**: nothing more to register. Claude Code uses the OAuth client that you created for Claude Desktop.

> **In-app Workforce Identity sign-in**
>
> On the **Connection** page, this sign-in is **Vertex AI** with **Workforce Identity**.
>
> * **Version**: Claude Code 2.1.345 or later. On earlier versions, each developer needs their own Google Cloud credentials instead.
> * **Account**: each developer signs in through your identity provider, with an account that your workforce pool gives access to your project
> * **Network**: the developer's terminal must reach your identity provider and `sts.googleapis.com`, and the developer's browser must reach your identity provider
> * **Registration**: if **Workforce Identity sign-in flow** is `browser` or empty, [register the redirect URI for the terminal](#register-the-redirect-uri-for-the-terminal). For `broker`, see [In-app sign-in with the broker flow](#in-app-sign-in-with-the-broker-flow).
>
> Once [sign-in from Claude Code](#turn-on-sign-in-from-claude-code) is on, confirm the registration. Ask one developer who has Claude Code 2.1.345 or later to run `/login` in Claude Code and sign in at your identity provider. The **Google Cloud sign-in** row of `/status` in Claude Code then shows `signed in`.

> **In-app Entra ID sign-in**
>
> On the **Connection** page, this sign-in is **Foundry** with **Interactive sign-in**.
>
> * **Version**: Claude Code 2.1.345 or later. On earlier versions, each developer needs their own Azure credentials instead, or a Microsoft Foundry key if **Azure AI Foundry base URL** is empty.
> * **Account**: each developer signs in with a Microsoft Entra ID account that has access to your Microsoft Foundry resource
> * **Network**: the developer's terminal and browser must reach `login.microsoftonline.com`. If **Entra ID sign-in flow** is `device-code` or empty, the developer's browser must also reach `microsoft.com`.
> * **Registration**: follow the case for your **Entra ID sign-in flow**
>   * **`device-code`, or empty**: nothing more to register. Claude Code needs **Allow public client flows** on the app registration, as Claude Desktop does.
>   * **`browser`**: nothing more to register. Claude Code uses the redirect URI `http://127.0.0.1/callback`, which you registered for Claude Desktop.
>   * **`broker`**: see [In-app sign-in with the broker flow](#in-app-sign-in-with-the-broker-flow)

> **In-app sign-in with the broker flow**
>
> If **Workforce Identity sign-in flow** or **Entra ID sign-in flow** is `broker`, Claude Code 2.1.345 and later signs developers in only after you allow browser sign-in in place of the broker. Browser sign-in is optional, and needs a redirect URI that ends in `/gateway-sign-in/callback`. Until you allow it, each developer needs their own Google Cloud or Azure credentials, as on earlier versions.
>
> If you allow browser sign-in in place of the broker, follow the steps in [Allow browser sign-in where your gateway uses the Entra broker](/docs/third-party/claude-desktop/entra-broker#allow-browser-sign-in-where-your-gateway-uses-the-entra-broker) now, but leave the last step, **Turn on both switches**, until you [turn on sign-in from Claude Code](#turn-on-sign-in-from-claude-code). If sign-in from Claude Code is already on, take the last step after you tell developers.

### Register the redirect URI for the terminal

Register this URI if developers sign in through your identity provider to a gateway or an Amazon Bedrock proxy, or with in-app Workforce Identity sign-in.

At your identity provider, add the terminal's redirect URI to the application that you registered for the same sign-in in Claude Desktop. The URI that you registered for Claude Desktop doesn't work for the terminal. Keep both.

* **Microsoft Entra ID**: under **Mobile and desktop applications**, add `http://127.0.0.1/gateway-sign-in/callback`. If the portal refuses the address, add it in the app manifest as a redirect URI for a public client (mobile and desktop).
* **A provider that also matches the port, such as Okta**: add `http://127.0.0.1:53180/gateway-sign-in/callback`, with your **Redirect port** in place of `53180`
* **A Redirect host of `localhost`**: use `localhost` in place of `127.0.0.1`
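
For Microsoft Entra ID, the relevant part of the app manifest could look like this sketch. It assumes the Microsoft Graph manifest format, and it assumes that `http://127.0.0.1/callback` is the URI that you registered for Claude Desktop. Keep whichever URI your registration already has.

```json
{
  "publicClient": {
    "redirectUris": [
      "http://127.0.0.1/callback",
      "http://127.0.0.1/gateway-sign-in/callback"
    ]
  }
}
```

Edit only the `redirectUris` list, and leave the rest of the manifest as it is.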

> [!WARNING]
>
> If the sign-in flow isn't `broker`, register the URI before developers use these Claude Code versions:
>
> * **2.1.336 or later, with sign-in to an Amazon Bedrock proxy through your identity provider**: until you register the URI, developers who are signed in to your organization can't sign in to the proxy. Claude Code then refuses each prompt with a message that begins `You are not signed in to your organization's gateway`. After you register the URI, developers run `/login` in Claude Code.
> * **2.1.345 or later, with in-app Workforce Identity sign-in**: until you register the URI, `/login` ends on your identity provider's error page, so developers who are signed in to your organization can't send prompts.

## Move your managed settings into the console

Skip this section if developers' computers have no Claude Code managed settings.

Move the settings into the console now. You remove them from the computers later, after you turn on sign-in.

### Where each setting goes

Go through your `managed-settings.json`, MDM profile, or registry policy, and put each setting where the console keeps it:

* **Provider, region, project or resource, base URL, and custom request headers**: check that the **Connection** page has them
* **`availableModels`**: use the **Model list** on the **Connection** page. Put your default `model` first.
* **The sandbox and the hosts it allows**: use **Allowed egress hosts** on the **Capabilities** page. The sandbox settings in the JSON can't turn the sandbox on, so list hosts in this field, with no `*` entry.
* **Restrictions**: copy them into the [JSON on the **Claude Code** page](#add-claude-code-settings-as-json). Examples are `permissions.deny`, `permissions.ask`, `deniedModels`, `deniedMcpServers`, and `sandbox.filesystem.denyRead`. For the rest, see [Settings that Claude Code applies](/docs/third-party/claude-desktop/admin-console-claude-code-reference#settings-that-claude-code-applies). The JSON applies to every developer. For settings that differ by team, use a group's policy.
* **Hooks and `statusLine`**: copy them into the JSON too. See [Add hooks and a status line as JSON](/docs/third-party/claude-desktop/admin-console-claude-code-hooks#add-hooks-and-a-status-line-as-json).
* **`apiKeyHelper`**: use the **Helper script** on the **Connection** page. It takes the path to a program, not a shell command. You still need to [install that program on each computer](/docs/third-party/claude-desktop/credential-helper#install-the-helper-for-claude-code-in-the-terminal).
* **OpenTelemetry export (`CLAUDE_CODE_ENABLE_TELEMETRY` and the `OTEL_` variables)**: use **OTLP endpoint** and the other OTLP fields on the **Telemetry & updates** page. If you [keep managed settings beside the console](/docs/third-party/claude-desktop/admin-console-claude-code-reference#keep-managed-settings-beside-the-console), leave these variables in them until each computer has Claude Code 2.1.331 or later, or 2.1.336 or later if the computer uses `allowedAdminConsoleOrgUUIDs`. Earlier versions export only to the collector that these variables name. If your collector requires a token and some sessions don't use your connection, set an **OTLP headers helper script** before you remove these variables. See [Where data goes](/docs/third-party/claude-desktop/admin-console-claude-code-reference#where-data-goes).
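
After this sorting, the JSON on the **Claude Code** page might hold only restrictions, as in this sketch. The rules, the server name, and the path are hypothetical, and the `serverName` shape of a `deniedMcpServers` entry is an assumption.

```json
{
  "permissions": {
    "deny": ["Read(./.env)"],
    "ask": ["Bash(git push *)"]
  },
  "deniedMcpServers": [
    { "serverName": "example-server" }
  ],
  "sandbox": {
    "filesystem": {
      "denyRead": ["~/example-private"]
    }
  }
}
```

`availableModels`, `apiKeyHelper`, and the `OTEL_` variables are left out on purpose, because they move to console fields.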

The fields on the **Desktop 3P** pages also apply to Claude Desktop, so check that each value also works in Claude Desktop.

If an entry under `sandbox` or in `disabledMcpjsonServers` starts with `//`, remove one slash, because Claude Code ignores such an entry. Leave `//` in deny and ask rules, where it marks an absolute path.
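
A minimal sketch of the difference, using the hypothetical folder `/opt/example-secrets`: the deny rule keeps both slashes, and the `sandbox` entry has one.

```json
{
  "permissions": {
    "deny": ["Read(//opt/example-secrets/**)"]
  },
  "sandbox": {
    "filesystem": {
      "denyRead": ["/opt/example-secrets"]
    }
  }
}
```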

### Settings that the console can't set

Check your managed settings for these before you remove them.

Developers set these themselves from now on:

* **Proxy and certificate variables**: ask developers to set `HTTPS_PROXY` or `NODE_EXTRA_CA_CERTS` in their shell or in their own settings file
* **Cloud credentials in `env`**: each developer needs their own, unless they sign in to an Amazon Bedrock proxy through your identity provider, or Claude Code signs them in with in-app Google, Workforce Identity, or Entra ID sign-in. The **Connection** page can name an AWS profile, a credentials file, or a helper script, but these must already be on the computer.
* **Added directories and `claudeMdExcludes`**: the developer's own settings decide these, even if you keep managed settings
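
For the proxy and certificate variables, a developer's own settings file, such as `~/.claude/settings.json`, could look like this sketch. The proxy address and the certificate path are hypothetical placeholders.

```json
{
  "env": {
    "HTTPS_PROXY": "http://proxy.example.com:8080",
    "NODE_EXTRA_CA_CERTS": "/path/to/example-ca.pem"
  }
}
```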

These need managed settings on the computer. If you can't do without one, [keep managed settings beside the console](/docs/third-party/claude-desktop/admin-console-claude-code-reference#keep-managed-settings-beside-the-console):

* **Requiring the sign-in**: a managed settings file applies to every session on the computer. Console settings apply only while the developer is signed in, and a sign-in lasts up to about a month. Without a file, a developer can sign in to another organization, or not sign in at all. See [Require the sign-in with managed settings](#require-the-sign-in-with-managed-settings).
* **The plugins and MCP servers that you install for developers**: the console can't install them in the terminal
* **Allow rules (`permissions.allow`), the default permission mode, `agent`, and `skillOverrides`**: the console can't set these. The computer's values stay in force after the sign-in. This requires Claude Code 2.1.337 or later.
* **`requiredMinimumVersion`, `cleanupPeriodDays`, and `allowedProviders`**: the console has no place for these. Claude Code also ignores anything else that isn't on [the JSON's list](/docs/third-party/claude-desktop/admin-console-claude-code-reference#settings-that-claude-code-applies).
* **`allowManagedPermissionRulesOnly`, `sandbox.filesystem.allowManagedReadPathsOnly`, and Auto mode's deny rules (`autoMode`)**: Claude Code ignores these in the JSON. The **Auto mode rules** field, on the **Capabilities** page, applies to [tasks](/docs/third-party/claude-desktop/unified-claude#what-users-see-with-unified-claude) and Code sessions in Claude Desktop, not to Claude Code in the terminal or in VS Code.
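
To find these settings in an existing file, you can search it for their key names. This is a rough sketch: the function name `audit_managed_settings` is hypothetical, and it assumes that `defaultMode` and `additionalDirectories` are the keys for the default permission mode and added directories.

```shell theme={null}
# Hypothetical helper: print each key in the file that the console can't set.
# It matches text only, so it ignores where a key is nested in the JSON.
audit_managed_settings() {
  # Assumption: defaultMode and additionalDirectories are the key names for
  # the default permission mode and added directories.
  for key in HTTPS_PROXY NODE_EXTRA_CA_CERTS claudeMdExcludes \
    allow agent skillOverrides requiredMinimumVersion cleanupPeriodDays \
    allowedProviders allowManagedPermissionRulesOnly \
    allowManagedReadPathsOnly autoMode defaultMode additionalDirectories; do
    if grep -q "\"$key\"[[:space:]]*:" "$1"; then
      echo "$key"
    fi
  done
}
```

Run it as `audit_managed_settings managed-settings.json`. It doesn't look for cloud credentials, plugins, or MCP servers, so check for those yourself.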

After you remove the managed settings from a computer, their rules also stop applying in Code sessions in Claude Desktop, unless a field on the **Desktop 3P** pages sets them. On Claude Desktop 19.56994.0 or later, restrictions in your JSON also keep applying in Code sessions.

## Turn on sign-in from Claude Code

Turn on the **Allow sign-in from Claude Code in terminals and IDEs** switch, for a pilot group first if you can:

* **For a pilot group, if your organization has a parent organization**: go to **Organization settings > People > Permission policies**, and open the group's policy. In the **Claude Code** section, turn on the switch, and click **Save changes**.
* **For everyone**: go to **Organization settings > Products > Claude Code**, turn on the switch, and click **Save changes**
* **If the sign-in flow of your gateway or Amazon Bedrock proxy is `broker`**: follow the last step of [Allow browser sign-in where your gateway uses the Entra broker](/docs/third-party/claude-desktop/entra-broker#allow-browser-sign-in-where-your-gateway-uses-the-entra-broker) instead. That step turns on both switches, for a group or for everyone.
* **If the sign-in flow of in-app Workforce Identity or Entra ID sign-in is `broker`, and you want Claude Code to sign developers in with the browser**: complete the first two steps of [Allow browser sign-in where your gateway uses the Entra broker](/docs/third-party/claude-desktop/entra-broker#allow-browser-sign-in-where-your-gateway-uses-the-entra-broker), and then follow its last step instead. If you turn on only the first switch, the developers' own Google Cloud or Azure credentials sign model requests.

The switch is off by default, and it doesn't affect Claude Desktop. While it's off, a developer who tries to sign in sees the message `You chose an organization that is managed in Anthropic's Enterprise Admin Console`, and Claude Code doesn't save the sign-in.

If you turn the switch off later, Claude Code won't start for signed-in developers, and it shows why. A session that's already open can keep using your connection and the settings that it already has until the developer exits the session. To stop that session's model requests sooner, [remove the developer's access to your provider or gateway](#remove-a-developer).

## Remove the managed settings from the computers

Skip this section if developers' computers have no Claude Code managed settings.

Remove the `managed-settings.json` file and any drop-in files, the MDM profile, or the registry policy for Claude Code from the pilot developers' computers. Leave the Claude Desktop configuration profile in place.

* **Remove all of it**: if even one setting stays behind, the computer still ignores your console. A developer who signs in there sees both `Signed in to the organization` and `The organization's settings won't apply on this computer, because the computer's own managed settings take priority.` Their own Claude login or API key can also stop working until you finish the removal or they run `claude auth logout`.
* **Send the sign-in instructions straight away**: until a developer signs in, neither the old file nor your console settings apply on that computer
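
Because one leftover file is enough to override the console, it can help to check each computer after the removal. This sketch assumes that drop-in files are `.json` files in a `managed-settings.d` folder next to `managed-settings.json`. The function name `find_leftover_files` is hypothetical.

```shell theme={null}
# Hypothetical helper: list managed settings files that remain in a folder.
# Returns 0 if it finds none, and 1 if it finds at least one.
find_leftover_files() {
  rc=0
  # Assumption: drop-in files live in managed-settings.d and end in .json.
  for candidate in "$1/managed-settings.json" "$1"/managed-settings.d/*.json; do
    # An unmatched pattern stays literal, so -e skips it.
    if [ -e "$candidate" ]; then
      echo "Still present: $candidate"
      rc=1
    fi
  done
  return "$rc"
}
```

Pass the folder that you deployed the file to. The sketch checks files only, so confirm in your device management tool that the MDM profile or registry policy is gone too.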

## Send developers the sign-in instructions

Send each developer a message with these items:

* The name of the organization to select in the browser
* How to get credentials for your provider, or how to sign in to your gateway, Amazon Bedrock proxy, Google Cloud, or Microsoft Foundry
* How to set a proxy or a certificate, if your managed settings used to set one
* What your OpenTelemetry collector gets from their sessions, if you set one
* What your administrators can see when Claude Code downloads your settings, if [usage analytics](/docs/third-party/claude-desktop/admin-console-analytics#claude-code-settings-downloads) is on
* The sign-in steps, and what the sign-in changes

You can start from this text:

```text wrap theme={null}
We now manage Claude Code from our admin console. Please sign in on each computer you use.

1. Install or update the claude command to 2.1.336 or later. <If we use in-app Google sign-in:> You need 2.1.340 or later. <If we use in-app Workforce Identity or Entra ID sign-in:> You need 2.1.345 or later. If the update stops at an earlier version, switch to the latest release channel (https://code.claude.com/docs/en/setup#configure-release-channel). If you use the VS Code extension, update it too.
2. <How to get credentials for our provider. How to set our proxy or certificate, if you need one.>
3. In your terminal, run: claude auth login
4. The browser may ask you to sign in with your email. Select <organization name> and click Authorize. If the browser shows a code, paste it into the terminal.
5. Check that the terminal prints "Signed in to the organization". If it also says that the settings won't apply on this computer, send us that message. If it prints "Login successful." instead, you picked another account, so run the command again.
6. Close any open Claude Code sessions. Then run: claude
   <If we use a gateway or set a base URL:> Claude Code asks you to approve our address. Select: Yes, I trust these settings
7. <If our gateway or Amazon Bedrock proxy has its own sign-in, or Claude Code signs us in with in-app Google, Workforce Identity, or Entra ID sign-in:> In Claude Code, run /login and follow the steps.
   <If that sign-in goes through our identity provider, Google, or Microsoft Entra ID:> If you use VS Code, run this in a terminal instead: claude auth login --organization-gateway
   <If our Entra ID sign-in flow is device-code or empty:> Enter the code from Claude Code on Microsoft's page in your browser. Claude Code then asks you to confirm the sign-in. Select "Yes, continue" only if Claude Code shows your own account, or, if Claude Code shows no account, only if you entered the code yourself. Otherwise, select "No, cancel". In claude auth login --organization-gateway, type y and press Enter in place of "Yes, continue", and press Enter alone in place of "No, cancel".

While you're signed in, every Claude Code session on this computer uses our provider and settings, in any project, in the terminal and in VS Code. Remote Control, cloud sessions, voice mode, and connectors from your claude.ai account aren't available.

<If we set an OpenTelemetry collector:> Claude Code also sends telemetry about your sessions to us. It includes your computer user name and usage figures such as token counts. <If End-user attribution is on:> It also includes your sign-in name or email. <If we collect computer names:> It also includes your computer's name and ID. <If we capture content:> It also includes your prompts, Claude's responses, and tool inputs and outputs. We choose what it includes. To see where it goes and what it includes, run /status in Claude Code and read the Telemetry row.

<If usage analytics is on:> Claude Code downloads our settings when you sign in, at each start, and every hour while a session is open. Anthropic records these downloads. A record includes your Claude account ID, the time, and your Claude Code version. Our administrators can see these records next to your name and email.

The sign-in lasts up to about a month. When Claude Code says that your organization sign-in has ended, run claude auth login again. <If step 7 applies to us:> Then do step 7 again.
```
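
The minimum version in step 1 depends on how developers sign in. A minimal sketch of that check follows. The function names and the labels `google`, `workforce`, and `entra` are hypothetical, and the version numbers come from step 1.

```shell theme={null}
# Hypothetical helper: print the minimum version for a sign-in method.
# The labels google, workforce, and entra are made up for this sketch.
minimum_version() {
  case $1 in
    google) echo 2.1.340 ;;
    workforce | entra) echo 2.1.345 ;;
    *) echo 2.1.336 ;;
  esac
}

# Hypothetical helper: succeed if version $1 is the same as or later than $2.
version_at_least() {
  # Sort each dotted part as a number, so 2.1.99 comes before 2.1.336.
  lowest=$(printf '%s\n%s\n' "$1" "$2" | sort -t. -k1,1n -k2,2n -k3,3n | head -n 1)
  [ "$lowest" = "$2" ]
}
```

Assuming that `claude --version` prints the version number first, a developer can run `version_at_least "$(claude --version | cut -d' ' -f1)" "$(minimum_version google)" || echo "Update needed"`.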

### What developers see at sign-in

Developers may also see these messages and prompts, or ask you about them:

* **`The organization's settings won't apply on this computer`**: the computer has Claude Code managed settings, so it ignores your console. For the ways to fix this, see [Which settings take priority](#which-settings-take-priority).
* **Managed settings require approval**: in an interactive terminal session, Claude Code asks the developer to approve some of your settings before it uses them, such as your gateway's address or your provider's base URL. To approve, the developer selects **Yes, I trust these settings**. If they decline, Claude Code exits and asks again at the next start. `claude -p` and the VS Code extension don't ask, and they use the settings immediately.
* **Select login method**: the developer selects **Your organization** if it's listed, and otherwise **Claude account with subscription**. Then they select your organization in the browser again.
* **`Could not load AWS credentials`, or the same for Google Cloud or Azure**: the developer has no working credentials for your cloud provider
* **A gateway or Amazon Bedrock proxy that has its own sign-in**: the developer signs in a second time, with `/login` in Claude Code. Until they do, Claude Code refuses each prompt and tells them what to do. If the sign-in goes through your identity provider, developers who use VS Code run `claude auth login --organization-gateway` in a terminal instead. With an Amazon Bedrock proxy, developers who use VS Code then start the conversation again.
* **`ask your administrator to add the address ending in /gateway-sign-in/callback`**: with a gateway, an Amazon Bedrock proxy, in-app Workforce Identity sign-in, or browser sign-in in place of the `broker` flow, Claude Code shows this hint while the developer signs in with the browser. If the sign-in page says that the redirect address isn't registered, [register the redirect URI for the terminal](#register-the-redirect-uri-for-the-terminal). If the sign-in flow is `broker`, [add the redirect URI for browser sign-in](/docs/third-party/claude-desktop/entra-broker#allow-browser-sign-in-where-your-gateway-uses-the-entra-broker).
* **The VS Code panel stays on its sign-in screen, with a gateway**: the developer updates the VS Code extension to 2.1.336 or later
* **`Your organization blocks MCP servers that run on this computer`, or `limited by your admin` in `/mcp`**: **Allow local MCP servers** is off. `claude mcp add` also refuses a local server, with the message `not allowed by enterprise policy`. To allow a server, see [Keep a local MCP server running](/docs/third-party/claude-desktop/admin-console-claude-code-reference#keep-a-local-mcp-server-running).
* **How to get their own account back**: the developer runs `claude auth login` and selects their own account. To sign out of everything, they run `claude auth logout`. Developers who use VS Code run these commands in a terminal.

For messages from in-app Google, Workforce Identity, or Entra ID sign-in, see [In-app sign-in messages](/docs/third-party/claude-desktop/admin-console-claude-code-reference#in-app-sign-in-messages).
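
If pilot developers send you the text that `claude auth login` printed, a short sketch like this one can sort the replies. It assumes that the messages match the wording on this page. The function name `classify_login` and the labels it prints are hypothetical.

```shell theme={null}
# Hypothetical helper: label the text that a developer copied after signing in.
classify_login() {
  case $1 in
    # Check this first: it appears together with the success message.
    *"settings won't apply on this computer"*) echo "managed-settings-remain" ;;
    *"Signed in to the organization"*) echo "ok" ;;
    # The developer selected another account in the browser.
    *"Login successful."*) echo "wrong-account" ;;
    *) echo "unknown" ;;
  esac
}
```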

## Check that your settings apply

Ask one developer to start `claude` and run `/status` in Claude Code. Check these rows:

* **Setting sources**: the row includes `Enterprise managed settings (remote)`. That's Claude Code's name for your console settings.
* **API provider**, if you use a cloud provider: the row names your provider and ends with `(chosen by your organization)`
* **Bedrock base URL**, or the same row for another cloud provider, if you set a base URL: the row shows your address
* **Anthropic base URL**, if you use a gateway: the row shows your gateway's address, and no row says that your connection `isn't used`
* **Gateway sign-in**, if developers sign in through your identity provider: the row shows the developer's sign-in name and your identity provider's host
* **Google Cloud sign-in** or **Microsoft Foundry sign-in**, if Claude Code signs developers in to your cloud provider: the row shows `signed in`. For details, or if the row is missing, see [Status rows for in-app sign-in](/docs/third-party/claude-desktop/admin-console-claude-code-reference#status-rows-for-in-app-sign-in).
* **Telemetry**, if you filled in **OTLP endpoint**: the row shows your collector's host with `(set by your organization)` and the content that Claude Code sends
* **Managed settings (remote)**: this row appears only if Claude Code has something to tell you. It gives the cause of any problem, and it names the settings in your JSON that Claude Code ignored. It also names which [settings that run commands](/docs/third-party/claude-desktop/admin-console-claude-code-reference#settings-that-run-commands) Claude Code took from your JSON. The row also tells you when **Allow local MCP servers** is off. If it says that your connection `isn't used`, it names the cause. See [A gateway or base URL that Claude Code can't use](/docs/third-party/claude-desktop/admin-console-claude-code-reference#credentials-and-gateways), [Managed settings that conflict with the console](/docs/third-party/claude-desktop/admin-console-claude-code-reference#managed-settings-that-conflict-with-the-console), or, if it names `hooks`, [Settings that run commands](/docs/third-party/claude-desktop/admin-console-claude-code-reference#settings-that-run-commands).
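
To check several developers the same way, you could ask each one to paste their `/status` output into a text file and search it. This sketch covers only the first checks to make, and it assumes that the terminal didn't wrap the text in the middle of a phrase. The function name `check_status` is hypothetical.

```shell theme={null}
# Hypothetical helper: check /status text that a developer saved to a file.
# $1 is the file. $2 is an optional gateway address or base URL to look for.
check_status() {
  rc=0
  if ! grep -qF 'Enterprise managed settings (remote)' "$1"; then
    echo "Console settings aren't listed"
    rc=1
  fi
  if grep -qF "isn't used" "$1"; then
    echo "A row says that the connection isn't used"
    rc=1
  fi
  if [ -n "${2:-}" ] && ! grep -qF -e "$2" "$1"; then
    echo "Address not found: $2"
    rc=1
  fi
  return "$rc"
}
```

For example, run `check_status status.txt https://gateway.example.com`, where both the file name and the address are hypothetical.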

You can also [see which developers downloaded your settings](/docs/third-party/claude-desktop/admin-console-claude-code-reference#see-which-developers-downloaded-your-settings) and [check your hooks on every computer](/docs/third-party/claude-desktop/admin-console-claude-code-hooks#check-your-hooks-on-every-computer).

## Require the sign-in with managed settings

The console alone can't require the sign-in. The console settings that Claude Code applies at sign-in are a client-side control, not a security boundary. If a developer signs out or never signs in, they can keep using Claude Code with their own provider, Claude login, or API key in the terminal and in VS Code, and none of your settings apply there.

> [!WARNING]
>
> Don't set `enforceAnthropicSignIn` or `requiredMinimumVersion` on a computer that also runs Claude Desktop on your provider.
>
> * **`enforceAnthropicSignIn`**: Claude Code also refuses the sessions that Claude Desktop starts, even when the developer is signed in. This stops sessions in the Claude and Code tabs, and scheduled tasks.
> * **`requiredMinimumVersion`**: Claude Desktop runs its own copy of Claude Code, which updates only with Claude Desktop. While that copy is older than the minimum, none of Claude Desktop's sessions start.
>
> On those computers, deploy `forceLoginOrgUUID` without those keys, and put `"parentSettingsBehavior": "merge"` next to it. The computer then refuses other organizations, but it doesn't require the sign-in. Without `parentSettingsBehavior`, Claude Code ignores the settings that Claude Desktop passes to its sessions, including the sandbox for Code sessions.

To require the sign-in, first turn on sign-in from Claude Code. Then deploy these keys. If you removed your managed settings, put the keys in one small file, which becomes the only file that you still deploy. If you kept your managed settings, add the keys to them:

```json theme={null}
{
  "forceLoginOrgUUID": "xxxxxxxx-xxxx-xxxx-xxxx-xxxxxxxxxxxx",
  "enforceAnthropicSignIn": true,
  "requiredMinimumVersion": "2.1.336"
}
```

* **`forceLoginOrgUUID`**: makes the computer follow your console and refuse other organizations, as described in [Keep managed settings beside the console](/docs/third-party/claude-desktop/admin-console-claude-code-reference#keep-managed-settings-beside-the-console). By itself, it doesn't require the sign-in. A developer who never signed in, or who signed out with `claude auth logout`, can still start a session on a cloud provider. Ask developers to remove their Anthropic API keys first, because Claude Code doesn't start a session that has one. On a computer that uses `allowedAdminConsoleOrgUUIDs`, keep that setting in place of `forceLoginOrgUUID`.
* **`enforceAnthropicSignIn`**: a session on a cloud provider or a gateway starts only if the developer is signed in to your organization. Write `true` without quotation marks, or Claude Code doesn't start.
* **`requiredMinimumVersion`**: blocks earlier versions, including the ones that ignore `enforceAnthropicSignIn`. Developers on Claude Code's [`stable` release channel](https://code.claude.com/docs/en/setup#configure-release-channel) can't start Claude Code until that channel reaches this version. Move them to `latest` before you deploy this key.
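
A quoted `"true"` stops Claude Code from starting, so it's worth checking the file before you deploy it. This is a minimal text-matching sketch, not a JSON validator, and the function name `lint_sign_in_file` is hypothetical.

```shell theme={null}
# Hypothetical helper: check a file that requires the sign-in.
# Assumption: each key and its value are on the same line.
lint_sign_in_file() {
  rc=0
  if ! grep -Eq '"(forceLoginOrgUUID|allowedAdminConsoleOrgUUIDs)"[[:space:]]*:' "$1"; then
    echo "No organization key"
    rc=1
  fi
  if grep -qF 'xxxxxxxx-xxxx' "$1"; then
    echo "The placeholder UUID is still in the file"
    rc=1
  fi
  # A quoted "true" doesn't match, because a quotation mark follows the colon.
  if ! grep -Eq '"enforceAnthropicSignIn"[[:space:]]*:[[:space:]]*true' "$1"; then
    echo "enforceAnthropicSignIn must be true, without quotation marks"
    rc=1
  fi
  if ! grep -Eq '"requiredMinimumVersion"[[:space:]]*:' "$1"; then
    echo "No requiredMinimumVersion"
    rc=1
  fi
  return "$rc"
}
```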

If you set a retention period under `HKCU` on Windows, add it to your managed settings as `cleanupPeriodDays`, because Claude Code ignores `HKCU` once the computer has managed settings.
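
As a sketch, the file with a retention period might look like this. The value of 30 days is a hypothetical example, and the commands write the file to a temporary staging folder, not to the location that Claude Code reads.

```shell theme={null}
# Write the file to a temporary folder, for your deployment tool to pick up.
staging=$(mktemp -d)

# Assumption: 30 is an example. Use the value that you set under HKCU.
cat > "$staging/managed-settings.json" <<'EOF'
{
  "forceLoginOrgUUID": "xxxxxxxx-xxxx-xxxx-xxxx-xxxxxxxxxxxx",
  "enforceAnthropicSignIn": true,
  "requiredMinimumVersion": "2.1.336",
  "cleanupPeriodDays": 30
}
EOF
```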

To test the requirement, ask a developer who has never signed in, or who has run `claude auth logout`, to run `claude`. Claude Code prints a message, `This computer's managed settings require a sign-in to Anthropic`, and exits. If Claude Code starts instead, check that its version is 2.1.336 or later, and that developers' accounts can read the file.
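
Computers that also run Claude Desktop on your provider need the different set of keys that the warning in this section describes. A minimal sketch of that file follows. It assumes a temporary staging folder, and the UUID is a placeholder for your organization's ID.

```shell theme={null}
# Write the file to a temporary folder, for your deployment tool to pick up.
staging=$(mktemp -d)

# Leave out enforceAnthropicSignIn and requiredMinimumVersion, because they
# can stop the sessions that Claude Desktop starts.
cat > "$staging/managed-settings.json" <<'EOF'
{
  "forceLoginOrgUUID": "xxxxxxxx-xxxx-xxxx-xxxx-xxxxxxxxxxxx",
  "parentSettingsBehavior": "merge"
}
EOF
```

This file doesn't require the sign-in, so the requirement test doesn't apply to these computers.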

For other ways around your settings, see [Security considerations](/docs/third-party/claude-desktop/admin-console-claude-code-reference#security-considerations).

## When setting changes take effect

Claude Code downloads your current settings every time it starts. An open session checks again every hour and applies most changes without a restart. A change to your connection, your **Model list**, or your OpenTelemetry export applies the next time the developer starts Claude Code.

While a developer is signed in, Claude Code doesn't start if it can't reach Anthropic to download your settings.

## When a sign-in ends

A sign-in lasts up to about a month. After the sign-in ends, Claude Code doesn't start. It prints a message that begins `Claude Code didn't start because your organization sign-in has ended`, and exits. The same thing happens at each later start until the developer takes one of these steps:

* **Sign in to your organization again**: the developer runs `claude auth login` in their terminal and selects your organization. In VS Code, the developer clicks **Sign in again** in the chat tab and selects your organization. If VS Code doesn't show **Sign in again**, the developer uses the terminal. When the sign-in ends, Claude Code also removes the developer's sign-in to your gateway or Amazon Bedrock proxy, or their in-app Google, Workforce Identity, or Entra ID sign-in. To sign in there again, the developer runs `/login` in Claude Code. If that sign-in goes through your identity provider, Google, or Microsoft Entra ID, developers who use VS Code run `claude auth login --organization-gateway` in a terminal instead.
* **Use their own account**: the developer runs `claude auth login` in their terminal and selects their own account, if the computer's managed settings allow that account
* **Sign out**: the developer runs `claude auth logout` in their terminal. This command signs the developer out of all accounts and removes the developer's saved MCP server logins and plugin secrets.

After the developer switches to their own account or signs out, your console settings don't apply to Claude Code on that computer. On a computer whose managed settings set `enforceAnthropicSignIn`, the message names only the first step, signing in to your organization again.

Plan for these cases:

* **Computers with another provider**: after the sign-in ends, Claude Code doesn't switch to the developer's own cloud provider account, or to a provider or key in managed settings that name your organization. Claude Code doesn't start on these computers either.
* **Scheduled jobs and CI jobs**: a job that runs under a developer's sign-in can't start Claude Code after the sign-in ends. See [Keep scheduled jobs and CI jobs running](/docs/third-party/claude-desktop/admin-console-claude-code-reference#keep-scheduled-jobs-and-ci-jobs-running).

Versions before 2.1.336 refuse at most one start, and can then start without your connection. In Claude Code 2.1.336, the message begins `Claude Code did not start because your sign-in to your organization has ended`.
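
A job can tell an ended sign-in apart from other failures by searching its log for either wording of the message. This is a minimal sketch, and the function name `sign_in_ended` is hypothetical.

```shell theme={null}
# Hypothetical helper: succeed if the log file has either form of the message.
# The second form is the one that Claude Code 2.1.336 prints.
sign_in_ended() {
  grep -qF \
    -e "Claude Code didn't start because your organization sign-in has ended" \
    -e "Claude Code did not start because your sign-in to your organization has ended" \
    "$1"
}
```

Send both stdout and stderr to the log, for example with `> job.log 2>&1`, so that the check doesn't depend on which stream carries the message.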

### Warnings before a sign-in ends

In the last 7 days before the end date of a sign-in to your organization, Claude Code 2.1.347 and later warns the developer about that date:

* **Interactive terminal sessions**: the start screen shows a warning such as `Your organization sign-in expires in 3 days`. The VS Code chat tab doesn't show the warning.
* **`claude -p` with text output**: Claude Code prints a line to stderr that begins `Warning: your organization sign-in expires`
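
In an unattended job, nobody may read stderr. One way to catch the warning, sketched here with a hypothetical wrapper named `run_and_log_expiry`, is to copy it to a file that someone monitors.

```shell theme={null}
# Hypothetical wrapper: run a command and append any expiry warning to a file.
# $1 is the file for warnings. The remaining arguments are the command to run.
run_and_log_expiry() {
  warnings_file=$1
  shift
  err=$(mktemp)
  rc=0
  "$@" 2> "$err" || rc=$?
  # Replay stderr after the command ends, so the job's own log keeps it.
  cat "$err" >&2
  # grep fails when there's no warning, which isn't an error here.
  grep '^Warning: your organization sign-in expires' "$err" >> "$warnings_file" || true
  rm -f "$err"
  return "$rc"
}
```

For example, run `run_and_log_expiry expiry.log claude -p "Summarize the build log"`, where the file name and the prompt are hypothetical. The wrapper returns the command's own exit status.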

To sign in again before the end date, the developer runs `claude auth login` in their terminal and selects your organization.

To check the end date, the developer runs `claude auth status --text` in their terminal. For jobs that use the Agent SDK or JSON output, read the date from `credential_expires_at` in any result message.
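
A minimal sketch of reading that field from JSON output follows. It makes no assumption about the date format, so it prints the value as is, whether it's a string or a number. The function name `credential_expiry` is hypothetical.

```shell theme={null}
# Hypothetical helper: read JSON text on stdin and print credential_expires_at.
# Assumption: the key and its value are on the same line, and the value
# contains no quotation mark, comma, or closing brace.
credential_expiry() {
  sed -n 's/.*"credential_expires_at"[[:space:]]*:[[:space:]]*"\{0,1\}\([^",}]*\).*/\1/p' |
    head -n 1
}
```

For example, run `claude -p "hello" --output-format json | credential_expiry`. If the job already has a JSON parser, use that in place of `sed`.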

## Remove a developer

When a developer leaves, follow these steps in order:

**1. Remove their access to your provider or gateway**

Removing a developer from the organization doesn't remove that access. Also take the step that matches how they sign in:

* **A gateway or an Amazon Bedrock proxy, through an identity provider**: revoke their sessions at the identity provider
* **In-app Google sign-in**: remove their Google account's access to your project
* **In-app Workforce Identity sign-in**: revoke their sessions at your identity provider
* **In-app Entra ID sign-in**: revoke their sessions in Microsoft Entra ID

With a gateway, an Amazon Bedrock proxy, or in-app Workforce Identity or Entra ID sign-in, Claude Code can keep using a token that it already holds until that token expires.

**2. Ask them to sign out**

The developer runs `claude auth logout` in their terminal. The command signs the developer out and deletes the stored copy of your settings. If they can't run the command, go on to the next step.

**3. Remove them from the organization**

Anthropic then revokes the developer's sign-in, and later sessions don't use your connection. If the developer didn't sign out, Claude Code doesn't start on their computer until they run `claude auth logout` or sign in to their own account. A session that's already open can keep using your connection until the developer exits it.