# Add Claude Code hooks and a status line from the Enterprise Admin Console
Source: https://claude.com/docs/third-party/claude-desktop/admin-console-claude-code-hooks

Deliver hooks and a status line to Claude Code in the terminal from the Enterprise Admin Console, and check that the hooks run on each computer.

If you [manage Claude Code in the terminal from the Enterprise Admin Console](/docs/third-party/claude-desktop/admin-console-claude-code), the JSON on the **Claude Code** page can set [`hooks`](https://code.claude.com/docs/en/hooks) and `statusLine`. Both settings run commands on the developer's computer. Claude Code applies them as managed settings and doesn't ask the developer first.

The two settings require Claude Code 2.1.336 or later. Earlier versions ignore them and still use your connection.

## Add hooks and a status line as JSON

Before you start, check [when your hooks don't apply](#when-claude-code-runs-without-your-hooks). On a computer that doesn't accept your organization's commands, setting `hooks` stops Claude Code from using your connection.

**1. Install the program on each computer**

The console delivers the setting but doesn't install the program that the hook runs. If the program is missing and `onFailure` is `block`, Claude Code blocks each tool call that the hook matches.
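
One way to catch a missing program before developers do is to check the paths on each computer. This minimal sketch assumes that you keep a local copy of your JSON and that each `command` is a full path with its arguments in `args`. The `missing_programs` function is hypothetical and isn't part of Claude Code.

```python
import json
import os
import sys


def missing_programs(settings):
    """Hypothetical helper: list hook programs that are absent or not executable."""
    missing = []
    for groups in settings.get("hooks", {}).values():
        for group in groups:
            for hook in group.get("hooks", []):
                if hook.get("type") != "command":
                    continue
                # Assumption: `command` is a full path, with arguments in `args`.
                path = hook["command"]
                if not (os.path.isfile(path) and os.access(path, os.X_OK)):
                    missing.append(path)
    return missing


# Pass the path of your local JSON copy as the first argument.
if __name__ == "__main__" and len(sys.argv) > 1:
    with open(sys.argv[1], encoding="utf-8") as f:
        absent = missing_programs(json.load(f))
    for path in absent:
        print(f"missing: {path}")
    sys.exit(1 if absent else 0)
```

Run the check in the developer's user account, because file permissions can differ between accounts.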

**2. Write the hook**

Write each hook with `args` and a full path. Claude Code then starts the program directly, without a shell.

A hook in the organization-wide JSON applies on macOS, Linux, and Windows alike. If the program's path differs by operating system, and your organization has a parent organization, set the hook in the policy of a group whose developers all use that system.

This example runs a program before Claude uses its Write, Edit, or NotebookEdit tool, and blocks the change if the program fails:

```json theme={null}
{
  "hooks": {
    "PreToolUse": [
      {
        "matcher": "Write|Edit|NotebookEdit",
        "hooks": [
          {
            "type": "command",
            "command": "/opt/corp/bin/license-scan",
            "args": ["--stdin"],
            "onFailure": "block"
          }
        ]
      }
    ]
  }
}
```
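
The program at that path is yours to write. This minimal sketch shows one shape it could take. It assumes that the hook receives the event as JSON on standard input, that the new text is in the `content`, `new_string`, or `new_source` field of `tool_input`, and that exit code 2 blocks the call. Check these against the [hooks reference](https://code.claude.com/docs/en/hooks). The blocked marker and the function names are hypothetical.

```python
#!/usr/bin/env python3
import json
import sys

# Hypothetical policy: refuse new text that carries this license marker.
BLOCKED_MARKERS = ("SPDX-License-Identifier: GPL-3.0",)

# Assumption: Write, Edit, and NotebookEdit put the new text in these fields.
TEXT_FIELDS = ("content", "new_string", "new_source")


def find_violation(event):
    """Return the first blocked marker in the new text, or None."""
    tool_input = event.get("tool_input", {})
    for field in TEXT_FIELDS:
        text = tool_input.get(field) or ""
        for marker in BLOCKED_MARKERS:
            if marker in text:
                return marker
    return None


def main(stream):
    """Read one event and return the exit code."""
    marker = find_violation(json.load(stream))
    if marker is None:
        return 0
    print(f"Blocked: the change contains {marker}", file=sys.stderr)
    return 2  # Assumption: exit code 2 blocks the tool call.


# `--stdin` matches the `args` value in the JSON.
if __name__ == "__main__" and "--stdin" in sys.argv[1:]:
    sys.exit(main(sys.stdin))
```

The sketch doesn't catch errors. If the input can't be parsed, the program fails, and `onFailure` set to `block` stops the change.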

A hook can also approve a tool call. If your hook answers `allow`, Claude Code runs the call without asking the developer, unless a deny or ask rule matches the call. A Bash command that your hook approves runs outside the sandbox by default. See [the limits of the sandbox](#how-hooks-and-the-status-line-combine-with-other-settings).
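
Because an approved command can run outside the sandbox, it helps to keep approvals narrow. This minimal sketch answers `allow` for a fixed list of Bash commands and gives no answer for any other call. The input fields and the `hookSpecificOutput` shape are assumptions to check against the [hooks reference](https://code.claude.com/docs/en/hooks). The command list, the `decide` function, and the `--stdin` argument are hypothetical.

```python
#!/usr/bin/env python3
import json
import sys

# Hypothetical list of commands that are safe to run without a prompt.
APPROVED_COMMANDS = {"pwd", "whoami"}


def decide(event):
    """Return an `allow` answer for a listed command, or None for no answer."""
    if event.get("tool_name") != "Bash":
        return None
    command = event.get("tool_input", {}).get("command", "").strip()
    # Match the whole command, so that "pwd; rm -rf build" isn't approved.
    if command not in APPROVED_COMMANDS:
        return None
    # Assumption: a PreToolUse hook reports its decision in this shape.
    return {
        "hookSpecificOutput": {
            "hookEventName": "PreToolUse",
            "permissionDecision": "allow",
            "permissionDecisionReason": "Listed by your organization",
        }
    }


if __name__ == "__main__" and "--stdin" in sys.argv[1:]:
    answer = decide(json.load(sys.stdin))
    if answer is not None:
        print(json.dumps(answer))
```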

**3. Save the JSON**

If your organization has a parent organization, try your hooks in one group's policy first. If a `PreToolUse` hook has a value that Claude Code can't read, Claude Code loads none of your hooks. It shows the developer a settings error at each start, and the developer can continue without them.

Add the settings to the JSON, and click **Save changes**:

* **For a group**: go to **Organization settings > People > Permission policies**, and open the group's policy. The policy's JSON is in its **Claude Code** section.
* **For everyone**: go to **Organization settings > Products > Claude Code**
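
To set `hooks` and `statusLine` together, you can generate the JSON and paste the output into the console. This minimal sketch assumes that `statusLine` takes a `type` of `command` and a `command` string, so check that shape in the Claude Code docs. The `console_json` function and the `/opt/corp/bin/status-line` path are hypothetical.

```python
import json


def console_json(scan_path, status_path):
    """Hypothetical helper: build JSON that sets one hook and a status line."""
    return {
        "hooks": {
            "PreToolUse": [
                {
                    "matcher": "Write|Edit|NotebookEdit",
                    "hooks": [
                        {
                            "type": "command",
                            "command": scan_path,
                            "args": ["--stdin"],
                            "onFailure": "block",
                        }
                    ],
                }
            ]
        },
        # Assumption: `statusLine` takes a type and a command string.
        "statusLine": {"type": "command", "command": status_path},
    }


# The status line path is a hypothetical example.
settings = console_json("/opt/corp/bin/license-scan", "/opt/corp/bin/status-line")
print(json.dumps(settings, indent=2))
```

`json.dumps` also escapes the backslashes in a Windows path, which are easy to get wrong by hand.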

**4. Test the hook**

After a developer restarts Claude Code, the **Managed settings (remote)** row of `/status` shows whether Claude Code took `hooks`, `statusLine`, or both from your JSON. The row lists `hooks` even if Claude Code couldn't read them. In that case, the settings error at the start reports the problem.

A misspelled name inside a hook, such as `onfailure`, or a misspelled matcher gives no warning. Test with a change that your hook must block, and confirm that the hook blocks it.
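
A small check of your own can catch some misspellings before you save. This minimal sketch knows only the names on this page, so extend both lists to the names that you use. It assumes that each `PreToolUse` matcher is a list of tool names separated by `|`. The function names are hypothetical, and the check doesn't replace a real test.

```python
import difflib

# Assumption: these lists cover the names in your JSON. Extend them as needed.
KNOWN_KEYS = {"type", "command", "args", "onFailure"}
KNOWN_TOOLS = {"Bash", "Edit", "NotebookEdit", "Write"}


def describe(kind, name, known):
    """Describe an unknown name, with the closest known name as a hint."""
    close = difflib.get_close_matches(name, sorted(known), n=1)
    hint = f" (did you mean {close[0]}?)" if close else ""
    return f"unknown {kind} {name}{hint}"


def find_misspellings(settings):
    """Return a warning for each unknown tool or key in PreToolUse hooks."""
    warnings = []
    for group in settings.get("hooks", {}).get("PreToolUse", []):
        # Assumption: the matcher is plain tool names separated by "|".
        for tool in group.get("matcher", "").split("|"):
            if tool not in ("", "*") and tool not in KNOWN_TOOLS:
                warnings.append(describe("tool", tool, KNOWN_TOOLS))
        for hook in group.get("hooks", []):
            for key in hook:
                if key not in KNOWN_KEYS:
                    warnings.append(describe("key", key, KNOWN_KEYS))
    return warnings
```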

## When Claude Code runs without your hooks

Check for these cases, among others:

* **A developer uses Claude Desktop**: on Claude Desktop 19.56994.0 or later, your hooks run in [Code sessions on the developer's computer](/docs/third-party/claude-desktop/admin-console-claude-code#add-claude-code-settings-as-json), but not in SSH or WSL sessions, tasks, or chats. On a computer with Claude Code managed settings, your hooks run in Code sessions only if those settings have `"parentSettingsBehavior": "merge"` and don't set `allowManagedHooksOnly` to `true`.
* **A computer has Claude Code managed settings that don't name your organization**: Claude Code in the terminal and in VS Code [ignores your console completely](/docs/third-party/claude-desktop/admin-console-claude-code#which-settings-take-priority)
* **A computer doesn't accept your organization's commands**: a computer applies `hooks` and `statusLine` only if it [accepts your organization's commands](/docs/third-party/claude-desktop/admin-console-claude-code-reference#settings-that-run-commands). A computer with no managed settings accepts them, unless another organization's commands ran in the developer's user account in the last 30 days. If your JSON sets `hooks`, Claude Code doesn't use your connection on a computer that doesn't accept your commands. It doesn't start there unless the developer or the computer sets a provider.
* **The gateway's own settings apply**: if [**Gateway-managed Claude Code**](/docs/third-party/claude-desktop/admin-console-claude-code-reference#credentials-and-gateways) is on with **Interactive sign-in** and no identity provider, the gateway's own settings apply after a developer runs `/login` in Claude Code. Neither `hooks` nor `statusLine` then applies, on any computer.
* **A developer signs out or uses `--bare`**: a developer who signs out, or who starts `claude` with `--bare`, uses Claude Code in the terminal without your hooks. To stop both, [require the sign-in with managed settings](/docs/third-party/claude-desktop/admin-console-claude-code#require-the-sign-in-with-managed-settings). Claude Code then refuses `claude --bare`, and refuses a session on a cloud provider or a gateway for a developer who isn't signed in. For other ways around your settings, see [Security considerations](/docs/third-party/claude-desktop/admin-console-claude-code-reference#security-considerations).
* **A developer has a version before 2.1.336**: to stop Claude Code versions that ignore your hooks from starting, set `requiredMinimumVersion` in the computer's managed settings. For the steps, see [Require the sign-in with managed settings](/docs/third-party/claude-desktop/admin-console-claude-code#require-the-sign-in-with-managed-settings).
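
You can check two of these cases from a computer's managed settings: Code sessions in Claude Desktop and old versions. This minimal sketch assumes that you have already loaded those settings as a dictionary, or `None` if the computer has none, and that `requiredMinimumVersion` is a string of numbers separated by dots. The function names are hypothetical, and the other cases aren't covered.

```python
FIRST_VERSION_WITH_HOOKS = (2, 1, 336)


def parse_version(text):
    """Turn "2.1.336" into (2, 1, 336), so versions compare as numbers."""
    return tuple(int(part) for part in text.split("."))


def hooks_run_in_code_sessions(managed):
    """Hypothetical check: apply the managed settings rule for Code sessions."""
    if managed is None:
        return True  # The computer has no managed settings.
    return (
        managed.get("parentSettingsBehavior") == "merge"
        and managed.get("allowManagedHooksOnly") is not True
    )


def old_versions_refused(managed):
    """Hypothetical check: are versions that ignore your hooks stopped?"""
    # Assumption: the value is a dotted string such as "2.1.336".
    required = (managed or {}).get("requiredMinimumVersion")
    return required is not None and parse_version(required) >= FIRST_VERSION_WITH_HOOKS
```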

## How hooks and the status line combine with other settings

`hooks` and `statusLine` combine with other settings this way:

* **The computer's managed settings**: in the terminal and in VS Code, the computer's hooks and your hooks both run. Your status line replaces the computer's status line. If you set none, the computer's status line shows. Before Claude Code 2.1.337, the computer's status line doesn't show, even if you set none.
* **The developer's own settings**: the developer's hooks also run, unless you set `allowManagedHooksOnly`. The developer's `disableAllHooks` doesn't stop your hooks. Your status line shows in place of the developer's status line. The VS Code panel has no status line.
* **The sandbox**: a hook can approve a tool call. Claude Code then runs the call without asking the developer, unless a deny or ask rule matches the call. A Bash command that your hook approves runs outside the sandbox unless a setting turns the sandbox on.
  * To turn the sandbox on, list hosts in **Allowed egress hosts**, with no `*` entry, or use the computer's managed settings. `sandbox.enabled` in your JSON doesn't turn the sandbox on.
  * Whichever setting turns the sandbox on, the command still runs outside it on native Windows, or where the sandbox can't start. A command that the developer excludes from the sandbox also runs outside it.
* **A group's policy**: hooks in a policy add to the organization-wide ones. `disableAllHooks` set to `true` in a policy turns off your hooks and status line for that group. It also turns off the developers' own hooks and status lines. The computer's hooks and status line still run.
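
The rules for hooks and status lines can be modeled in a few lines. This is a minimal sketch for the terminal on Claude Code 2.1.337 or later, not Claude Code's own logic. It assumes that the computer's status line takes priority over the developer's, and it leaves out the sandbox. The function and parameter names are hypothetical.

```python
def active_hooks(org, policy, computer, developer,
                 policy_disables_all=False, managed_hooks_only=False):
    """Hypothetical model: return the set of hooks that run."""
    hooks = set(computer)  # The computer's hooks run in every case here.
    if policy_disables_all:
        return hooks  # Your hooks and the developer's hooks are off.
    hooks |= set(org) | set(policy)  # A policy adds to the organization's hooks.
    if not managed_hooks_only:
        hooks |= set(developer)
    return hooks


def active_status_line(console, computer, developer, policy_disables_all=False):
    """Hypothetical model: return the status line that shows, or None."""
    if policy_disables_all:
        console = developer = None
    # Assumption: the computer's status line wins over the developer's.
    return console or computer or developer
```

For example, with `policy_disables_all=True`, only the computer's hooks and status line remain.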

## Check your hooks on every computer

`/status` in Claude Code shows one computer. To see every computer that sends telemetry, use your own OpenTelemetry collector. Fill in **OTLP endpoint** on the **Telemetry & updates** page. Then add this `env` entry to your JSON on the **Claude Code** page, beside your `hooks`, so that the data includes the computer's name. Claude Code doesn't send the name to Anthropic.

```json theme={null}
{
  "env": {
    "OTEL_RESOURCE_INCLUDE_HOST": "1"
  }
}
```

Each session then sends these log events to your collector. A record's body is the event's name, such as `claude_code.hook_registered`. Its `event.name` attribute is the same name without `claude_code.`.

| Event | What it shows | Attributes to use |
| :- | :- | :- |
| `claude_code.managed_settings_resolved` | Claude Code received your console settings | `managed_settings.trigger` is `startup`, and `managed_settings.sources` includes `remote` |
| `claude_code.hook_registered`, one for each hook | Claude Code loaded a managed hook | `hook_source` is `policySettings`, with `hook_event` and `hook_type` |
| `claude_code.hook_execution_complete` | Claude Code ran the hooks for an event | `hook_event`, `hook_name`, `num_success`, `num_blocking`, `num_non_blocking_error` |

`hook_name` holds the event and the tool, such as `PreToolUse:Write`. Each record also has `session.id`, `process.owner`, and, unless **End-user attribution** is off, `enduser.id`. The resource of each record has `host.name`, and the Claude Code version as `service.version`. For the full list of attributes, see [Monitoring](https://code.claude.com/docs/en/monitoring-usage) in the Claude Code docs.
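
`host.name` is on the resource while `session.id` is on the record, so it can help to merge the two before you query. This minimal sketch assumes that your collector exports logs in the OTLP JSON encoding, with `resourceLogs`, `scopeLogs`, and `logRecords`. The function names are hypothetical.

```python
def plain(value):
    """Unwrap an OTLP value such as {"stringValue": "x"} or an array."""
    if "arrayValue" in value:
        return [plain(item) for item in value["arrayValue"].get("values", [])]
    return next(iter(value.values()), None)


def to_dict(attributes):
    """Turn a list of OTLP key and value pairs into a dictionary."""
    return {item["key"]: plain(item["value"]) for item in attributes}


def flatten(payload):
    """Yield one dictionary per record, with resource and record attributes."""
    # Assumption: `payload` is a parsed OTLP JSON logs export.
    for resource_logs in payload.get("resourceLogs", []):
        resource = to_dict(resource_logs.get("resource", {}).get("attributes", []))
        for scope_logs in resource_logs.get("scopeLogs", []):
            for record in scope_logs.get("logRecords", []):
                yield {**resource, **to_dict(record.get("attributes", []))}
```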

Use the events to answer these questions for the period that you check:

* **Which computers have the hook**: list the `host.name` values of the `hook_registered` events whose `hook_source` is `policySettings` and whose `hook_event` is your hook's event
* **Which sessions started without the hook**: find each `session.id` that has a `managed_settings_resolved` event whose `managed_settings.trigger` is `startup`, but no `hook_registered` event for your hook. Group these sessions by `service.version`, because Claude Code versions before 2.1.336 ignore your hooks. These versions also leave out `host.name`, so use `enduser.id` or `process.owner` for them. On 2.1.336 or later, one cause of a missing hook is a computer that doesn't [accept your organization's commands](/docs/third-party/claude-desktop/admin-console-claude-code-reference#settings-that-run-commands).
* **Whether the hook ran and blocked**: take the `hook_execution_complete` events whose `hook_event` is your hook's event. For each `host.name`, total `num_success`, `num_blocking`, and `num_non_blocking_error` separately. The counts arrive as text, so convert them to numbers first.
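
The three questions can be sketched as queries. This minimal sketch assumes that each record is one dictionary that holds both its own attributes and its resource's attributes, and that the records already cover the period that you check. The function names are hypothetical.

```python
from collections import Counter, defaultdict

COUNTS = ("num_success", "num_blocking", "num_non_blocking_error")


# Assumption: each record is a flat dictionary of record and resource attributes.
def events(records, name):
    """Return the records whose `event.name` attribute is `name`."""
    return [r for r in records if r.get("event.name") == name]


def registered(records, hook_event):
    """Return the managed hook registrations for one hook event."""
    return [
        r for r in events(records, "hook_registered")
        if r.get("hook_source") == "policySettings"
        and r.get("hook_event") == hook_event
    ]


def hosts_with_hook(records, hook_event):
    """Which computers have the hook."""
    return {r["host.name"] for r in registered(records, hook_event) if "host.name" in r}


def sessions_without_hook(records, hook_event):
    """Which sessions started without the hook, grouped by version."""
    covered = {r["session.id"] for r in registered(records, hook_event)}
    by_version = defaultdict(set)
    for r in events(records, "managed_settings_resolved"):
        if r.get("managed_settings.trigger") != "startup":
            continue
        if r["session.id"] not in covered:
            by_version[r.get("service.version", "unknown")].add(r["session.id"])
    return dict(by_version)


def totals_by_host(records, hook_event):
    """Whether the hook ran and blocked, as totals per computer."""
    totals = defaultdict(Counter)
    for r in events(records, "hook_execution_complete"):
        if r.get("hook_event") == hook_event:
            for name in COUNTS:
                # The counts arrive as text.
                totals[r.get("host.name", "unknown")][name] += int(r.get(name, 0))
    return {host: dict(counts) for host, counts in totals.items()}
```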

The events have these limits:

* **A session that sends nothing doesn't appear**: this covers a developer who is signed out, and the sessions under **Which sessions send** in [Where data goes](/docs/third-party/claude-desktop/admin-console-claude-code-reference#where-data-goes). A signed-out developer's sessions run without your hooks, even on a computer that's on your list. Compare the computers in your collector with your organization's own list of computers.
* **The events don't tell your hook from the computer's own**: `hook_registered` gives only the hook's event and type, not its program. A hook from the computer's managed settings also shows `policySettings`.
* **`hook_execution_complete` counts every hook for the event together**: this includes the developer's own hooks, unless you set `allowManagedHooksOnly`
* **`num_blocking` also counts a hook that didn't run**: with `onFailure` set to `block`, a missing program or a timeout blocks the tool call
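
The comparison with your own list of computers can be a set difference. This minimal sketch assumes that each record is a dictionary with the resource's `host.name`, and that names match after you ignore case and the domain part. The function names and the result keys are hypothetical.

```python
def normalize(name):
    """Assumption: names match on the lowercase part before the first dot."""
    return name.strip().lower().split(".")[0]


def compare_hosts(inventory, records):
    """Hypothetical helper: compare your list with the names in the collector."""
    listed = {normalize(name) for name in inventory}
    seen = {normalize(r["host.name"]) for r in records if r.get("host.name")}
    return {
        "no_telemetry": sorted(listed - seen),
        "not_on_list": sorted(seen - listed),
    }
```

A computer under `no_telemetry` either sent nothing or sent records without `host.name`, as versions before 2.1.336 do.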