# How Claude Code in the terminal applies your console settings
Source: https://claude.com/docs/third-party/claude-desktop/admin-console-claude-code-reference

Look up which [Enterprise Admin Console](/docs/third-party/claude-desktop/admin-console) settings Claude Code applies in the terminal and in VS Code, how it handles credentials and gateways, how to keep managed settings beside the console, where data goes, and what the settings can't prevent.

> [!NOTE]
>
> To set up Claude Code in the terminal, see [Manage Claude Code in the terminal from the Enterprise Admin Console](/docs/third-party/claude-desktop/admin-console-claude-code).

## Console settings that Claude Code follows

This table shows the fields under **Organization settings > Desktop 3P** that Claude Code follows:

| Page | Field | Effect in the terminal |
| - | - | - |
| **Connection** | **Inference provider**, and the fields for that provider | Sends model requests to that provider or gateway, unless the provider is [Claude Platform on AWS or Claude Models on Google Cloud (Anthropic managed)](/docs/third-party/claude-desktop/admin-console#limitations) |
| **Connection** | **Model list** | `/model` in Claude Code lists your models. Developers can pick only the models on your list. |
| **Connection** | **Tier alias** and **Max effort**, on an entry in the **Model list** | Uses that model for the tier, as with `--model haiku`. Developers can't raise that model's effort above the level that you set. |
| **Capabilities** | **Disabled built-in tools** | Claude can't use the [tools](https://code.claude.com/docs/en/tools-reference) you list. Claude Code 2.1.358 and earlier don't remove a web tool that you set to [**Code only**](/docs/third-party/claude-desktop/web-tools#disabling-web-tools). |
| **Capabilities** | **Built-in tool policy** | Asks the developer before a call that matches an `ask` entry, and refuses it where nobody can answer, as in `claude -p`. `allow` entries have no effect. Requires Claude Code 2.1.339 or later. |
| **Capabilities** | **Disable bypass permissions mode** | Refuses bypass permissions mode |
| **Capabilities** | **Allow Auto mode** | When it's off, developers can't use Auto mode |
| **Capabilities** | **Allowed egress hosts** | On macOS, Linux, and WSL2, Bash commands run in the [sandbox](https://code.claude.com/docs/en/sandboxing). They can reach the hosts you list and your OpenTelemetry endpoint. They can also reach `api.anthropic.com`, unless **Block nonessential telemetry** is on. A developer can exclude a command from the sandbox in their own settings. On native Windows, or where the sandbox can't start, the list doesn't limit Bash commands. A list that has a `*` entry has no effect in the terminal. **Package managers**, **Public web pages (web fetch)**, and other entries that are [objects](/docs/third-party/claude-desktop/web-tools#open-public-pages-or-package-sites) have no effect in the terminal either. If the list holds only object entries, it doesn't turn the sandbox on, so Bash commands can reach every host. |
| **Capabilities** | **Block reads outside working directories** | Claude's file tools can't read files outside the session's working directories. Claude Code asks before a Bash command that names such a path. |
| **Capabilities** | **Enable tool search** | At a gateway, Claude Code uses [MCP tool search](/docs/third-party/claude-desktop/gateway-requirements#mcp-tool-search) unless this is off. Requires Claude Code 2.1.359 or later. |
| **Capabilities** | **Skip WebFetch domain check** | Skips the [domain safety check](https://code.claude.com/docs/en/data-usage#webfetch-domain-safety-check) |
| **Capabilities** | **Disable bundled skills and workflows** | Turns off the bundled skills and workflows |
| **Connectors** | **Allowed plugin MCP servers** | Connects only to remote MCP servers whose URL matches an entry, apart from built-in servers and the computer's managed servers. Ignores the servers in developers' and projects' settings. |
| **Connectors** | **Blocked plugin MCP servers** | Doesn't connect to remote MCP servers whose URL matches an entry, including ones that developers add themselves |
| **Connectors** | **MCP tool call timeout** | Sets the default time limit for an MCP tool call |
| **Connectors** | **Managed MCP servers** | Not added in the terminal. Each entry's **Tool policy** applies to a plugin's MCP server with the same name or URL. |
| **Connectors** | **Allow local MCP servers** | When it's off, Claude Code doesn't start the local (stdio) MCP servers that developers, projects, and plugins add, including plugins from your **Plugin marketplaces**. In sessions that use the developer's sign-in to your organization, Claude Code also follows the switch in VS Code, in `claude -p` scripts, and in Agent SDK apps. The switch doesn't cover servers that Claude Code reaches at a URL, including a `localhost` address. Requires Claude Code 2.1.335 or later. For exceptions and earlier versions, see [Keep a local MCP server running](#keep-a-local-mcp-server-running). |
| **Plugins** | **Plugin marketplaces** | `/plugin` in Claude Code lists your marketplaces as `offered by your organization`. It skips some, such as ones that need a helper script or that set [a level for each plugin](/docs/third-party/claude-desktop/plugin-marketplaces#set-a-level-for-each-plugin). Developers can't use the plugin directory (`/plugin directory`), and plugins installed from it don't load. |
| **Plugins** | **Organization plugin settings** | On a plugin's MCP server with that **Server name**, Claude can't use a tool set to **Blocked**. Claude Code asks before it uses a tool set to **Ask each time**. If **Managed MCP servers** has an entry with the same name, Claude Code uses only that entry's **Tool policy**, even if the entry has no policy. In that case, set **Blocked** and **Ask each time** in that entry's **Tool policy**. |
| **Telemetry & updates** | **Block essential telemetry** | Sends no [error reports](https://code.claude.com/docs/en/data-usage#telemetry-services) |
| **Telemetry & updates** | **Block nonessential telemetry** | Turns off automatic updates and `/feedback` |
| **Telemetry & updates** | **OTLP endpoint** and the other OTLP fields | Sends OpenTelemetry data to [your collector](#where-data-goes). **Desktop telemetry export level** has no effect in the terminal. In Claude Code 2.1.339 and later, **Telemetry attribute length limit** sets the [content length limit](/docs/third-party/claude-desktop/telemetry-export#content-length-limit). This value replaces a limit that the developer or the computer sets. While this field is set, prompts, `tool_parameters`, and tool errors have no length limit, even if the computer sets one. Earlier versions ignore this field. |
| **Appearance** | **End-user attribution** | When it's off, the data sent to your collector leaves out `enduser.id` |

If you block an MCP server that the developer added and that's already running, the server keeps answering in that session. If you turn off **Allow local MCP servers** while a local server from the developer's or the project's settings is running, the server keeps running until the session ends.
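
The **Allowed egress hosts** row has several exceptions, so it can help to see them as one decision. This is a minimal sketch of the rules in the table, not Claude Code's implementation. The function name, the platform labels, and the host names are hypothetical. It leaves out commands that a developer excludes from the sandbox.

```python
SANDBOX_PLATFORMS = {"macos", "linux", "wsl2"}  # Hypothetical labels


def terminal_egress(entries, platform, sandbox_can_start=True,
                    otlp_host=None, block_nonessential=False):
    """Return the hosts that Bash commands can reach, or None if the list sets no limit."""
    # Object entries have no effect in the terminal, so keep only host strings.
    hosts = [entry for entry in entries if isinstance(entry, str)]
    if not hosts or "*" in hosts:
        return None
    # On native Windows, or where the sandbox can't start, the list limits nothing.
    if platform not in SANDBOX_PLATFORMS or not sandbox_can_start:
        return None
    reachable = set(hosts)
    if otlp_host:
        reachable.add(otlp_host)
    # api.anthropic.com is reachable unless Block nonessential telemetry is on.
    if not block_nonessential:
        reachable.add("api.anthropic.com")
    return sorted(reachable)


print(terminal_egress(["git.example.com"], "linux"))
# ['api.anthropic.com', 'git.example.com']
print(terminal_egress(["git.example.com", "*"], "linux"))
# None
```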

### Keep a local MCP server running

To keep a local server running while **Allow local MCP servers** is off, add the server to an `allowedMcpServers` list in the [JSON](#claude-code-settings-as-json) on the **Claude Code** page. Before you edit the JSON, check whether any of these cases applies to you:

* **A list in the computer's managed settings**: the list in your JSON replaces the computer's `allowedMcpServers` list. Copy the computer's entries into your JSON, and don't add a `serverUrl` entry of `*`, which allows every remote server. Write each local server as a `serverCommand` entry. Once the list in your JSON has a `serverCommand` entry, a `serverName` entry doesn't match a local server.
* **Allowed plugin MCP servers**: if you filled in this field on the **Connectors** page, Claude Code ignores the list in your JSON, and the local server doesn't start
* **Mods**: a developer's [mod](https://code.claude.com/docs/en/plugins/mods/overview) can't add tools while your JSON has `allowedMcpServers`
* **A hook's check on tool calls**: a [hook](https://code.claude.com/docs/en/hooks#block-the-action-when-a-hook-fails) can check tool calls through a local MCP server. While that server isn't running, the check doesn't run. If the hook sets `onFailure` to `block`, Claude Code then refuses every call that the hook matches. Otherwise, calls run without a prompt if the permission rules or the permission mode allows them. Interactive terminal sessions [start in Auto mode by default](https://code.claude.com/docs/en/permission-modes#which-mode-a-session-starts-in), unless **Allow Auto mode** is off. To keep the check, add the server's command to the list in your JSON.

Add the server's [exact command and arguments](https://code.claude.com/docs/en/managed-mcp#how-servercommand-entries-match) to the JSON, as in this example:

```json
{
  "allowManagedMcpServersOnly": true,
  "allowedMcpServers": [
    { "serverCommand": ["node", "/opt/example/mcp-server.js"] },
    { "serverUrl": "*" }
  ]
}
```

After a developer who has that server starts a new session, the server appears in `/mcp` in Claude Code. Adjust the example for these cases:

* **Remote servers**: the `serverUrl` entry allows every remote server that you haven't blocked. To allow only some remote servers, replace `*` with their URLs, one entry for each. If the computer's managed settings have their own `allowedMcpServers` list, leave out the `*` entry. Without the `*` entry, the remote servers that developers, projects, and plugins add connect only if they're on the list.
* **A plugin's server**: write the command with the full path to the [plugin's folder](https://code.claude.com/docs/en/plugins/loading#find-plugins-on-disk), which is in each developer's home folder by default. On macOS and Linux, begin the path with `${HOME}`. On Windows, use forward slashes, and begin the path with `C:/Users/${USERNAME}` if that path matches the home folder exactly. An entry that uses `${CLAUDE_PLUGIN_ROOT}` doesn't match. The path includes the plugin's version, so update the entry when the plugin updates.
* **Versions 2.1.331 to 2.1.334**: Claude Code ignores **Allow local MCP servers**, but it follows your JSON. The example stops the other local servers that developers, projects, and plugins add. To also stop the server on your list, keep only `serverUrl` entries in the list.
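
Because a plugin's path differs by operating system and changes with each plugin version, you may prefer to generate the JSON. This sketch builds one `serverCommand` entry for macOS and Linux, one for Windows, and one named remote server in place of `*`. The function name, the plugin path, the `node` command, and the URL are hypothetical, so replace them with the real values from a developer's computer.

```python
import json


def plugin_entry(platform, path_in_home):
    """Build a serverCommand entry for a plugin's server below the home folder."""
    if "${CLAUDE_PLUGIN_ROOT}" in path_in_home:
        raise ValueError("An entry that uses ${CLAUDE_PLUGIN_ROOT} doesn't match")
    home = "C:/Users/${USERNAME}" if platform == "windows" else "${HOME}"
    # Windows entries need forward slashes too.
    path = path_in_home.replace("\\", "/")
    return {"serverCommand": ["node", f"{home}/{path}"]}  # Assumption: a Node server


# Hypothetical path. It includes the version, so it changes when the plugin updates.
server_path = "example-plugins/my-plugin/1.2.0/server.js"

settings = {
    "allowManagedMcpServersOnly": True,
    "allowedMcpServers": [
        plugin_entry("macos-or-linux", server_path),
        plugin_entry("windows", server_path),
        {"serverUrl": "https://mcp.example.com/mcp"},  # Hypothetical remote server
    ],
}

print(json.dumps(settings, indent=2))
```

The script writes `${HOME}` and `${USERNAME}` as literal text, so the variables reach the JSON unexpanded.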

If you turn **Allow local MCP servers** back on, your JSON still applies, and local servers that aren't on your list stay stopped.
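
The rules in this section can be sketched as one check for whether a local server from a developer, a project, or a plugin starts. This is a rough model for Claude Code 2.1.335 and later on a computer with no managed settings, and the function and parameter names are hypothetical. It assumes a list that holds only `serverCommand` and `serverUrl` entries, and it compares commands without expanding variables such as `${HOME}`.

```python
def local_server_starts(command, allow_local, json_list=None, plugin_allowlist_filled=False):
    """Return True if a local (stdio) server with this command would start."""
    # With Allowed plugin MCP servers filled in, the list in the JSON is ignored,
    # and the local server doesn't start.
    if plugin_allowlist_filled:
        return False
    # With no list in the JSON and no managed settings on the computer, the switch decides.
    if json_list is None:
        return allow_local
    # With a list, the exact command and arguments must match, whether the switch is on or off.
    commands = [entry["serverCommand"] for entry in json_list if "serverCommand" in entry]
    return command in commands


allowed = [
    {"serverCommand": ["node", "/opt/example/mcp-server.js"]},
    {"serverUrl": "*"},
]

print(local_server_starts(["node", "/opt/example/mcp-server.js"], False, allowed))  # True
print(local_server_starts(["node", "/opt/example/other.js"], True, allowed))  # False
```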

## Claude Code settings as JSON

The JSON on the **Claude Code** page has the same format as `managed-settings.json`, but Claude Code applies only a fixed list of its settings. For what the JSON can't do, and how to enter it, see [Add Claude Code settings as JSON](/docs/third-party/claude-desktop/admin-console-claude-code#add-claude-code-settings-as-json).

### Settings that Claude Code applies

This table shows the main settings that Claude Code applies. For what each one does, see the [settings reference](https://code.claude.com/docs/en/settings-reference).

| Settings | Applied when the value is |
| - | - |
| `permissions.deny`, `permissions.ask` | A list of rules |
| `hooks`, `statusLine` | Any value that `managed-settings.json` takes, on a [computer that accepts your organization's commands](#settings-that-run-commands) |
| `permissions.disableBypassPermissionsMode`, `permissions.disableAutoMode` | `"disable"` |
| `permissions.blockReadsOutsideWorkingDirectories` | `true` |
| `deniedModels`, `maxEffortLevel` | A list of models for `deniedModels`, an effort level for `maxEffortLevel` |
| `deniedMcpServers`, `disabledMcpjsonServers`, `allowedMcpServers`, `allowManagedMcpServersOnly` | A list for the first three, `true` for `allowManagedMcpServersOnly`, which applies only with an `allowedMcpServers` list |
| `blockedMarketplaces` | A list of marketplace sources. An entry that gives only a name blocks nothing. |
| `strictKnownMarketplaces`, `autoMemoryEnabled`, `claudeMd` | A list of marketplace sources for `strictKnownMarketplaces`, `false` for `autoMemoryEnabled`, text for `claudeMd`. Requires Claude Code 2.1.359 or later. |
| `allowManagedHooksOnly`, `disableAllHooks` | `true` |
| Switches such as `disableWorkflows`, `disableBundledSkills`, `disableSkillShellExecution`, and `disableClaudeAiConnectors` | `true` |
| `sandbox.filesystem.denyRead`, `sandbox.filesystem.denyWrite`, `sandbox.network.deniedDomains`, `sandbox.allowUnsandboxedCommands`, `sandbox.autoAllowBashIfSandboxed` | A list for the first three, `false` for the last two |
| Variables in `env` that turn off a feature or telemetry to Anthropic, such as `DISABLE_TELEMETRY` and `CLAUDE_CODE_DISABLE_BACKGROUND_TASKS` | `1` or `true` |
| `CLAUDE_CODE_ENABLE_TELEMETRY` and the `OTEL_LOG_` variables in `env`, which can only turn OpenTelemetry or some of its logging off | `0` or `false` |
| `OTEL_RESOURCE_INCLUDE_HOST` in `env`, which adds [the computer's name](#where-data-goes) to OpenTelemetry data | `1` or `true`, `0` or `false` |
| Timeouts and size limits in `env`, such as `BASH_MAX_TIMEOUT_MS` | A whole number |
| `companyAnnouncements` | A list of text |

Claude Code ignores every setting that isn't on its list, such as `permissions.allow`, `permissions.defaultMode`, `model`, `forceLoginOrgUUID`, `requiredMinimumVersion`, and `cleanupPeriodDays`. It also ignores a switch that loosens a limit, such as `disableWorkflows: false`.
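
If you copy an existing `managed-settings.json` into the console, a short check can flag settings that won't apply. This sketch knows only the names on this page, so it isn't a complete list of what Claude Code ignores. The function names and the sample values are hypothetical.

```python
import json

# Only the ignored settings that this page names, not the full set.
IGNORED = {
    "permissions.allow", "permissions.defaultMode", "model",
    "forceLoginOrgUUID", "requiredMinimumVersion", "cleanupPeriodDays",
}
# Switches that apply when true. A value of false would loosen a limit, so it's ignored.
TRUE_ONLY = {
    "disableWorkflows", "disableBundledSkills", "disableSkillShellExecution",
    "disableClaudeAiConnectors", "allowManagedHooksOnly", "disableAllHooks",
    "permissions.blockReadsOutsideWorkingDirectories",
}


def flatten(settings, prefix=""):
    """Yield (dotted.path, value) pairs for nested settings."""
    for key, value in settings.items():
        if isinstance(value, dict):
            yield from flatten(value, f"{prefix}{key}.")
        else:
            yield f"{prefix}{key}", value


def find_ignored(text):
    """Return the paths in the JSON text that Claude Code would ignore."""
    return [
        path for path, value in flatten(json.loads(text))
        if path in IGNORED or (path in TRUE_ONLY and value is False)
    ]


# Hypothetical JSON for the Claude Code page.
sample = """{
  "permissions": {"deny": ["WebFetch"], "allow": ["Bash"]},
  "model": "haiku",
  "disableWorkflows": false
}"""

print(find_ignored(sample))
# ['permissions.allow', 'model', 'disableWorkflows']
```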

Some settings have conditions:

* **Sandbox settings**: these apply when the sandbox is on. Your JSON can't turn it on, but **Allowed egress hosts**, the computer's managed settings, or a developer's own settings can.
* **OpenTelemetry export**: your JSON can't turn the export on. To turn it on, fill in **OTLP endpoint** on the **Telemetry & updates** page. See [Where data goes](#where-data-goes).
* **`permissions.ask`**: if a developer sets `sandbox.autoAllowBashIfSandboxed` to `true`, a `Bash` rule with no pattern, such as `Bash` or `Bash(*)`, stops asking for sandboxed commands. To keep the rule asking, set that key to `false` in your JSON.
* **A switch or a group with a value that Claude Code can't read**, such as `"disableBypassPermissionsMode": "allow"` in `permissions`: for most of these, Claude Code applies the strictest value. In this example, bypass permissions mode stays blocked for every developer until you correct the value.
* **A deny setting that isn't a list**, such as `"deniedModels": 5`: it denies nothing
* **A setting that a group's policy also sets**: in the JSON, lists such as `permissions.deny` add together, so a policy can't remove an organization-wide deny rule. A single value, or the whole `allowedMcpServers` list, comes from the highest-ranked policy that sets it. For most console fields, the value in a policy replaces the organization-wide value. For **Plugin marketplaces**, a policy can instead [add marketplaces to the organization-wide list](/docs/third-party/claude-desktop/admin-console#per-group-permission-policies) for its group.
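
The way the JSON combines across group policies can be sketched as a layered merge. This is a model of the rule above, not Claude Code's code. The organization-wide JSON ranks below every policy, and the sketch writes keys as flat dotted names. The function name and the sample values are hypothetical.

```python
def merge_json(org_wide, policies):
    """Merge JSON layers. `policies` is ordered from highest rank to lowest."""
    merged = {}
    # The organization-wide JSON is the lowest-ranked layer.
    for layer in [*policies, org_wide]:
        for key, value in layer.items():
            if key not in merged:
                # The first layer that sets a key is the highest-ranked one.
                merged[key] = list(value) if isinstance(value, list) else value
            elif (key != "allowedMcpServers"
                  and isinstance(value, list) and isinstance(merged[key], list)):
                # Other lists add together, so a lower layer's rules survive.
                merged[key] += value
    return merged


# Hypothetical values, with flat keys for brevity.
org = {
    "permissions.deny": ["WebFetch"],
    "maxEffortLevel": "high",
    "allowedMcpServers": [{"serverUrl": "*"}],
}
contractors = {
    "permissions.deny": ["WebSearch"],
    "maxEffortLevel": "medium",
    "allowedMcpServers": [{"serverUrl": "https://mcp.example.com/mcp"}],
}

result = merge_json(org, [contractors])
print(result["permissions.deny"])  # ['WebSearch', 'WebFetch']
print(result["maxEffortLevel"])  # medium
```

In this example, the group keeps the organization-wide deny rule, but its `allowedMcpServers` list replaces the organization-wide list whole.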

### Settings that run commands

`hooks` and `statusLine` run commands on the developer's computer. Claude Code applies the two settings as managed settings and doesn't ask the developer first. To enter them, see [Add hooks and a status line as JSON](/docs/third-party/claude-desktop/admin-console-claude-code-hooks#add-hooks-and-a-status-line-as-json).

The two settings require Claude Code 2.1.336 or later. Earlier versions ignore them and still use your connection.

A computer applies the two settings only if it accepts your organization's commands:

* **A computer with no managed settings, or whose managed settings don't name your organization in `forceLoginOrgUUID`**: the computer accepts your organization's commands in a user account if no other organization's commands ran in that account in the last 30 days. `allowedAdminConsoleOrgUUIDs` doesn't change this.
* **A computer whose managed settings name your organization in `forceLoginOrgUUID`**: the computer accepts your organization's commands
* **A computer that doesn't accept your organization's commands**: neither setting applies. `/status` in Claude Code says that Claude Code `runs commands only from the organization whose commands ran here first`. If your JSON sets `hooks`, Claude Code also doesn't use your connection at the next start. In that case, Claude Code doesn't start unless the developer or the computer sets a provider, and the message that it shows names the same cause.

A computer also applies the **Helper script**, **AWS profile name**, **AWS config directory**, **GCP credentials file path**, and **OTLP headers helper script** fields only if it accepts your organization's commands.
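
These rules can be sketched as two checks: whether a user account accepts your commands, and what happens at the next start. The function names, the organization IDs, and the dates are hypothetical. The sketch leaves out the helper script and credential fields.

```python
from datetime import date, timedelta


def accepts_commands(org_id, force_login_orgs, other_org_last_ran, today):
    """Return True if this user account accepts commands from org_id."""
    if org_id in force_login_orgs:
        return True
    if other_org_last_ran is None:
        return True
    # No other organization's commands ran in the last 30 days.
    return today - other_org_last_ran > timedelta(days=30)


def next_start(accepts, json_sets_hooks, local_provider_set):
    """Describe what the next start uses. Ignores the helper script and credential fields."""
    if accepts or not json_sets_hooks:
        return "your connection"
    return "local provider" if local_provider_set else "doesn't start"


today = date(2025, 3, 20)  # Hypothetical dates and IDs
accepts = accepts_commands("org-new", [], date(2025, 3, 1), today)
print(accepts)  # False
print(next_start(accepts, json_sets_hooks=True, local_provider_set=False))  # doesn't start
```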

If your company moves developers to a new organization, their computers can keep accepting the earlier organization's commands for up to 30 days. To make a computer accept the new organization sooner, do one of these. The change applies the next time Claude Code starts.

* **Name the new organization in `forceLoginOrgUUID`**: add it to the computer's managed settings, as described in [Keep managed settings beside the console](#keep-managed-settings-beside-the-console). On a computer that also runs Claude Desktop on your provider, put `"parentSettingsBehavior": "merge"` next to it.
* **Delete the file `~/.claude/state/hybrid-organization-lock.json`**: delete it in the developer's user account on the computer
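
Both options can be scripted. This minimal sketch shows one function for each, and you need only one of them. The function names and the organization ID are hypothetical.

```python
import json
from pathlib import Path


def name_new_org(managed_settings, org_id, runs_claude_desktop):
    """Option 1: return a copy of the managed settings that names the new organization."""
    updated = dict(managed_settings)
    existing = updated.get("forceLoginOrgUUID")
    if existing is None:
        updated["forceLoginOrgUUID"] = org_id
    else:
        # If the setting already holds another organization's ID, list both.
        ids = existing if isinstance(existing, list) else [existing]
        updated["forceLoginOrgUUID"] = ids if org_id in ids else [*ids, org_id]
    if runs_claude_desktop:
        updated["parentSettingsBehavior"] = "merge"
    return updated


def delete_lock(home):
    """Option 2: delete the lock file below `home`. Return True if the file existed."""
    lock = Path(home) / ".claude" / "state" / "hybrid-organization-lock.json"
    if not lock.exists():
        return False
    lock.unlink()
    return True


# Hypothetical organization ID.
new_settings = name_new_org({}, "00000000-0000-0000-0000-000000000000", True)
print(json.dumps(new_settings, indent=2))
```

To use the second option, call `delete_lock(Path.home())` as the developer's user, because the file is in that user's home folder.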

For precedence and the limits of the sandbox, see [How hooks and the status line combine with other settings](/docs/third-party/claude-desktop/admin-console-claude-code-hooks#how-hooks-and-the-status-line-combine-with-other-settings).

## Credentials and gateways

While a terminal uses your connection, the developer's own Claude login or API key doesn't go to the gateway. Check these settings before developers sign in:

* **Helper scripts**: Claude Code checks the **Helper script** on your **Connection** page and the **OTLP headers helper script** on your **Telemetry & updates** page before it runs them. To install them, see [Install the helper for Claude Code in the terminal](/docs/third-party/claude-desktop/credential-helper#install-the-helper-for-claude-code-in-the-terminal).
* **A gateway or base URL that Claude Code can't use**: Claude Code in the terminal doesn't use your connection if, for example, the **Helper script** is missing from the computer, or the sign-in flow of your gateway or Amazon Bedrock proxy is `broker` and you haven't [allowed browser sign-in](/docs/third-party/claude-desktop/entra-broker#allow-browser-sign-in-where-your-gateway-uses-the-entra-broker). `/status` in Claude Code names the setting.
  * The session then uses the provider and the credentials that are set on the computer. These can be the developer's own Claude login or API key, even when `ANTHROPIC_BASE_URL` on the computer is your gateway's address.
  * If nothing on the computer sets a provider, Claude Code doesn't start. In that case, it doesn't send prompts to the Anthropic API with the developer's own login or key.
* **In-app Workforce Identity or Entra ID sign-in with the `broker` flow**: Claude Code in the terminal can't use the OS identity broker. Until you [allow browser sign-in](/docs/third-party/claude-desktop/entra-broker#allow-browser-sign-in-where-your-gateway-uses-the-entra-broker), Claude Code uses your connection, and the developer's own Google Cloud or Azure credentials sign model requests. To confirm this case, check the [`/status` rows](#status-rows-for-in-app-sign-in). After you allow browser sign-in, Claude Code 2.1.345 and later signs developers in with the browser, as described in [Prepare in-app sign-in to your cloud provider](/docs/third-party/claude-desktop/admin-console-claude-code#prepare-in-app-sign-in-to-your-cloud-provider).
* **Gateway-managed Claude Code**: if the console doesn't show this switch, it's off. With an identity provider, the switch changes nothing in a terminal. If the switch is on with **Interactive sign-in** and no identity provider, a provider that the developer or the computer set stays in use until the developer runs `/login` in Claude Code. After that, the session follows the gateway's own settings, and none of your console settings apply. In that setup, on a computer whose `forceLoginOrgUUID` lists your organization, Claude Code doesn't sign in to the gateway. It refuses prompts there unless the developer or the computer set a provider or `ANTHROPIC_BASE_URL`.
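
The `broker` flow has a different result for a gateway than for in-app cloud sign-in. This sketch models that difference for Claude Code 2.1.345 and later. The function name, the parameters, and the labels are hypothetical. It covers only the two example causes of an unusable connection, and it leaves out **Gateway-managed Claude Code**.

```python
def request_route(in_app_cloud_sign_in, flow, browser_allowed,
                  helper_missing=False, local_provider_set=False):
    """Return (where requests go, what signs them), or None if Claude Code doesn't start."""
    broker_blocked = flow == "broker" and not browser_allowed
    if in_app_cloud_sign_in:
        # The connection stays in use. Only the credential changes.
        signer = "developer's cloud credentials" if broker_blocked else "in-app sign-in"
        return ("your connection", signer)
    # The list above gives these two causes as examples.
    if helper_missing or broker_blocked:
        if local_provider_set:
            return ("computer's provider", "computer's credentials")
        return None
    return ("your connection", "connection's credential")


print(request_route(True, "broker", browser_allowed=False))
# ('your connection', "developer's cloud credentials")
print(request_route(False, "broker", browser_allowed=False))
# None
```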

## In-app sign-in to your cloud provider

Claude Code can sign developers in with in-app Google, Workforce Identity, or Entra ID sign-in. For the versions and the setup, see [Prepare in-app sign-in to your cloud provider](/docs/third-party/claude-desktop/admin-console-claude-code#prepare-in-app-sign-in-to-your-cloud-provider).

### What in-app sign-in changes for developers

A developer who is signed in to your organization gets these changes with the first Claude Code version that supports your in-app sign-in. If the sign-in flow is `broker`, the developer gets these changes once you allow browser sign-in in place of the broker and the developer has Claude Code 2.1.345 or later. In both cases, tell developers before the changes reach them. If developers already sign in to your organization, send them steps 1 and 7 of the text in [Send developers the sign-in instructions](/docs/third-party/claude-desktop/admin-console-claude-code#send-developers-the-sign-in-instructions).

* **Claude Code refuses each prompt until the developer signs in with your in-app sign-in**: the developer runs `/login` in Claude Code. Developers who use VS Code run `claude auth login --organization-gateway` in a terminal instead. See [In-app sign-in messages](#in-app-sign-in-messages).
* **The developer's own cloud credentials don't sign model requests**: for Google Cloud, these are credentials such as a `gcloud` login or a key file. For Microsoft Foundry, these are credentials such as an `az login`, or a Microsoft Foundry key or a service principal in the developer's shell. Earlier Claude Code versions use these credentials to sign model requests.
* **Commands, hooks, and MCP servers don't use the in-app sign-in**: for Google Cloud, they use the developer's own Google Cloud credentials, if there are any
* **The browser sign-in switch**: on Claude Code versions that support your in-app sign-in, the developer's own credentials sign model requests if the sign-in flow is `broker` and the **Allow Claude Code to sign in with the browser instead of the Entra broker** switch is off. As long as you don't change **Credential kind**, no other console setting lets those credentials sign model requests.
* **Your OpenTelemetry collector**: with in-app Workforce Identity or Entra ID sign-in, Claude Code 2.1.345 and later changes what it sends to your collector
  * **`enduser.id`**: unless **End-user attribution** is off, `enduser.id` holds the name from the in-app sign-in if its token names the developer, and otherwise the email address of the developer's Claude account. Claude Code sets `enduser.id` when it starts, so after a developer's first `/login`, the name appears from the next start. While developers use their own credentials, `enduser.id` holds the email address of the developer's Claude account. See [The developer's identity](#where-data-goes).
  * **A token, if Collector authentication is Reuse the inference credential**: Claude Code sends the developer's Google Cloud or Azure access token to your collector. While developers use their own credentials, your collector gets no token. See [A token, if you choose to send one](#where-data-goes).
* **A computer that must keep its own credentials, such as a CI runner**: set the credential in managed settings that also name your organization. Without your organization's ID, the computer ignores your console completely. See [Keep managed settings beside the console](#keep-managed-settings-beside-the-console) and [A cloud credential beside an in-app sign-in](#managed-settings-that-conflict-with-the-console).
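
What your collector receives can be sketched as two small rules, for Claude Code 2.1.345 and later with in-app Workforce Identity or Entra ID sign-in. The function names, the parameters, and the sample identities are hypothetical. The sketch assumes that `enduser.id` holds the account's email address in a session that started before the developer's first `/login`.

```python
def enduser_id(attribution_on, signed_in_at_start, token_name, account_email):
    """Return the enduser.id value, or None if the data leaves it out."""
    if not attribution_on:
        return None
    # The value is set at start, so a later /login shows from the next start.
    if signed_in_at_start and token_name:
        return token_name
    # Assumption: this also covers the session before the first /login.
    return account_email


def collector_gets_token(reuse_inference_credential, uses_in_app_sign_in):
    """Return True if the collector receives the developer's cloud access token."""
    return reuse_inference_credential and uses_in_app_sign_in


# Hypothetical identities.
print(enduser_id(True, True, "dev@corp.example", "dev@example.com"))  # dev@corp.example
print(enduser_id(True, True, None, "dev@example.com"))  # dev@example.com
print(collector_gets_token(True, False))  # False
```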

### In-app sign-in messages

Developers can see these messages with in-app sign-in. For other messages, see [What developers see at sign-in](/docs/third-party/claude-desktop/admin-console-claude-code#what-developers-see-at-sign-in).

* **`You are not signed in to Google Cloud` or `You are not signed in to Microsoft Foundry`**: the developer signs in a second time, with `/login` in Claude Code. Developers who use VS Code run `claude auth login --organization-gateway` in a terminal instead. Until the developer signs in, Claude Code refuses each prompt with this message, including in `claude -p`. The step is the same if the message begins with one of these:
  * `Your sign-in to Google Cloud has ended`
  * `Your sign-in to Microsoft Foundry has ended`
  * `The request to renew your sign-in to Google Cloud was refused`
  * `The request to renew your sign-in to Microsoft Foundry was refused`
* **`Enter this code on the page`, and then `Continue as` with an account**: if **Entra ID sign-in flow** is `device-code` or empty, Claude Code shows a code, and the developer enters the code on Microsoft's page in the browser. Claude Code then shows the account that signed in and asks the developer to confirm it. If Microsoft's token doesn't name the account, Claude Code asks `Did your browser just confirm that you approved this sign-in?` instead.

  The developer selects **Yes, continue** only if the account is the developer's own, or, where Claude Code shows no account, only if the developer entered the code themselves. Otherwise, the developer selects **No, cancel**. **No, cancel** is preselected, so Enter alone cancels the sign-in. In `claude auth login --organization-gateway`, the developer types `y` and presses Enter in place of **Yes, continue**, and presses Enter alone in place of **No, cancel**. Claude Code saves nothing before the developer confirms.
* **`one of these is missing, too long, or can't be used`**: after the colon, the message names the settings to check. Correct the matching fields on the **Connection** page. Until you correct the fields, Claude Code refuses each prompt. Claude Code accepts a client ID of up to 512 characters, and scopes of up to 512 characters each. Versions before 2.1.345 accept a client ID of up to 128 characters and scopes of up to 512 characters in total.
  * **`clientId, clientSecret, scopes`**: fill in **Google OAuth client ID** and **Google OAuth client secret**, and check **Google OAuth scopes**
  * **`audience, userProject, authFlow, oidc`**: fill in **Workforce Identity audience**, in the form `//iam.googleapis.com/locations/global/workforcePools/POOL/providers/PROVIDER`. In **Workforce Identity IdP (OIDC)**, fill in **Client ID**, and either **Issuer URL** or both **Authorization URL** and **Token URL**. Each address starts with `https://`. If you filled in **Workforce Identity billing project**, check that it's a Google Cloud project ID or project number.
  * **`tenantId, clientId, authFlow`**: fill in **Entra ID tenant ID** and **Entra ID client ID**. The tenant ID is the **Directory (tenant) ID** of your app registration.
* **`Google Cloud refused this sign-in. Ask your admin to check the Workforce Identity settings.`**: the developer signed in at your identity provider, but Google Cloud refused to exchange the identity provider's ID token for a Google Cloud token. Check **Workforce Identity audience** and **Workforce Identity billing project** on the **Connection** page against your workforce pool and its provider in Google Cloud. Also check that the provider in Google Cloud has the same client ID as **Client ID** in **Workforce Identity IdP (OIDC)**.
* **`Microsoft Entra ID refused the sign-in (AADSTS7000218)`**: Claude Code shows this message with the `device-code` flow, which requires **Allow public client flows**. In your Entra app registration, under **Authentication**, set **Allow public client flows** to **Yes**.
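
You can check the length limits and the Workforce Identity fields before you save them. This is a minimal sketch of the rules above, not the validation that Claude Code runs. The function names and the sample values are hypothetical.

```python
import re

AUDIENCE = re.compile(
    r"//iam\.googleapis\.com/locations/global/workforcePools/[^/]+/providers/[^/]+"
)


def check_lengths(client_id, scopes, version):
    """Return the fields that are too long for a version such as (2, 1, 345)."""
    if version >= (2, 1, 345):
        client_ok = len(client_id) <= 512
        scopes_ok = all(len(scope) <= 512 for scope in scopes)
    else:
        client_ok = len(client_id) <= 128
        # Earlier versions accept scopes of up to 512 characters in total.
        scopes_ok = sum(len(scope) for scope in scopes) <= 512
    return [name for name, ok in (("clientId", client_ok), ("scopes", scopes_ok)) if not ok]


def check_workforce(audience, client_id, issuer=None, auth_url=None, token_url=None):
    """Return the problems in the Workforce Identity fields."""
    problems = []
    if not AUDIENCE.fullmatch(audience):
        problems.append("audience format")
    if not client_id:
        problems.append("client ID missing")
    if not issuer and not (auth_url and token_url):
        problems.append("issuer, or both URLs, missing")
    if any(url and not url.startswith("https://") for url in (issuer, auth_url, token_url)):
        problems.append("address isn't https://")
    return problems


# Hypothetical pool, provider, client ID, and issuer.
audience = "//iam.googleapis.com/locations/global/workforcePools/my-pool/providers/my-idp"
print(check_workforce(audience, "my-client", issuer="https://idp.example.com"))  # []
print(check_lengths("c" * 200, ["openid", "email"], (2, 1, 344)))  # ['clientId']
```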

### Status rows for in-app sign-in

To confirm an in-app sign-in, ask a developer to run `/status` in Claude Code, and check these rows:

* **Google Cloud sign-in**, if you use in-app Google sign-in: the row shows `signed in`, `accounts.google.com`, and the developer's Google account. If you filled in **Google OAuth scopes**, the row shows the account if your scopes include `openid` and `email`.
* **Google Cloud sign-in**, if Claude Code signs developers in with in-app Workforce Identity sign-in: the row shows `signed in` and your identity provider's host. The row also shows the developer's sign-in name, if the ID token from your identity provider has an `email`, `preferred_username`, `upn`, or `unique_name` claim.
* **Microsoft Foundry sign-in**, if Claude Code signs developers in with in-app Entra ID sign-in: the row shows `signed in` and `login.microsoftonline.com`. The row also shows the developer's Microsoft Entra ID account, if Microsoft's access token names the account.
* **No Google Cloud sign-in or Microsoft Foundry sign-in row**, if the sign-in flow of in-app Workforce Identity or Entra ID sign-in is `broker` and you haven't allowed browser sign-in in place of the broker: the developer's own credentials sign model requests, and the **Managed settings (remote)** row says `your admin can allow browser sign-in on the admin console's Claude Code page`
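
If the Workforce Identity row shows no sign-in name, you can check which of the four claims your identity provider issues. This sketch assumes that the ID token is a standard three-part JWT that you got from a test sign-in. It reads the payload without verifying the signature, so it's for inspection only. The function name and the sample token are hypothetical.

```python
import base64
import json

NAME_CLAIMS = ("email", "preferred_username", "upn", "unique_name")


def name_claims(id_token):
    """Return the name claims that have a value. Doesn't verify the signature."""
    payload = id_token.split(".")[1]  # Assumption: header.payload.signature
    payload += "=" * (-len(payload) % 4)  # JWTs drop the base64 padding
    claims = json.loads(base64.urlsafe_b64decode(payload))
    return [claim for claim in NAME_CLAIMS if claims.get(claim)]


# Hypothetical token, built here so that the example runs without a real one.
raw = json.dumps({"sub": "123", "upn": "dev@example.com"}).encode()
body = base64.urlsafe_b64encode(raw).decode().rstrip("=")
sample_token = f"header.{body}.signature"

print(name_claims(sample_token))  # ['upn']
```

An empty result suggests that the row can show only `signed in` and your identity provider's host.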

## Keep scheduled jobs and CI jobs running

A job that runs under a developer's sign-in can't start Claude Code after [the sign-in ends](/docs/third-party/claude-desktop/admin-console-claude-code#when-a-sign-in-ends). The job gets the same message as a developer, and exit code 1. With Claude Code 2.1.347 and later, the job's output [shows the sign-in's end date in advance](/docs/third-party/claude-desktop/admin-console-claude-code#warnings-before-a-sign-in-ends).

To keep such a job running, run `claude auth login` again in the job's account about every three weeks. Alternatively, run `claude auth logout` in that account, and run the job without the sign-in, with a provider and managed settings on its computer.

In-app sign-in adds these cases:

* **Where Claude Code signs developers in with in-app Google, Workforce Identity, or Entra ID sign-in**: the job's account also needs that in-app sign-in, so run `/login` in Claude Code in the job's account. If `claude auth login` signs in the same Claude account to your organization again before the sign-in to your organization ends, the in-app sign-in stays. After the sign-in to your organization has ended, run `/login` again.
* **If your identity provider returns no refresh token**: Claude Code renews in-app Workforce Identity or Entra ID sign-in with a refresh token. Without one, for example because **Omit offline_access** is on, the in-app sign-in ends when its token expires. Give the job's computer its own credential instead, as **A computer that must keep its own credentials** describes under [What in-app sign-in changes for developers](#what-in-app-sign-in-changes-for-developers).
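
If you keep several job accounts signed in, a small reminder can track the three-week interval. This sketch assumes that you record the date of each account's last `claude auth login` yourself. The function name, the account names, and the dates are hypothetical.

```python
from datetime import date, timedelta

RENEW_EVERY = timedelta(weeks=3)


def accounts_due(last_login, today):
    """Return the job accounts whose last login is three weeks old or older."""
    return sorted(name for name, day in last_login.items() if today - day >= RENEW_EVERY)


# Hypothetical record that you maintain. Claude Code doesn't supply it in this sketch.
last_login = {"ci-nightly": date(2025, 1, 1), "ci-release": date(2025, 1, 15)}

print(accounts_due(last_login, date(2025, 1, 22)))  # ['ci-nightly']
```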

## See which developers downloaded your settings

To see which developers have downloaded your settings, turn on the **Report desktop usage to this organization** switch on the **Telemetry & updates** page under **Desktop 3P** in **Organization settings**. The switch also makes users' Claude Desktop apps report session, token, and estimated-cost counts to Anthropic, as described under [Usage analytics](/docs/third-party/claude-desktop/admin-console-analytics#usage-analytics). While the switch is on, the console shows [Claude Code settings downloads](/docs/third-party/claude-desktop/admin-console-analytics#claude-code-settings-downloads) in these places:

* **The Claude Code page**: how many members have downloaded your settings since the last saved change to your console settings, including a change to any group's policy
* **The Team table on the Desktop usage page**: the Claude Code version and time of each member's last download in the period that you choose on the page. While your saved JSON or any group's JSON has hooks, a **Hooks ignored** badge marks a download by a version before 2.1.336. The table shows a member's latest such download if it's the member's last download, or if it came in the 24 hours before the last download.
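
The rule for the **Hooks ignored** badge can be sketched as follows. This is a model of the description above, not the console's code. The function name and the sample downloads are hypothetical.

```python
from datetime import datetime, timedelta

FIRST_HOOKS_VERSION = (2, 1, 336)


def hooks_ignored_download(downloads, any_json_has_hooks):
    """Return the (time, version) download that gets the badge, or None."""
    old = [item for item in downloads if item[1] < FIRST_HOOKS_VERSION]
    if not any_json_has_hooks or not old:
        return None
    last_time = max(time for time, _ in downloads)
    latest_old = max(old)  # Tuples compare by time first
    # A gap of zero means that it's the member's last download.
    if last_time - latest_old[0] <= timedelta(hours=24):
        return latest_old
    return None


# Hypothetical member with an old version and a current version on the same day.
downloads = [
    (datetime(2025, 3, 1, 9), (2, 1, 330)),
    (datetime(2025, 3, 1, 18), (2, 1, 340)),
]

print(hooks_ignored_download(downloads, True)[1])  # (2, 1, 330)
```

The 24-hour window lets the badge appear even when a newer version made the member's last download.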

A download [shows only that Claude Code received your settings](/docs/third-party/claude-desktop/admin-console-analytics#claude-code-settings-downloads). To confirm that your hooks run, see [Check your hooks on every computer](/docs/third-party/claude-desktop/admin-console-claude-code-hooks#check-your-hooks-on-every-computer).

## Keep managed settings beside the console

Keep the computer's managed settings only if you need something that the console can't set. Add your organization's ID to them as `forceLoginOrgUUID`. The computer then follows your console too, and refuses sign-ins to other organizations. If developers need an Anthropic API key, [name your organization on computers that need an API key](#name-your-organization-on-computers-that-need-an-api-key) instead.

**1. Check what changes**

While a developer is signed in, your connection replaces the computer's connection, and some managed settings stop applying. The computer's restrictions and allow rules apply together with your console settings, and the computer's default permission mode stays in effect. Read [Managed settings beside the console](#managed-settings-beside-the-console). Fix the conflicts that it lists, and move the settings that stop applying [into the console](/docs/third-party/claude-desktop/admin-console-claude-code#where-each-setting-goes).

**2. Ask developers to remove their Anthropic API keys**

Claude Code doesn't start a session that has `ANTHROPIC_API_KEY`, `ANTHROPIC_AUTH_TOKEN`, or `apiKeyHelper` on a computer that sets `forceLoginOrgUUID`. If your managed settings set `apiKeyHelper`, remove it from them too. A gateway on your **Connection** page doesn't need those keys. If developers still need one of them, skip the next step, and [name your organization on computers that need an API key](#name-your-organization-on-computers-that-need-an-api-key) instead.

**3. Add forceLoginOrgUUID**

After you [turn on sign-in from Claude Code](/docs/third-party/claude-desktop/admin-console-claude-code#turn-on-sign-in-from-claude-code), go to **Organization settings > Organization and access**, and copy the **Organization ID**, not the **Parent organization ID**. Add it to the managed settings, and deploy them to the [pilot developers'](/docs/third-party/claude-desktop/admin-console-claude-code#setup-steps) computers first:

```json theme={null}
{
  "forceLoginOrgUUID": "xxxxxxxx-xxxx-xxxx-xxxx-xxxxxxxxxxxx"
}
```

If `forceLoginOrgUUID` already holds another organization's ID, list both: `"forceLoginOrgUUID": ["other-id", "your-id"]`.
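
As a sketch, `forceLoginOrgUUID` is a top-level key that sits beside the settings you already deploy. Both IDs are placeholders, and the deny rule is a hypothetical stand-in for your existing restrictions:

```json theme={null}
{
  "forceLoginOrgUUID": [
    "yyyyyyyy-yyyy-yyyy-yyyy-yyyyyyyyyyyy",
    "xxxxxxxx-xxxx-xxxx-xxxx-xxxxxxxxxxxx"
  ],
  "permissions": {
    "deny": ["Read(./.env)"]
  }
}
```

While a developer is signed in, the deny rule applies together with your console settings.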

### Name your organization on computers that need an API key

With `forceLoginOrgUUID`, Claude Code doesn't start a session that has `ANTHROPIC_API_KEY`, `ANTHROPIC_AUTH_TOKEN`, or `apiKeyHelper`. If developers need one of these, name your organization in `allowedAdminConsoleOrgUUIDs` instead. `allowedAdminConsoleOrgUUIDs` requires Claude Code 2.1.336 or later. Earlier versions ignore it, so the computer ignores your console.

After you [turn on sign-in from Claude Code](/docs/third-party/claude-desktop/admin-console-claude-code#turn-on-sign-in-from-claude-code), go to **Organization settings > Organization and access**, and copy the **Organization ID**, not the **Parent organization ID**. Add it to the managed settings:

```json theme={null}
{
  "allowedAdminConsoleOrgUUIDs": ["xxxxxxxx-xxxx-xxxx-xxxx-xxxxxxxxxxxx"]
}
```

Claude Code 2.1.337 and later limit the [server-managed settings](https://code.claude.com/docs/en/server-managed-settings) of an organization that isn't in the list. Standard Claude Desktop 19.9903.0 and later do the same for the sessions that the app starts. Those sessions get the restrictions in that organization's settings, but not the environment variables, OpenTelemetry collector, plugins, or model. If your company also has a claude.ai or Claude Console organization with server-managed settings, add that organization's ID to the list before developers update to either version.
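
For example, assuming your company has one such second organization, the list might hold both IDs. Both values are placeholders, with your console organization first:

```json theme={null}
{
  "allowedAdminConsoleOrgUUIDs": [
    "xxxxxxxx-xxxx-xxxx-xxxx-xxxxxxxxxxxx",
    "yyyyyyyy-yyyy-yyyy-yyyy-yyyyyyyyyyyy"
  ]
}
```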

Then change these settings beside `allowedAdminConsoleOrgUUIDs`:

* **`forceLoginOrgUUID`**: remove it. While it's set, Claude Code ignores `allowedAdminConsoleOrgUUIDs`.
* **`forceLoginMethod`**: remove it, whatever its value. While it's set, Claude Code doesn't start a session that has an Anthropic API key.
* **`parentSettingsBehavior`**: on a computer that also runs Claude Desktop on your provider, set it to `"merge"`. Without it, Claude Code ignores the settings that Claude Desktop passes to its sessions, including the sandbox for Code sessions.
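
After these changes, a minimal file might look like the following. It assumes a computer that also runs Claude Desktop on your provider, and the ID is a placeholder:

```json theme={null}
{
  "allowedAdminConsoleOrgUUIDs": ["xxxxxxxx-xxxx-xxxx-xxxx-xxxxxxxxxxxx"],
  "parentSettingsBehavior": "merge"
}
```

The file has neither `forceLoginOrgUUID` nor `forceLoginMethod`, because either one would stop sessions that have an Anthropic API key.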

Claude Code then handles API keys and sign-ins this way:

* **While a developer has never signed in, or has run `claude auth logout`**: Claude Code uses `ANTHROPIC_API_KEY`, `ANTHROPIC_AUTH_TOKEN`, or `apiKeyHelper`, unless the managed settings also set `enforceAnthropicSignIn`
* **After a sign-in ends**: Claude Code doesn't start, even with a key, until the developer takes one of the steps in [When a sign-in ends](/docs/third-party/claude-desktop/admin-console-claude-code#when-a-sign-in-ends)
* **While a developer is signed in**: the computer follows your console. While Claude Code uses your connection, requests go there, and Claude Code doesn't use the key. If Claude Code doesn't use your connection, a key for the Anthropic API stays unused, but a key beside an address that's set on the computer still works. Your hooks and MCP servers still get `ANTHROPIC_API_KEY` and `ANTHROPIC_AUTH_TOKEN`.
* **Other organizations**: Claude Code refuses a sign-in to another organization that's managed in the console. `allowedAdminConsoleOrgUUIDs` doesn't refuse claude.ai or Claude Console logins, or API keys. While a developer isn't signed in to your organization, a login to a Team or Enterprise organization, or a login or API key of a Claude Console organization, can get that organization's [server-managed settings](https://code.claude.com/docs/en/server-managed-settings). If that organization isn't in `allowedAdminConsoleOrgUUIDs`, Claude Code limits those settings:
  * **In `claude -p`, the Agent SDK, and the VS Code extension**: Claude Code applies only the restrictions in those settings. Their hooks, environment variables, helpers, plugins, and allow rules don't apply.
  * **In an interactive terminal session**: those settings apply in place of the computer's managed settings, for example its hooks and deny rules. Claude Code asks the developer first only if those settings hold something that needs approval, such as hooks or environment variables, that the developer hasn't accepted before.
  * **MCP servers**: no session loads the MCP servers that those settings define
  * **Earlier versions**: in Claude Code versions before 2.1.337, those settings apply without these limits

The computer's managed settings and your console settings combine as described in [Managed settings beside the console](#managed-settings-beside-the-console). To confirm the setup, ask a developer on one of these computers to sign in and run `/status` in Claude Code. The **Setting sources** row includes `Enterprise managed settings (remote)`.

## Managed settings beside the console

If you [keep managed settings beside the console](#keep-managed-settings-beside-the-console), this is how the two sets of settings combine while a developer is signed in:

* **Many settings persist**: these include cloud credentials, proxy variables in `env`, model names, hooks, required versions, managed MCP servers, plugins, the default permission mode, `agent`, and `skillOverrides`. The default permission mode can be `bypassPermissions`, unless you turn on **Disable bypass permissions mode**.
* **Your connection replaces these `env` values**: the cloud provider, region, project, resource, provider base URL, and custom request headers. If you have a **Model list**, it replaces `availableModels`.
* **Addresses for your hooks, MCP servers, and credential helpers**: these programs don't get your gateway's address. They also don't get a base URL that isn't your cloud provider's own service address. They get the address that the managed settings or the developer set, or no address. Versions before 2.1.336 give these programs your gateway's address.
  * **If a program needs your address**: set the address in the managed `env`, for example as `ANTHROPIC_BASE_URL` for a gateway
  * **If a program starts `claude` with `--bare` or with another configuration directory**: that `claude` sends its requests to the address that the managed settings, the project's settings, or the developer set, or else to the Anthropic API or the cloud provider's default address. With `enforceAnthropicSignIn`, Claude Code refuses that `claude`.
* **Your collector replaces the computer's**: if you filled in **OTLP endpoint**, OpenTelemetry data goes only to your collector. Your OTLP fields replace the computer's OpenTelemetry address, protocol, resource attributes, and content settings. `CLAUDE_CODE_ENABLE_TELEMETRY` set to `0` on the computer doesn't turn off the export. To turn it off, use the [JSON](#claude-code-settings-as-json). `OTEL_LOG_ASSISTANT_RESPONSES` set to `0` on the computer still applies, with the limits under [Redact model responses](/docs/third-party/claude-desktop/telemetry-export#redact-model-responses).
* **Certificates for your collector**: exports to your collector don't use `OTEL_EXPORTER_OTLP_CERTIFICATE`, `OTEL_EXPORTER_OTLP_CLIENT_CERTIFICATE`, or `OTEL_EXPORTER_OTLP_CLIENT_KEY`, even over gRPC. Use `NODE_EXTRA_CA_CERTS` for a private CA, and `CLAUDE_CODE_CLIENT_CERT` and `CLAUDE_CODE_CLIENT_KEY` for a [client certificate](https://code.claude.com/docs/en/network-config#mtls-authentication).
* **These apply unless you set them in the console**: [`statusLine`](#settings-that-run-commands), `claudeMd`, and `allowedMcpServers`. If you set your own `allowedMcpServers`, in the JSON or with **Allowed plugin MCP servers**, the computer's allow rules for MCP tools, resources, and skills also stop applying.
* **These stop applying, and you can enter them in the console**: `companyAnnouncements`, and `autoMemoryEnabled` if its value is `false`
* **These stop applying, and the console can't set them**: added directories, `claudeMdExcludes`, and display preferences. The developer's own settings decide these.
* **Your proxy for sandboxed commands stops applying**: Claude Code ignores `sandbox.network.httpProxyPort` and `sandbox.network.socksProxyPort` in the computer's managed settings. The console can't set them. Sandboxed commands no longer go through your proxy. To limit the hosts that sandboxed commands reach, use **Allowed egress hosts**. Sandboxed commands can also reach the hosts in the computer's `sandbox.network.allowedDomains` and in its `WebFetch(domain:…)` allow rules. To block one of these hosts, add it to `sandbox.network.deniedDomains` in your JSON.
* **These apply together with your console settings**: `permissions.allow`, `permissions.deny`, `permissions.ask`, `deniedModels`, `deniedMcpServers`, `disabledMcpjsonServers`, `sandbox.network.deniedDomains`, `sandbox.filesystem.denyRead`, `sandbox.filesystem.denyWrite`, blocked marketplaces, and Auto mode's deny rules. Claude Code applies a `permissions.deny` or `permissions.ask` rule before an allow rule, whichever of the two sets of settings each rule comes from. The console can't remove the computer's allow rules. To limit an allow rule on the computer, add a deny or ask rule to your JSON.
* **Auto mode and the computer's broad allow rules**: in Auto mode and in plan mode, Auto mode's check ignores a broad allow rule, such as `Bash`, and checks each command itself. If you turn off **Allow Auto mode** or set `permissions.disableAutoMode` in your JSON, this check stops. Then the computer's broad allow rule lets Claude Code run commands without asking. To make Claude Code ask again, add an ask rule to your JSON.
* **`sandbox.filesystem.allowRead` persists**: sandboxed commands can read the paths in that list, even if your console settings deny them. On Linux, sandboxed commands can also read the folder of an `Edit` allow rule on the computer if your `sandbox.filesystem.denyRead` names that folder or a folder that contains it.
* **The stricter value applies**: this holds for switches that only restrict, such as `permissions.disableBypassPermissionsMode`, `allowManagedHooksOnly`, and `sandbox.enabled`
* **While Allow local MCP servers is off**: the local servers on the computer's `allowedMcpServers` list keep running, with or without `allowManagedMcpServersOnly`, unless your JSON has an `allowedMcpServers` list or you filled in **Allowed plugin MCP servers**. A local server from a plugin that the managed settings turn on starts only if it has a `serverCommand` entry in the computer's list, or in your JSON's list if you have one. A server in `managed-mcp.json` that has `${VAR}` in its command or arguments needs an entry in the same list.
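
As a sketch, a `serverCommand` entry lists the server's command and its arguments as an array. The package name `@example/docs-mcp-server` is hypothetical, so replace the whole array with the command that starts your own server:

```json theme={null}
{
  "allowedMcpServers": [
    { "serverCommand": ["npx", "-y", "@example/docs-mcp-server"] }
  ]
}
```

If you put this list in your JSON instead of in the computer's managed settings, the computer's allow rules for MCP tools, resources, and skills stop applying.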

Before Claude Code 2.1.337, these settings from the computer's managed settings also stop applying when a developer signs in: `permissions.allow`, the default permission mode, `agent`, `skillOverrides`, `statusLine`, and, unless the computer also sets `allowManagedMcpServersOnly`, `allowedMcpServers`.
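
Because the console can't remove the computer's allow rules, you narrow them from your JSON. This sketch assumes that the computer allows `Bash` and lets sandboxed commands reach `files.example.com`, a placeholder host. The ask rule makes Claude Code ask again before each command, `autoAllowBashIfSandboxed` set to `false` keeps the rule asking for sandboxed commands, and the denied domain blocks the host:

```json theme={null}
{
  "permissions": {
    "ask": ["Bash"]
  },
  "sandbox": {
    "autoAllowBashIfSandboxed": false,
    "network": {
      "deniedDomains": ["files.example.com"]
    }
  }
}
```

On the computer's side, a managed `env` like the following could give hooks and MCP servers your gateway's address and supply certificates for your collector. The address and paths are placeholders:

```json theme={null}
{
  "env": {
    "ANTHROPIC_BASE_URL": "https://gateway.example.com",
    "NODE_EXTRA_CA_CERTS": "/etc/example/private-ca.pem",
    "CLAUDE_CODE_CLIENT_CERT": "/etc/example/client-cert.pem",
    "CLAUDE_CODE_CLIENT_KEY": "/etc/example/client-key.pem"
  }
}
```

If that address matches your base URL, leave `ANTHROPIC_CUSTOM_HEADERS` out of the managed settings, as [Managed settings that conflict with the console](#managed-settings-that-conflict-with-the-console) describes.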

### Managed settings that conflict with the console

Check the computer's managed settings for these:

* **A private endpoint**: the managed settings can give Claude Code a private address for your provider, such as `ANTHROPIC_BEDROCK_BASE_URL` for a VPC endpoint. Your connection overrides that address, so if the provider's base URL field on the **Connection** page is empty, requests go to the provider's default address. To keep the private address, enter it in that field, such as **Bedrock base URL**. Claude Desktop and Claude Code then use that address.
* **The same base URL in the managed settings**: if the managed settings set the same address as your base URL, remove `ANTHROPIC_CUSTOM_HEADERS` and `CLAUDE_CODE_SKIP_BEDROCK_AUTH`, or the equivalent variable for your provider, from them. Otherwise, Claude Code doesn't use your connection.
* **A cloud credential in the managed settings**: Claude Code doesn't use your connection if your base URL isn't your cloud provider's own service address and the managed settings set a cloud credential, such as `AWS_ACCESS_KEY_ID` or `GOOGLE_APPLICATION_CREDENTIALS`. A VPC endpoint counts as the provider's own service address. On Microsoft Foundry, a base URL never counts as the provider's own service address. `/status` in Claude Code names the credential. To fix the problem, do one of these, and then ask developers to start Claude Code again:
  * **Remove the credential from the managed settings**: sessions, background jobs, and programs that already have the credential can keep using it, also at your base URL. If the credential must stop working on developers' computers, also revoke it at your cloud provider.
  * **Set your base URL in the managed settings too**: this option works only if the **Credential kind** isn't **Identity provider sign-in (OIDC)**, and if neither the managed settings nor the **Connection** page sets custom request headers. Enter the same address, for example as `ANTHROPIC_BEDROCK_BASE_URL`. On Microsoft Foundry, set `ANTHROPIC_FOUNDRY_BASE_URL` in place of `ANTHROPIC_FOUNDRY_RESOURCE`.
* **A cloud credential beside an in-app sign-in**: if the managed settings set one of the following variables for your provider, Claude Code doesn't use or offer in-app Google, Workforce Identity, or Entra ID sign-in on that computer. Claude Code signs model requests with the credentials on the computer instead, for example with the file that `GOOGLE_APPLICATION_CREDENTIALS` names. The **Managed settings (remote)** row of `/status` in Claude Code names the variable and says `your organization's sign-in to its cloud provider is not used`.
  * **Google Cloud's Agent Platform**: `GOOGLE_APPLICATION_CREDENTIALS`, `GCE_METADATA_HOST`, `GCE_METADATA_IP`, or `METADATA_SERVER_DETECTION` set to `assume-present`, if **Vertex AI base URL** is empty or Google's own service address. With any other base URL, `METADATA_SERVER_DETECTION` doesn't stop the in-app sign-in. For the other three variables, see **A cloud credential in the managed settings**.
  * **Microsoft Foundry**: `ANTHROPIC_FOUNDRY_API_KEY`, `ANTHROPIC_FOUNDRY_AUTH_TOKEN`, `AZURE_CLIENT_SECRET`, `AZURE_CLIENT_CERTIFICATE_PATH`, `AZURE_FEDERATED_TOKEN_FILE`, `AZURE_PASSWORD`, `AZURE_CONFIG_DIR`, `AZD_CONFIG_DIR`, `IDENTITY_ENDPOINT`, `MSI_ENDPOINT`, `AZURE_POD_IDENTITY_AUTHORITY_HOST`, `AZURE_CLIENT_ID`, `AZURE_AUTHORITY_HOST`, or `AZURE_TOKEN_CREDENTIALS`, if **Azure AI Foundry base URL** is empty. With a base URL, `AZURE_CLIENT_ID`, `AZURE_AUTHORITY_HOST`, and `AZURE_TOKEN_CREDENTIALS` don't stop in-app Entra ID sign-in. For the other variables, see **A cloud credential in the managed settings**. For a Microsoft Foundry key, also see **A Microsoft Foundry key**.
* **A Microsoft Foundry key**: if the managed settings set `ANTHROPIC_FOUNDRY_API_KEY` or `ANTHROPIC_FOUNDRY_AUTH_TOKEN`, check which of these applies, and make the change in the managed settings. Don't set both `ANTHROPIC_FOUNDRY_RESOURCE` and `ANTHROPIC_FOUNDRY_BASE_URL`, because Foundry requests then fail.
  * **If the managed settings set `ANTHROPIC_FOUNDRY_RESOURCE`, or set neither that variable nor `ANTHROPIC_FOUNDRY_BASE_URL`**: make sure that `ANTHROPIC_FOUNDRY_RESOURCE` is set beside the Foundry key. Otherwise, outside Claude Desktop's sessions, Claude Code refuses each request to a Foundry resource once the computer has `forceLoginOrgUUID` or `allowedAdminConsoleOrgUUIDs`, even before a sign-in. If your provider is Microsoft Foundry, use the resource on your **Connection** page. With any other resource, Claude Code refuses each Foundry request after a sign-in.
  * **If the managed settings set `ANTHROPIC_FOUNDRY_BASE_URL` and your provider is Microsoft Foundry**: a sign-in overrides that base URL, and Claude Code then refuses each Foundry request. Replace it with `ANTHROPIC_FOUNDRY_RESOURCE`, set to the resource on your **Connection** page. To keep the address instead, leave it in the managed settings, and enter the same address in **Azure AI Foundry base URL** on the **Connection** page. Don't set custom request headers in either place.
* **`forceLoginMethod` and `forceLoginGatewayUrl`**: remove `forceLoginGatewayUrl`, and don't set `forceLoginMethod` to `console` or `gateway`. Otherwise, Claude Code refuses the sign-in to your organization.
* **`allowedProviders`**: add your provider to the list. For a gateway, add `customEndpoint`, and set `ANTHROPIC_BASE_URL` in the managed `env` to your **Gateway base URL**, with a lower-case host and no trailing slash. If a cloud provider's base URL isn't the provider's own service address, also add `customEndpoint`, and set that exact address in the managed `env`, for example as `ANTHROPIC_BEDROCK_BASE_URL`.
* **Model names**: `model`, `fallbackModel`, and `modelOverrides` persist. If those model names are for a different provider than your connection, remove them.
* **A [policy helper](https://code.claude.com/docs/en/settings-reference#policyhelper)**: if the managed settings set one, the computer ignores your console, even with `forceLoginOrgUUID` or `allowedAdminConsoleOrgUUIDs`
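
For the `allowedProviders` case with a gateway, the managed settings might look like this sketch. It assumes that `allowedProviders` is an array of strings, and the address is a placeholder for your **Gateway base URL**, with a lower-case host and no trailing slash:

```json theme={null}
{
  "allowedProviders": ["customEndpoint"],
  "env": {
    "ANTHROPIC_BASE_URL": "https://gateway.example.com"
  }
}
```

For the Microsoft Foundry key case, a minimal sketch sets the resource beside the key and leaves out `ANTHROPIC_FOUNDRY_BASE_URL`. Both values are placeholders, and the resource must match the one on your **Connection** page if your provider is Microsoft Foundry:

```json theme={null}
{
  "env": {
    "ANTHROPIC_FOUNDRY_API_KEY": "your-foundry-key",
    "ANTHROPIC_FOUNDRY_RESOURCE": "your-resource-name"
  }
}
```

With this key in the managed settings, Claude Code doesn't offer in-app Entra ID sign-in on that computer while **Azure AI Foundry base URL** is empty.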

### Remove your organization from the managed settings

To undo [Keep managed settings beside the console](#keep-managed-settings-beside-the-console):

1. In the managed settings, remove your organization's ID from `forceLoginOrgUUID` or `allowedAdminConsoleOrgUUIDs`. If your organization's ID is the only one, remove the setting.
2. Remove `enforceAnthropicSignIn` if you set it.
3. If any other managed setting remains on a computer, SSH host, or WSL distribution where Claude Desktop runs sessions on your provider, leave `parentSettingsBehavior` as it is. Without `"merge"`, Claude Code by default [ignores the policy that Claude Desktop passes to its sessions](/docs/third-party/claude-desktop/code#merge-the-two-policies), including the sandbox for Code sessions. Elsewhere, remove `parentSettingsBehavior` if you set it for the console.
4. Ask developers to run `claude auth logout` in their terminal, which removes the leftover sign-in and their other Claude Code logins.
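
For example, assume a computer that also runs Claude Desktop on your provider, and whose managed settings listed your organization and one other in `allowedAdminConsoleOrgUUIDs`. After these steps, the file might keep only the other organization's ID, shown as a placeholder, and `parentSettingsBehavior`, because another managed setting remains:

```json theme={null}
{
  "allowedAdminConsoleOrgUUIDs": ["yyyyyyyy-yyyy-yyyy-yyyy-yyyyyyyyyyyy"],
  "parentSettingsBehavior": "merge"
}
```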

## Where data goes

While a terminal uses your connection, model requests and their content go from the developer's terminal to your provider or gateway, or to your provider's base URL if you set one. For the sign-in and your settings, the terminal exchanges the following with Anthropic:

* **At sign-in**: after the developer approves in their browser, Claude Code receives a token that can read the developer's profile and the Claude Desktop configuration that applies to them, including your **Connection** settings. The token can't run a model.
* **At each download**: Claude Code sends that token to `api.anthropic.com` and receives the settings for that developer. While [usage analytics](/docs/third-party/claude-desktop/admin-console-analytics#claude-code-settings-downloads) is on, Anthropic records these downloads. A record includes the developer's Claude account ID, the time, and the Claude Code version.
* **To complete, renew, or end the sign-in**: Claude Code sends the sign-in's own tokens to `platform.claude.com`

With in-app Google sign-in, Claude Code also sends the authorization code and tokens of that Google sign-in, and your **Google OAuth client secret**, to Google at `oauth2.googleapis.com`.

In Claude Code 2.1.345 and later, in-app Workforce Identity sign-in and in-app Entra ID sign-in send the following:

* **In-app Workforce Identity sign-in**: Claude Code sends this sign-in's authorization code and refresh token to your identity provider. Claude Code sends the ID token that your identity provider returns, your **Workforce Identity audience**, and your **Workforce Identity billing project** (or your **GCP project ID** if that field is empty) to Google at `sts.googleapis.com`, and receives a Google Cloud access token.
* **In-app Entra ID sign-in**: Claude Code sends your **Entra ID tenant ID**, your **Entra ID client ID**, this sign-in's authorization code or device code, and its refresh token to Microsoft at `login.microsoftonline.com`, and receives an access token for Azure AI services
* **The access token from either in-app sign-in**: this token signs model requests, so Claude Code sends it to your cloud provider, or to your provider's base URL if you set one. If **Collector authentication** is **Reuse the inference credential**, Claude Code also sends it to your collector.

Claude Code's own telemetry includes the following:

* **Usage metrics**: the sign-in itself sends some [usage metrics](https://code.claude.com/docs/en/data-usage#telemetry-services) to `api.anthropic.com` and to Datadog (`http-intake.logs.us5.datadoghq.com`), even with **Block nonessential telemetry** on, because Claude Code downloads that setting after the sign-in
* **Error reports**: a session under your settings sends none
* **WebFetch domain check**: a session sends each page's host name to `api.anthropic.com`, unless you turn on **Skip WebFetch domain check**

If you filled in **OTLP endpoint**, Claude Code also sends OpenTelemetry data directly from the developer's computer to your collector, not through Anthropic.

* **Metrics and logs**: Claude Code sends these, and traces if **Export traces** is on
* **Content**: prompts, responses, tool details, tool content, and raw API bodies go only if you select them under **Content capture**. If you select prompts, responses go too. Raw API bodies hold full requests and responses, so they include prompts, responses, and tool content even if you didn't select those.
* **The developer's identity**: each record includes the computer's user name as `process.owner`. Unless **End-user attribution** is off, each record also includes `enduser.id`, which is the name from the developer's sign-in to your gateway, your identity provider, or Microsoft Entra ID, or else their account's email address.
* **The computer's name**: if your JSON sets `OTEL_RESOURCE_INCLUDE_HOST` to `1` in `env`, each record also includes the computer's name and ID as `host.name` and `host.id`. This requires Claude Code 2.1.336 or later. Your value replaces the value in the developer's settings and in the computer's managed settings. If you set no **OTLP endpoint**, the name goes to the collector that the developer's or the computer's settings name.
* **A token, if you choose to send one**: if **Collector authentication** is **Reuse the inference credential**, Claude Code sends the collector the bearer token, if there is one, from your **Helper script**, your gateway's sign-in, or your identity provider. That token can also make model requests as the developer, so use this option only for a collector that you operate. After the token expires, Claude Code sends data without a valid token until the next model request. If your collector refuses that data, it's lost.
  * **With in-app Google sign-in**: Claude Code doesn't reuse the Google token, so it sends the collector no token. To send a credential, set an **OTLP headers helper script**, as **Sessions that don't use your connection** describes.
  * **With in-app Workforce Identity or Entra ID sign-in**: Claude Code 2.1.345 and later send the collector the developer's access token. That token isn't limited to Claude. The Google Cloud token gives access to everything that the developer can reach in Google Cloud, and the Microsoft token gives access to the Azure AI services that the developer can reach. The sign-in screen in Claude Code shows the developer the collector's host, in the row `Telemetry collector that also gets your token`.
* **Sessions that don't use your connection**: these sessions have no token to reuse. Some of them still send to your collector, as **Which sessions send** lists. If your collector requires a token, it refuses their data. The **Telemetry** row in `/status` still shows `configured to send to`. Check at your collector that the data arrives. To send a credential with these sessions' data too, set an **OTLP headers helper script**, and [install it on each computer](/docs/third-party/claude-desktop/credential-helper#install-the-helper-for-claude-code-in-the-terminal). The script's headers go with the data from every session. If they include an `Authorization` header, that header replaces the reused token. The script runs only on a computer that [accepts your organization's commands](#settings-that-run-commands).
* **Which sessions send**: to check whether one session sends to your collector, ask the developer to run `/status` in Claude Code and read the **Telemetry** row. These sessions send nothing to your collector:
  * **On any computer**: a `claude ssh` session
  * **On a computer with no managed settings**: a session that uses a claude.ai login, an Anthropic API key, or a base URL of the developer's own
  * **On a computer whose managed settings name your organization**: a session that doesn't use your connection and can use a claude.ai login or `CLAUDE_CODE_OAUTH_TOKEN` for its model requests. A collector that the computer's managed settings name gets nothing from this session either. A session that uses a cloud provider that the developer set up, or a saved Claude Console key, sends to your collector. If the computer's managed settings name your organization in `allowedAdminConsoleOrgUUIDs`, a session that uses `ANTHROPIC_API_KEY`, `ANTHROPIC_AUTH_TOKEN`, or `apiKeyHelper` also sends to your collector. If the computer uses `forceLoginOrgUUID`, that session doesn't start. In Claude Code 2.1.331 to 2.1.333, a session that could use a claude.ai login or `CLAUDE_CODE_OAUTH_TOKEN` also sent to your collector.
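
To add `host.name` and `host.id` to each record, a minimal sketch of your JSON sets the variable in `env`, with the value written as a string:

```json theme={null}
{
  "env": {
    "OTEL_RESOURCE_INCLUDE_HOST": "1"
  }
}
```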

Claude Code keeps these on the developer's computer, among other files:

* **The sign-in, and the sign-in to your gateway or [Amazon Bedrock proxy](/docs/third-party/claude-desktop/admin-console-claude-code#prepare-your-gateway)**: in Claude Code's credential store. This is the Keychain on macOS, and the file `.credentials.json` in Claude Code's configuration directory on Linux, or on macOS if the Keychain refuses the write. On Windows, it's that file or Windows Credential Manager.
* **In-app Google, Workforce Identity, and Entra ID sign-in**: in the same store. On macOS, the tokens are in an encrypted file in the `.credentials.json.sealed` folder in Claude Code's configuration directory. The store holds only the key for that file. Claude Code deletes that file after 30 days without use.
  * **What Claude Code stores for in-app Workforce Identity sign-in**: the Google Cloud access token and your identity provider's refresh token, if your identity provider returns one. Claude Code doesn't store your identity provider's ID token.
  * **`claude auth logout`**: the command deletes the in-app sign-in from the computer. The command also revokes in-app Google sign-in at Google. The command revokes nothing at your identity provider or at Microsoft, so to stop a stored refresh token from working, revoke the developer's sessions at your identity provider or in Microsoft Entra ID.
  * **When the sign-in to your organization ends or changes**: Claude Code deletes the in-app sign-in without revoking it when the sign-in to your organization ends, and when `claude auth login` signs in with another Claude account or to another organization. If the same Claude account signs in to the same organization again, the in-app sign-in stays.
* **The stored copy of your settings**: in Claude Code's configuration directory, `~/.claude` by default. It doesn't hold your connection or your collector's address and headers.
* **A record of where your connection sent requests**: in `~/.claude.json`. The record holds your organization's ID and no credentials. For a cloud provider, it also holds the provider with its region, project, resource, base URL host, AWS profile, and Amazon Bedrock inference profiles, which can include an AWS account ID. For a gateway, it holds the gateway's host. If developers sign in to your gateway or Amazon Bedrock proxy through your identity provider, it also holds your identity provider's address. With in-app Workforce Identity sign-in, it holds your identity provider's address, and with in-app Entra ID sign-in, Microsoft's sign-in address with your tenant ID.

## Security considerations

A developer doesn't need administrator access to bypass your settings. These are some of the ways a developer can work without them, and what limits each one:

* **Signs in to another organization that's set up this way, on a computer with no managed settings**: the other organization's settings, including its OpenTelemetry collector, apply instead of your organization's settings. `forceLoginOrgUUID` or `allowedAdminConsoleOrgUUIDs` in the computer's managed settings limits this.
* **Signs in to your organization while still signed in to a Claude apps gateway, on a computer with no managed settings**: sessions stay on that gateway, and your settings don't apply. The sign-in then prints `Claude Code still uses the gateway at`. To fix it, the developer runs `claude auth logout` in their terminal and signs in to your organization again. If their own settings set `forceLoginMethod` to `gateway`, they first remove it and `forceLoginGatewayUrl`. `forceLoginOrgUUID` limits this. `/status` in Claude Code shows a session that follows a gateway's own settings as `Cloud gateway`, and the **Allow sign-in from Claude Code in terminals and IDEs** switch doesn't stop it.
* **Signs in with their own Claude account**: Claude Code ends the organization sign-in and removes the stored copy of your settings. `forceLoginOrgUUID` limits this, and `allowedAdminConsoleOrgUUIDs` doesn't. On a computer that requires the sign-in, a claude.ai login still starts sessions on the Anthropic API, without your settings.
* **Changes how Claude Code starts on their own computer**: the sign-in keys are checked on the developer's computer, so sessions can run on the Anthropic API under another login, without your settings. `allowedProviders` without `"anthropic"` in the computer's managed settings limits this, if developers don't need direct access to the Anthropic API. Otherwise, only controls outside Claude Code limit this.
* **Sends Claude Code's traffic through their own proxy and certificate authority**: the proxy can answer in place of Anthropic, so Claude Code can accept settings that Anthropic didn't send. Only controls outside Claude Code limit this.
* **Runs `claude mcp serve`, which gives another program access to Claude Code's tools**: calls from that program skip your permission rules. The sandbox from **Allowed egress hosts** still applies. Only controls outside Claude Code limit this.
* **Sets `sandbox.filesystem.allowRead` in their own settings**: sandboxed commands can then read those paths, even if you deny them with `sandbox.filesystem.denyRead`, `Read` deny rules, or **Block reads outside working directories**. Claude's file tools still follow your `Read` deny rules and **Block reads outside working directories**. `sandbox.filesystem.allowManagedReadPathsOnly` set to `true` in the computer's managed settings stops this for `sandbox.filesystem.denyRead` and `Read` deny rules. The console can't set this key. Don't set it if you use **Block reads outside working directories**, because that setting then [doesn't reach sandboxed commands](https://code.claude.com/docs/en/settings-reference#sandboxed-commands-under-the-block).
* **Installs a plugin that contains a [mod](https://code.claude.com/docs/en/plugins/mods/overview), loads one with `--plugin-dir`, or has Claude write one**: the mod runs code as the developer. Your deny rules, **Disabled built-in tools**, and **Built-in tool policy** don't apply to the mod's own actions. `allowManagedHooksOnly` set to `true` in your JSON limits this. That key also stops developers' own hooks, as well as hooks and mods in plugins that developers add, including plugins from your **Plugin marketplaces**.
* **Runs an old version that doesn't have the organization sign-in**: that version ignores your settings and `enforceAnthropicSignIn`. `requiredMinimumVersion` in the computer's managed settings limits this. Don't set that key on a computer that also runs Claude Desktop on your provider.
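
Several of these limits are keys in the computer's managed settings, and some of them suit only certain computers. The following minimal sketch shows one way to combine them. The key names and conditions come from the list above. The value shapes are assumptions: a string for the organization ID and the version, a list of strings for `allowedProviders`, and nested objects for the dotted `sandbox` key. The function, its parameters, and the sample values are hypothetical.

```python
import json


def managed_settings(org_uuid, providers, min_version, *,
                     needs_anthropic_api, blocks_outside_reads, runs_claude_desktop):
    """Build managed settings for one computer. Value shapes are assumptions."""
    # Limits sign-ins to another organization or with a personal account.
    settings = {"forceLoginOrgUUID": org_uuid}

    # Leave out "anthropic" only if developers don't need the Anthropic API.
    if not needs_anthropic_api:
        settings["allowedProviders"] = [p for p in providers if p != "anthropic"]

    # Skip this key if you use "Block reads outside working directories".
    if not blocks_outside_reads:
        # Assumption: the dotted key maps to nested JSON objects.
        settings["sandbox"] = {"filesystem": {"allowManagedReadPathsOnly": True}}

    # Skip this key where Claude Desktop also runs on your provider.
    if not runs_claude_desktop:
        settings["requiredMinimumVersion"] = min_version

    return settings


# Hypothetical placeholders: replace them with your own values.
example = managed_settings(
    "YOUR-ORG-UUID",
    ["YOUR-PROVIDER", "anthropic"],
    "YOUR-MINIMUM-VERSION",
    needs_anthropic_api=False,
    blocks_outside_reads=True,
    runs_claude_desktop=False,
)
print(json.dumps(example, indent=2))
```

The sketch leaves out `allowManagedHooksOnly`, because that key goes in your JSON. It doesn't address a developer's own proxy or `claude mcp serve`, which only controls outside Claude Code limit.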

The sign-in keys and your own settings have limits too:

* **`forceLoginOrgUUID`**: the check runs on the developer's computer and isn't a security boundary. It doesn't check the organization of a saved Claude Console key or an [Anthropic profile](https://code.claude.com/docs/en/authentication#anthropic-profiles-and-federation-credentials). Unless you also [require the sign-in](/docs/third-party/claude-desktop/admin-console-claude-code#require-the-sign-in-with-managed-settings), both still work on the Anthropic API, and a saved Claude Console key also works at an `ANTHROPIC_BASE_URL` that the developer sets.
* **`enforceAnthropicSignIn`**: it applies only when Claude Code can read the managed settings that set it. If you set it but set neither `forceLoginOrgUUID` nor `allowedAdminConsoleOrgUUIDs`, no session starts on a cloud provider or a custom base URL.
* **OpenTelemetry export**: a developer can still stop it on their own computer, for example with a very short export timeout. They can also change the identity that it sends.
* **`claude mcp` commands**: commands such as `claude mcp list` can use an out-of-date stored copy of your settings. On a computer whose managed settings name your organization, these commands can ignore the `allowedMcpServers` list in your JSON. As a result, while **Allow local MCP servers** is off, `claude mcp add` can refuse a local server that's on that list. `enforceAnthropicSignIn` in the computer's managed settings makes `claude mcp` commands download your settings first. Don't set that key on a computer that also runs Claude Desktop on your provider.
* **Settings that run commands**: these settings can run a command on the developer's computer, in some cases without asking the developer. They are **AWS profile name**, **AWS config directory**, **GCP credentials file path**, and **Helper script** on your **Connection** page, **OTLP headers helper script** on your **Telemetry & updates** page, and `hooks` and `statusLine` in your JSON. Give the Owner role, and any other access to the **Desktop 3P** pages, the **Claude Code** page, or groups' policies, only to people you trust to run programs on developers' computers.
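
Some of these limits depend on how keys combine, so it can help to check a configuration before you deploy it. The following minimal sketch flags the combinations from the list above. It assumes that requiring the sign-in means setting `enforceAnthropicSignIn` to `true`, that either organization key counts as naming your organization, and that these keys sit at the top level of the JSON. The function, its parameters, the finding labels, and the sample values are hypothetical.

```python
ORG_KEYS = ("forceLoginOrgUUID", "allowedAdminConsoleOrgUUIDs")
COMMAND_KEYS = ("hooks", "statusLine")  # Keys in your JSON that can run commands.


def review(managed, console_json, runs_claude_desktop):
    """Return (label, message) findings. Labels are hypothetical."""
    findings = []
    # Assumption: "require the sign-in" means this key is set to true.
    enforced = managed.get("enforceAnthropicSignIn") is True
    # Assumption: either key counts as naming your organization.
    names_org = any(key in managed for key in ORG_KEYS)

    if enforced and not names_org:
        findings.append(("no-org-key",
                         "No session starts on a cloud provider or a custom base URL."))
    if enforced and runs_claude_desktop:
        findings.append(("desktop-conflict",
                         "Don't set enforceAnthropicSignIn beside Claude Desktop."))
    if "forceLoginOrgUUID" in managed and not enforced:
        findings.append(("other-credentials",
                         "Saved Console keys and Anthropic profiles still work."))
    if names_org and not enforced and "allowedMcpServers" in console_json:
        findings.append(("mcp-list",
                         "claude mcp commands can ignore allowedMcpServers."))
    for key in COMMAND_KEYS:
        if key in console_json:
            findings.append(("runs-commands",
                             f"{key} can run a command on the developer's computer."))
    return findings


# Hypothetical configuration with placeholder values.
results = review(
    managed={"forceLoginOrgUUID": "YOUR-ORG-UUID"},
    console_json={"allowedMcpServers": [], "hooks": {}},
    runs_claude_desktop=False,
)
for label, message in results:
    print(f"{label}: {message}")
```

The sketch reads only JSON keys, so it doesn't cover console fields that run commands, such as **Helper script** and **OTLP headers helper script**.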

To enforce budgets and rate limits and to log each model request, use an LLM gateway.