# Where your data goes with the admin console
Source: https://claude.com/docs/third-party/claude-desktop/admin-console-data

Review the main kinds of data in an Enterprise Admin Console deployment, whether Anthropic stores each one, and what stays on users' devices.

With the [Enterprise Admin Console](/docs/third-party/claude-desktop/admin-console), prompts, responses, and files go to your inference provider, as they do with MDM or a bootstrap server. Anthropic holds your user list and the settings you save. If you turn on usage analytics, Anthropic also holds token and session counts from your users' apps.

Each user gets a Claude account only to sign in and receive their settings. The app never sends Claude account credentials or tokens to your provider. Anthropic doesn't hold the tokens that users receive when they sign in to your provider.

## What Anthropic stores

The following tables list the main kinds of data in an Enterprise Admin Console deployment and whether Anthropic stores each one.

### Content and credentials

| Data | Does Anthropic store it? |
| - | - |
| Prompts, model responses, and tool inputs and outputs | **Depends on the provider.** They go to your inference provider, and tool calls go to the connectors you configure. If you configure the [remote Microsoft 365 connector](/docs/third-party/claude-desktop/connectors-m365#remote-connector), which Anthropic hosts, the connector's tool inputs and outputs pass through Anthropic's infrastructure. For Microsoft Foundry, Anthropic operates the Claude models and handles conversation data as an independent processor for Microsoft. For Claude Platform on AWS and Claude Models on Google Cloud (Anthropic managed), conversations are sent to Anthropic. See [Data handling by provider](/docs/third-party/claude-desktop/overview#data-handling-by-provider) for each provider's data path. |
| Conversation history, projects, memory, and uploaded files | **No.** They stay on the device. To take them to another device, see [Move a user to a new device](/docs/third-party/claude-desktop/move-to-new-device). What Claude reads becomes part of the conversation, which goes to your inference provider. See [Data handling by provider](/docs/third-party/claude-desktop/overview#data-handling-by-provider). |
| Credentials for your inference provider and MCP servers, such as API keys, bearer tokens, and secrets | **No**, except the client secret of a Google Desktop-app OAuth client, which Google doesn't treat as confidential. You can enter one for [Google sign-in to your provider](/docs/third-party/claude-desktop/admin-console#choose-how-users-authenticate-to-your-provider) or for a [managed MCP server that signs in with Google](/docs/third-party/claude-desktop/mcp-sign-in#where-the-client-secret-goes). Keep every other credential on users' devices. The console refuses to save any other credential that it recognizes. |
| Plugin and skill content | **No.** It stays in your own repositories or on devices. The console stores marketplace locations and installation settings, not content. What Claude reads becomes part of the conversation, which goes to your inference provider. See [Data handling by provider](/docs/third-party/claude-desktop/overview#data-handling-by-provider). |
| OpenTelemetry export, if you configure a collector | **No.** It goes to your collector only. |
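
Because the console refuses only the credentials that it recognizes, you might also check values yourself before you save them. The following is a minimal sketch of such a check. The field names, the patterns, and `find_likely_secrets` are hypothetical, and they aren't the console's detection rules.

```python
import re

# Assumption: illustrative patterns only, not the console's own rules.
SECRET_NAME = re.compile(r"authorization|api[-_]?key|token|secret|password", re.IGNORECASE)
SECRET_VALUE = re.compile(r"(bearer|basic)\s+\S+", re.IGNORECASE)

# Hypothetical name for the one exception: a Google Desktop-app OAuth client secret.
ALLOWED_FIELDS = {"google_desktop_oauth_client_secret"}


def find_likely_secrets(settings: dict[str, str]) -> list[str]:
    """Return the names of settings whose name or value looks like a credential."""
    flagged = []
    for name, value in settings.items():
        if name in ALLOWED_FIELDS or not value:
            continue  # Skip the allowed exception and empty values.
        if SECRET_NAME.search(name) or SECRET_VALUE.match(value):
            flagged.append(name)
    return flagged


draft = {
    "google_desktop_oauth_client_secret": "example-value",
    "X-Team": "finance",
    "X-Upstream-Auth": "Bearer example-token",
    "x-api-key": "example-key",
}
print(find_likely_secrets(draft))  # ['X-Upstream-Auth', 'x-api-key']
```

A pattern check like this misses a secret that has an ordinary name and value, so it supplements a review rather than replacing one.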

### Accounts and settings

| Data | Does Anthropic store it? |
| - | - |
| User accounts (name and work email), group membership, and administrator roles | **Yes.** Anthropic also stores each request to join your organization and each invitation, including the invited person's email address and role. |
| Sign-in records: browser sessions, sign-in attempts, and the tokens that Anthropic issues to users' apps at sign-in | **Yes.** Anthropic stores a hash of each session's secret and of each token, not the value itself. A record can include details such as the person's email address, IP address, user agent, location down to the city, sign-in method, and the time. |
| **Organization settings** other than the Claude Desktop configuration | **Yes.** Anthropic stores settings such as your organization's name and logo, allowed email domains, how people can join, your IP allowlist, session length, your help contact's name and email address, and single sign-on and SCIM connections. |
| The configuration your administrators save, organization-wide and per group | **Yes.** Anthropic delivers it to users' apps. The configuration has no field meant for a credential other than a Google Desktop-app OAuth client secret. The configuration also includes each request header value that you save, so [keep secrets out of request headers](/docs/third-party/claude-desktop/admin-console#keep-secrets-out-of-the-console). |
| API keys for your Claude organization, which you create under [**Organization settings > API**](https://claude.ai/admin-settings/api-access) | **Yes**, as a hash, not the key itself. Anthropic also stores each key's name and scopes, a hint made of the key's first and last few characters, and who created, disabled, or deleted the key and when. |
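
A stored hash is enough to check a key that someone presents later, without keeping the key itself. The following minimal sketch shows the general idea. SHA-256, the four-character hint, and all names are assumptions for illustration, not Anthropic's implementation.

```python
import hashlib
import hmac
import secrets
from dataclasses import dataclass


@dataclass(frozen=True)
class StoredKey:
    """Hypothetical record that holds no copy of the full key."""
    name: str
    digest: str
    hint: str


def hash_key(key: str) -> str:
    # Assumption: SHA-256 stands in for an unspecified hash function.
    return hashlib.sha256(key.encode()).hexdigest()


def store_key(name: str, key: str) -> StoredKey:
    # Assumption: the hint uses the first and last four characters.
    return StoredKey(name, hash_key(key), f"{key[:4]}...{key[-4:]}")


def matches(record: StoredKey, presented: str) -> bool:
    # Hash the presented key and compare the digests in constant time.
    return hmac.compare_digest(record.digest, hash_key(presented))


key = secrets.token_urlsafe(32)
record = store_key("reporting", key)
print(matches(record, key))        # True
print(matches(record, key + "x"))  # False
```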

### Logs, telemetry, and analytics

| Data | Does Anthropic store it? |
| - | - |
| Your Claude organization's audit logs: events such as Claude sign-ins and sign-outs, invitations, role changes, and group changes | **Yes**, whether or not the [**Compliance API**](/docs/third-party/claude-desktop/admin-console-analytics#audit-administrator-changes) switch is on. An event can include details such as the names and email addresses of the people involved, and the IP address, device ID, and user agent of the person who acted. To export the logs, see [Export audit logs](/docs/third-party/claude-desktop/admin-console-analytics#export-audit-logs). |
| The Compliance API's Activity Feed: events such as Claude sign-ins, role changes, and saves of the Claude Desktop configuration and permission policies | **Yes**, for events that happen while the [**Compliance API**](/docs/third-party/claude-desktop/admin-console-analytics#audit-administrator-changes) switch is on. Turning the switch off doesn't delete events that Anthropic has already recorded. An event can include details such as the email addresses of the people involved, and the IP address and user agent of the person who acted. |
| Essential telemetry (crash and error reports) and non-essential telemetry (product analytics) from Claude Desktop | **Yes**, unless you turn them off on the **Telemetry & updates** page. In Claude Desktop 20.3155.0 or later, the app also sends no crash or error reports if your organization has [certain data terms](/docs/third-party/claude-desktop/telemetry#essential-telemetry), such as zero data retention. Neither kind of telemetry contains prompt or response content. [Telemetry categories](/docs/third-party/claude-desktop/telemetry#telemetry-categories) describes what each category contains. |
| Service logs for the console, Claude sign-in, and the requests that users' apps send to Anthropic | **Yes.** A log entry can include details such as organization and account IDs, IP address, user agent, the time, and the API route called and its result. Anthropic also keeps analytics of the console and Claude sign-in, such as pages that a person views and actions that they take. The telemetry switches on the **Telemetry & updates** page don't affect these logs or analytics. |
| Usage analytics: session, token, and estimated-cost counts per user, conversation, and model | **Yes**, if you turn on the **Report desktop usage to this organization** switch on the **Telemetry & updates** page. The switch is off by default. Users' apps report new counts only while the switch is on, and turning the switch off doesn't delete counts that Anthropic has already received. If an administrator [deletes the stored counts](/docs/third-party/claude-desktop/admin-console-analytics#stop-reporting-and-delete-usage-data), Anthropic keeps a record of the request. The counts contain no prompt, response, or file content. [Usage analytics](/docs/third-party/claude-desktop/admin-console-analytics#usage-analytics) lists exactly what each report contains. |
| Settings downloads by Claude Code outside Claude Desktop: the user's Claude account ID, the time, and the Claude Code version | **Yes**, while the **Report desktop usage to this organization** switch is on, for users whom you [allow to sign in from Claude Code](/docs/third-party/claude-desktop/admin-console-claude-code#turn-on-sign-in-from-claude-code). The sign-in and the switch are off by default. Anthropic keeps each record for 365 days. [Claude Code settings downloads](/docs/third-party/claude-desktop/admin-console-analytics#claude-code-settings-downloads) lists what each record contains and how to delete the records. |
| Logs of [site safety check](/docs/third-party/claude-desktop/browser#site-safety-check) requests from Claude in Chrome and the built-in browser | **Yes.** The logs contain the user's account ID and IP address, the time of the request, and the user's operating system and Chrome version. When a checked site is on Anthropic's site safety list, Anthropic also keeps a separate record that includes the site's host name, with no account ID, organization ID, or IP address. |
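
For usage analytics, turning off the switch and deleting the stored counts are separate actions. The following minimal sketch models that difference. `UsageStore` and its fields are hypothetical names, and the sketch reduces each report to a single token count.

```python
from dataclasses import dataclass, field
from datetime import date


@dataclass
class UsageStore:
    """Hypothetical model of the usage analytics rules, not a real API."""
    reporting_on: bool = False  # The switch is off by default.
    counts: list[int] = field(default_factory=list)
    deletion_requests: list[date] = field(default_factory=list)

    def report(self, tokens: int) -> None:
        # New counts arrive only while the switch is on.
        if self.reporting_on:
            self.counts.append(tokens)

    def delete_counts(self, requested_on: date) -> None:
        # Deleting clears the counts but leaves a record of the request.
        self.counts.clear()
        self.deletion_requests.append(requested_on)


store = UsageStore()
store.report(100)  # Not stored: the switch is off.
store.reporting_on = True
store.report(200)  # Stored.
store.reporting_on = False
store.report(300)  # Not stored, and the earlier count remains.
print(store.counts)  # [200]

store.delete_counts(date(2025, 1, 1))
print(store.counts, len(store.deletion_requests))  # [] 1
```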

### Support data

| Data | Does Anthropic store it? |
| - | - |
| Messages that your administrators or users send to Anthropic support from claude.ai | **Yes.** Anthropic and its support vendor store each conversation. A conversation can include the sender's name, email address, account ID, and role, and details of your organization such as its name and plan. |
| Details that Anthropic's support vendor receives whether or not anyone contacts support | **Yes.** Anthropic sends the vendor a record with details such as your organization's ID, name, plan, creation time, and a count of members and pending invitations. Anthropic sends the record when your organization is created and again at some later events, such as when a person accepts an invitation. When a person opens the user menu on claude.ai, the page loads the vendor's chat script. Through the script, the vendor receives details such as the person's name, email address, account ID, and role, and the organizations that the person belongs to. |

## What the app sends to Anthropic

The app contacts `api.anthropic.com` at every launch to check the user's sign-in and download the configuration. While the app runs, it contacts `api.anthropic.com` again every 10 minutes by default to check for configuration changes. The app contacts `claude.ai` when the user signs in, and the sign-in pages load scripts and browser checks from other [required hosts](/docs/third-party/claude-desktop/admin-console#required-hosts).
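
This schedule can help you estimate how often a device appears in your firewall logs. The following minimal sketch assumes exact timing and counts each check once, although one check might involve several requests. `run_session` and its parameters are hypothetical.

```python
from collections.abc import Callable

DEFAULT_INTERVAL_MINUTES = 10  # The default interval between configuration checks.


def run_session(
    check: Callable[[int], None],
    session_minutes: int,
    interval: int = DEFAULT_INTERVAL_MINUTES,
) -> None:
    """Hypothetical schedule: call check with the minute of each contact."""
    check(0)  # At launch: check the sign-in and download the configuration.
    for minute in range(interval, session_minutes + 1, interval):
        check(minute)  # While running: look for configuration changes.


contacts: list[int] = []
run_session(contacts.append, session_minutes=8 * 60)
print(len(contacts))  # 49
```

Under these assumptions, an 8-hour session has one check at launch and 48 periodic checks.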

### Telemetry defaults

The [telemetry categories and keys](/docs/third-party/claude-desktop/telemetry#telemetry-categories) and the [egress hosts](/docs/third-party/claude-desktop/firewall) apply unchanged in an Enterprise Admin Console deployment. Essential and non-essential telemetry are on until you turn them off on the **Telemetry & updates** page. In Claude Desktop 20.3155.0 or later, your organization's [data terms](/docs/third-party/claude-desktop/telemetry#essential-telemetry) can also turn off essential telemetry. The app automatically attributes crash reports and product analytics to your organization, and it also attributes product analytics to the signed-in user's Claude account. An OpenTelemetry collector that you configure on the same page must use an `https://` endpoint.
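
The essential telemetry rule and the endpoint rule can be sketched as two small checks. The function names are hypothetical, and the sketch assumes that versions compare as numeric parts. It leaves out the effect of the **Keep only your organization ID and restrictions on disk** switch on crash reports.

```python
from urllib.parse import urlparse

DATA_TERMS_MIN_VERSION = (20, 3155, 0)


def parse_version(version: str) -> tuple[int, ...]:
    # Assumption: versions are dot-separated numbers, compared part by part.
    return tuple(int(part) for part in version.split("."))


def sends_essential_telemetry(version: str, blocked: bool, restricting_terms: bool) -> bool:
    """Hypothetical check of the switch and the organization's data terms."""
    if blocked:
        return False  # An administrator turned it off.
    # Data terms take effect only in newer releases.
    return not (restricting_terms and parse_version(version) >= DATA_TERMS_MIN_VERSION)


def is_valid_collector(url: str) -> bool:
    """Hypothetical check that the collector uses an https:// endpoint."""
    parsed = urlparse(url)
    return parsed.scheme == "https" and bool(parsed.hostname)


print(sends_essential_telemetry("7.37095.0", False, True))  # True
print(sends_essential_telemetry("20.3155.0", False, True))  # False
print(is_valid_collector("http://otel.example.com"))        # False
```

The numeric comparison matters here, because `"7.37095.0"` sorts after `"20.3155.0"` as plain text.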

## Configuration kept on devices

In Claude Desktop 2.7032.0 or later, each device keeps a partial copy of the last configuration that it downloaded from the admin console. The app applies the copy at the next launch, before it has downloaded the current configuration. The copy holds the following:

* Your organization's ID and name
* The **Block essential telemetry** and **Block nonessential telemetry** switches
* The **Microsoft 365 native sign-in broker** and **Default Quick Entry shortcut** settings
* Some restrictions, such as **Block nonessential services** turned on or **Allow local MCP servers** turned off. From Claude Desktop 7.37095.0, those restrictions include **Block auto-updates** turned on.

The copy can also hold the **Disabled built-in tools** list and, when it's turned on, the **Skip WebFetch domain check** switch. The copy doesn't hold other lists, such as the folders and network hosts the app may use, and it doesn't record whether the Claude and Code tabs are available. Signing out of Claude Desktop deletes the copy.
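
One way to read these rules is as a filter over the downloaded configuration. The following minimal sketch uses hypothetical key names, covers only the restrictions named in the list, and assumes that the copy holds a restriction only in its restrictive state.

```python
# All key names are hypothetical, not the app's configuration keys.
ALWAYS_KEPT = {
    "org_id",
    "org_name",
    "block_essential_telemetry",
    "block_nonessential_telemetry",
    "m365_native_broker",
    "quick_entry_shortcut",
}

# Assumption: a restriction is kept only when it has the value shown here.
RESTRICTIVE_VALUES = {
    "block_nonessential_services": True,
    "allow_local_mcp_servers": False,
}


def device_copy(config: dict, version: tuple[int, int, int]) -> dict:
    """Return the part of the configuration that the sketch keeps on disk."""
    restrictive = dict(RESTRICTIVE_VALUES)
    if version >= (7, 37095, 0):
        restrictive["block_auto_updates"] = True
    return {
        key: value
        for key, value in config.items()
        if key in ALWAYS_KEPT or (key in restrictive and restrictive[key] == value)
    }


config = {
    "org_id": "org-123",
    "allow_local_mcp_servers": True,   # Not restrictive, so it's dropped.
    "block_auto_updates": True,        # Kept only in newer releases.
    "allowed_hosts": ["example.com"],  # Lists of hosts are dropped.
}
print(device_copy(config, (2, 7032, 0)))   # {'org_id': 'org-123'}
print(device_copy(config, (7, 37095, 0)))  # {'org_id': 'org-123', 'block_auto_updates': True}
```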

### Keep less on devices

To keep less on devices, open **Organization settings**, go to the **Telemetry & updates** page under **Desktop 3P**, and turn on the **Keep only your organization ID and restrictions on disk** switch. The copy then holds only your organization ID and restrictions. Releases before 2.7032.0 keep the whole configuration except secrets, and ignore the switch.

When you turn on the switch, a running app trims its copy at its next configuration check (every 10 minutes by default), without a relaunch. An app that isn't running trims its copy at the next launch that downloads the configuration. Turning on the switch has two effects for users:

* From the first launch after a device trims its copy, the app sends no crash reports to Anthropic, even while the **Block essential telemetry** switch is off. Error stack traces and performance timings still leave the device while that switch is off. An app that is already running keeps sending crash reports until it relaunches. For support without crash reports, you collect logs from affected devices yourself, as described under [Essential telemetry](/docs/third-party/claude-desktop/telemetry#essential-telemetry).
* The sign-in screen can't show your organization's name until the app has downloaded the configuration.
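
The order of events determines when crash reports stop. The following minimal sketch assumes that **Block essential telemetry** is off and that every launch downloads the configuration. `Device` and its fields are hypothetical.

```python
from dataclasses import dataclass


@dataclass
class Device:
    """Hypothetical model of when crash reports stop."""
    keep_less_switch: bool = False
    copy_trimmed: bool = False
    crash_reports: bool = True

    def check_config(self) -> None:
        # A configuration download trims the copy when the switch is on.
        if self.keep_less_switch:
            self.copy_trimmed = True

    def launch(self) -> None:
        # Crash reports stop from the first launch after the copy is trimmed.
        self.crash_reports = not self.copy_trimmed
        self.check_config()


running = Device()
running.launch()
running.keep_less_switch = True
running.check_config()        # The periodic check trims the copy.
print(running.crash_reports)  # True
running.launch()
print(running.crash_reports)  # False
```

Under these assumptions, an app that was closed when you turned on the switch trims its copy at its next launch and stops crash reports at the launch after that.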

## Shared computers

Give each user their own computer login. Claude Desktop keeps conversation history for each computer login and organization, not for each Claude account, and **Log out** doesn't delete it. Members of your organization who share a computer login see each other's conversations. If people must share a login, ask each person to choose **Log out** from the account menu when they finish, so that the next person signs in with their own Claude account.
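
The following minimal sketch shows why a shared login exposes conversations: the Claude account isn't part of the key that selects the history. The names and the in-memory store are hypothetical and don't reflect how the app lays out files.

```python
from collections import defaultdict

# Hypothetical store, keyed by (computer login, organization).
history: defaultdict[tuple[str, str], list[str]] = defaultdict(list)


def save(login: str, org: str, account: str, title: str) -> None:
    # The account appears in the entry but not in the key.
    history[(login, org)].append(f"{account}: {title}")


def visible(login: str, org: str) -> list[str]:
    # Anyone on the same login and organization sees every entry.
    return list(history.get((login, org), []))


save("front-desk", "org-123", "ana", "Budget draft")
save("front-desk", "org-123", "ben", "Travel plan")
print(visible("front-desk", "org-123"))  # ['ana: Budget draft', 'ben: Travel plan']
print(visible("ben-login", "org-123"))   # []
```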