# Migrate to the admin console or use it with MDM
Source: https://claude.com/docs/third-party/claude-desktop/admin-console-migration

Move a Claude Desktop fleet and its users' work to the Enterprise Admin Console, see which settings a managed profile still controls, or return to MDM.

You can move a fleet from [MDM](/docs/third-party/claude-desktop/mdm), a [bootstrap server](/docs/third-party/claude-desktop/bootstrap), or [in-app configuration](/docs/third-party/claude-desktop/in-app-configuration) to the [Enterprise Admin Console](/docs/third-party/claude-desktop/admin-console) and keep your inference provider, unless that provider is the [Claude API](/docs/third-party/claude-desktop/admin-console#limitations). Users' earlier work stays on each device. With automatic import on, the app copies that work on the same device so it appears under your organization.

## Migrate an existing fleet to the admin console

First [request an organization and connect your identity provider](/docs/third-party/claude-desktop/admin-console#set-up-the-admin-console). Then try these steps on a test device.

> [!WARNING]
>
> With automatic import on, the app migrates users' work once on each device, the next time it starts after the user signs in to your organization. Finish the configuration before users sign in.
>
> A device that already migrated into another admin console organization, such as a test organization, doesn't migrate again. You can [let its user import earlier sessions](#what-is-not-migrated) instead.

**1. Import your configuration**

[Import your current configuration file](#start-from-an-existing-configuration-file), and put settings that differ between groups in [permission policies](/docs/third-party/claude-desktop/admin-console#per-group-permission-policies). Configure every setting you rely on in the console, because the console's configuration replaces the profile's.

**2. Check the settings that affect migration**

Check these under **Organization settings > Desktop 3P**:

* **Users' work**: on the **Capabilities** page, under **Claude.ai data import**, turn the **Automatically import earlier third-party sessions** switch on to migrate users' work, or off to skip the migration. The default [depends on your inference provider](#what-automatic-import-does).
* **Plugins, skills, and scheduled tasks**: the app skips uploaded plugins, saved skills, or scheduled tasks if you turned off the matching feature. It also skips optional plugins that you don't offer yet, so add your marketplaces on the **Plugins** page. Changing those settings later doesn't migrate the skipped items.
* **Designs and slide decks**: if users have any, [turn on Design and Slides](/docs/third-party/claude-desktop/design-and-slides#turn-on-design-and-slides)
* **Telemetry**: essential and non-essential telemetry are off by default with a bootstrap server, and on with the console. To keep them off, turn on the **Block essential telemetry** and **Block nonessential telemetry** switches on the **Telemetry & updates** page.

> [!WARNING]
>
> A migrated scheduled task that was turned on and [arrives on **Auto**](#scheduled-tasks-after-migration) starts in that mode at its next scheduled time, and the user isn't asked first. To prevent this, turn off **Allow Auto mode** ([`autoModeEnabled`](/docs/third-party/claude-desktop/configuration#automodeenabled)) on the **Capabilities** page, and in any [permission policy](/docs/third-party/claude-desktop/admin-console#per-group-permission-policies) that turns it on, before users sign in. This turns Auto mode off for every session and task.
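
Auto mode has to be off in more than one place, so a checklist in code can help. This minimal sketch lists the places that still leave it on. Only the `autoModeEnabled` key comes from this page. The function, the dictionary layout, and the policy names are hypothetical stand-ins for values you copy from the console.

```python
def auto_mode_sources(org_settings: dict, policies: dict) -> list:
    """List the places that still leave Auto mode available (hypothetical helper)."""
    sources = []
    # The Code tab offers Auto unless the key is false, so an unset key counts as on.
    if org_settings.get("autoModeEnabled") is not False:
        sources.append("Capabilities page")
    # Flag only the policies that explicitly turn Auto mode on.
    for name, settings in policies.items():
        if settings.get("autoModeEnabled") is True:
            sources.append(f"policy: {name}")
    return sources


# Hypothetical policy names and layout.
policies = {"engineering": {"autoModeEnabled": True}, "finance": {}}
print(auto_mode_sources({"autoModeEnabled": False}, policies))  # ['policy: engineering']
```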

**3. Update Claude Desktop**

Update devices to Claude Desktop 5.11492.0 or later. [Earlier releases migrate fewer items](#devices-that-migrated-on-an-earlier-release), and a later update brings over few or none of the items they skipped.
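
If you check versions from a device inventory, compare them as numbers. As text, `5.1231.0` sorts after `5.11492.0` even though it's the earlier release. This minimal sketch assumes that versions are dot-separated integers, like the ones on this page. The helper names and the inventory are hypothetical.

```python
MIN_VERSION = "5.11492.0"


def parse_version(version: str) -> tuple:
    """Split a version into integers (assumes dot-separated numbers only)."""
    return tuple(int(part) for part in version.split("."))


def needs_update(installed: str) -> bool:
    """Return True if the installed version is below the minimum."""
    return parse_version(installed) < parse_version(MIN_VERSION)


# Hypothetical inventory of device names and installed versions.
inventory = {"laptop-a": "5.1231.0", "laptop-b": "20.10192.0"}
print([name for name, v in inventory.items() if needs_update(v)])  # ['laptop-a']
```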

**4. Remove the managed profile**

Remove the Claude Desktop configuration profile or registry policy, including one that carries only bootstrap keys. Delete the keys (in the Windows registry, the values) instead of leaving them empty. For example, if only an empty `bootstrapUrl` is left, the app ignores the admin console and opens standard Claude Desktop. On Windows, check both `HKLM\SOFTWARE\Policies\Claude` and `HKCU\SOFTWARE\Policies\Claude`.
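
To confirm the cleanup on a Windows test device, you could list the values that are still set in both hives, including empty ones. This read-only sketch uses Python's standard `winreg` module and reads only the values directly under the policy key, not subkeys. The helper names are hypothetical, and `ALLOWED` is an assumption that you extend with any keys you mean to keep.

```python
import sys

POLICY_PATH = r"SOFTWARE\Policies\Claude"
ALLOWED = {"forceLoginOrgUUID"}  # Assumption: add any other keys you keep.


def find_leftovers(values: dict, allowed: set) -> list:
    """Return sorted (name, is_empty) pairs for values outside the allowed set."""
    return sorted(
        (name, data in ("", b"", [], None))
        for name, data in values.items()
        if name not in allowed
    )


def read_policy_values(hive_name: str) -> dict:
    """Read the values directly under the policy key, or {} if the key is missing."""
    import winreg  # Available on Windows only.

    try:
        with winreg.OpenKey(getattr(winreg, hive_name), POLICY_PATH) as key:
            count = winreg.QueryInfoKey(key)[1]  # Number of values under the key.
            entries = [winreg.EnumValue(key, i) for i in range(count)]
    except FileNotFoundError:
        return {}
    return {name: data for name, data, _type in entries}


if sys.platform == "win32":
    for hive in ("HKEY_LOCAL_MACHINE", "HKEY_CURRENT_USER"):
        print(hive, find_leftovers(read_policy_values(hive), ALLOWED))
```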

You can keep a profile that sets only [app-behavior keys](/docs/third-party/claude-desktop/mdm#update-keys-and-managed-precedence) and [`forceLoginOrgUUID`](/docs/third-party/claude-desktop/admin-console-sign-in#allow-only-your-organization-with-mdm).

Some devices need different handling:

* **Devices that need a network proxy**: [keep the network proxy keys](#devices-that-need-a-network-proxy)
* **Devices that keep a profile with any other key**: see [Devices with a managed profile](#devices-with-a-managed-profile)
* **Devices configured in the app**: the user signs out and chooses the Anthropic sign-in option, as described under [Single-machine setup](/docs/third-party/claude-desktop/installation#single-machine-setup)

**5. Have users sign in**

Have users [sign in to Claude with their work email address and restart the app](/docs/third-party/claude-desktop/admin-console#user-sign-in-steps). If automatic import is on, tell them what to expect by sending them [Automatic import of earlier third-party sessions](/docs/third-party/claude-desktop/import#automatic-import-of-earlier-third-party-sessions).

### Start from an existing configuration file

The console reads JSON, `.reg` files, `.mobileconfig` profiles, and XML `.plist` files. Get the file from wherever you manage your configuration today:

> [tab] macOS
>
> Use the `.mobileconfig` profile or XML `.plist` file that your MDM deploys. For a signed profile or a binary `.plist` file, the console shows the command that converts it.

> [tab] Windows
>
> Use the `.reg` file that you deploy. With Group Policy or Intune, use a device that has the policy. Open Command Prompt in a folder that doesn't sync to a cloud drive, then run this command:
>
> ```bat Command Prompt
> reg export HKLM\SOFTWARE\Policies\Claude claude-policy.reg /y
> ```
>
> The command writes `claude-policy.reg` to that folder. If the command doesn't write a file, or the console reads no settings from the file, replace `HKLM` with `HKCU` and run the command again. `claude-policy.reg` holds every value in plain text, including any credential that the policy sets, so delete it after the upload.

> [tab] Linux
>
> Use `/etc/claude-desktop/managed-settings.json`.

> [tab] Bootstrap or JSON
>
> Use the JSON that your bootstrap server returns. If you write the JSON yourself, put the keys at the top level, named exactly as in the [configuration reference](/docs/third-party/claude-desktop/configuration).

> [tab] Claude Desktop
>
> Open the [in-app configuration window](/docs/third-party/claude-desktop/in-app-configuration#open-the-configuration-window):
>
> * **On the workstation where you built the configuration**: go to **Export > JSON config**
> * **On a device that an MDM profile or registry policy configures**: go to **Export > JSON config (redacted)**, which requires Claude Desktop 4.23118.0 or later. The file masks the values of API key, token, and header settings. Before you upload or share the file, check its URLs, arguments, and text fields for other secrets.
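
A redacted export can still hold secrets in URLs, arguments, and text fields. As a first pass over a JSON file, this minimal sketch flags strings whose path or value looks like a credential. The pattern is an assumption and will miss some secrets, so still read the file yourself. The `exampleArgs` key and all sample values are hypothetical.

```python
import json
import re

# Assumption: these words, or user:password in a URL, suggest a secret.
SUSPECT = re.compile(r"key|token|secret|password|bearer|://[^/\s@]+:[^/\s@]+@", re.I)


def find_suspects(node, path=""):
    """Yield the path of each string whose path or value matches SUSPECT."""
    if isinstance(node, dict):
        for key, value in node.items():
            yield from find_suspects(value, f"{path}.{key}" if path else key)
    elif isinstance(node, list):
        for index, value in enumerate(node):
            yield from find_suspects(value, f"{path}[{index}]")
    elif isinstance(node, str) and (SUSPECT.search(path) or SUSPECT.search(node)):
        yield path


# Hypothetical export; exampleArgs isn't a real configuration key.
config = json.loads("""{
  "bootstrapUrl": "https://config.example.com/claude?token=abc123",
  "deploymentMode": "3p",
  "exampleArgs": ["--verbose", "--password=example"]
}""")
print(list(find_suspects(config)))  # ['bootstrapUrl', 'exampleArgs[1]']
```

The sketch prints paths, not values, so its output doesn't expose the secrets it finds.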

Then import the file:

1. Go to **Organization settings > Desktop 3P > Connection** and click **Import configuration…**.
2. Choose the file or paste its text.
3. Review the changes and the list of values that the console can't store, such as API keys and bootstrap keys. If the file's connection can't be stored, the console keeps your saved connection.
4. Make sure that the file's [request headers hold no secret](/docs/third-party/claude-desktop/admin-console#keep-secrets-out-of-the-console), then click **Replace configuration**.

A configuration file can turn automatic import on or off. After you click **Replace configuration**, and before users sign in, check the **Automatically import earlier third-party sessions** switch on the **Capabilities** page.

### What automatic import does

With automatic import on, the app copies [users' work](#what-is-migrated) on the same device, without asking users, so the work appears under your organization. The default depends on the inference provider that the console gives the user:

* **Claude Platform on AWS, Claude Models on Google Cloud (Anthropic managed), or Microsoft Foundry**: off. Users start with an empty history, and the app doesn't copy their earlier work until you turn automatic import on.
* **Any other provider**: on
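
The defaults above can be sketched as a lookup. This is a minimal model, assuming that a switch you set yourself overrides the default. The function is hypothetical, and the strings are the provider names from this page, not configuration values.

```python
from typing import Optional

# Display names from this page, not configuration values.
OFF_BY_DEFAULT = {
    "Claude Platform on AWS",
    "Claude Models on Google Cloud (Anthropic managed)",
    "Microsoft Foundry",
}


def auto_import_on(provider: str, switch: Optional[bool] = None) -> bool:
    """Return the switch if set (assumed to win), else the provider's default."""
    if switch is not None:
        return switch
    return provider not in OFF_BY_DEFAULT


print(auto_import_on("Microsoft Foundry"))        # False
print(auto_import_on("Microsoft Foundry", True))  # True
```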

To turn automatic import on or off, go to **Organization settings > Desktop 3P > Capabilities**. Under **Claude.ai data import**, click the **Automatically import earlier third-party sessions** switch, and then click **Save changes**.

The app sends migrated work to the inference provider that the console gives the user, even if the user did that work with a different provider:

* **Scheduled tasks** that arrive turned on run on the console's provider at their next scheduled time
* **Memory and instructions** go to the console's provider in new conversations
* **Chats, tasks, and Code sessions** go to the console's provider when the user continues them. Chats and tasks also go to that provider when Claude [reads them from another conversation](/docs/third-party/claude-desktop/data-storage#access-between-chats-and-tasks).

To see who handles that data, read [Data handling by provider](/docs/third-party/claude-desktop/overview#data-handling-by-provider).

Set the switch before users sign in. If you turn it on later, each device migrates the next time the app starts, and any scheduled task that a user recreated in the meantime appears twice. The earlier copy can arrive turned off, or both copies can run, so ask users to check their scheduled tasks. If you turn the switch off later, devices that already migrated keep their items.
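
The timing matters because the migration runs once on each device. This minimal sketch models that rule with a hypothetical `Device` class. It isn't the app's code, and it leaves out the items that some later updates bring over.

```python
from dataclasses import dataclass


@dataclass
class Device:
    """Hypothetical model of one device's migration state."""

    signed_in: bool = False
    migrated: bool = False

    def start_app(self, switch_on: bool) -> bool:
        """Return True if this start runs the migration."""
        if self.signed_in and switch_on and not self.migrated:
            self.migrated = True  # Stays True, even if the switch goes off later.
            return True
        return False


device = Device(signed_in=True)
starts = [device.start_app(switch) for switch in (False, True, True, False)]
print(starts, device.migrated)  # [False, True, False, False] True
```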

### What is migrated

With automatic import on, Claude Desktop 5.11492.0 or later migrates these items in the background. The originals stay in place, so migrated sessions use disk space a second time.

* Sessions in the Claude and Code tabs, in their custom groups in the sidebar. Tasks keep their connected folders. Sessions in the Claude tab keep their attached files, apart from those under [What is not migrated](#what-is-not-migrated).
* Projects, with their descriptions, folders, and sidebar pins
* Live artifacts (interactive pages), with their earlier versions
* [Designs and slide decks](/docs/third-party/claude-desktop/design-and-slides), with Claude Desktop 7.37095.0 or later
* Memory, unless the user paused it
* Users' global instructions and **Instructions for Claude**, unless they already set them in your organization
* [Scheduled tasks](#scheduled-tasks-after-migration) and their history, except one-time tasks whose time has passed
* Plugins that users uploaded, unless [`userPluginUploadsEnabled`](/docs/third-party/claude-desktop/configuration#userpluginuploadsenabled) is `false`
* Skills that users saved, unless [`skillCreationEnabled`](/docs/third-party/claude-desktop/configuration#skillcreationenabled) is `false`
* Optional organization plugins that users turned on, if you offer them from your plugins directory, from a marketplace that your inference gateway serves, or from a marketplace at the same repository or URL as before
* Users' choices to turn off or remove plugins that your organization installs automatically, with Claude Desktop 20.10192.0 or later. On earlier versions, these plugins are installed and turned on again.
* Users' choices to turn off tools and connectors, or to have Claude ask before it uses a tool, with Claude Desktop 20.12914.0 or later. These choices don't carry over to a connector that has a different name in your organization. On some earlier versions, these tools are on again after the move.
* Sessions that users imported from a [Claude Desktop export](/docs/third-party/claude-desktop/move-to-new-device#move-data-with-an-export) or a folder, and the projects and scheduled tasks of an export that they imported with **Import as my own**
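
Several items in the list depend on the app version or on a setting. This minimal sketch collects those conditions so you can see what a device would migrate. The versions and keys come from the list. The function and its labels are hypothetical, and conditions that depend on the user or on your marketplaces are left out.

```python
def gated_items(version: str, settings: dict) -> dict:
    """Map each version- or setting-gated item to whether it migrates (hypothetical)."""
    current = tuple(int(part) for part in version.split("."))
    if current < (5, 11492, 0):
        raise ValueError("the list applies to 5.11492.0 or later")
    return {
        "designs and slide decks": current >= (7, 37095, 0),
        # These two are skipped only when the key is explicitly false.
        "uploaded plugins": settings.get("userPluginUploadsEnabled") is not False,
        "saved skills": settings.get("skillCreationEnabled") is not False,
        "plugin opt-outs": current >= (20, 10192, 0),
        "tool and connector choices": current >= (20, 12914, 0),
    }


result = gated_items("7.37095.0", {"skillCreationEnabled": False})
print([item for item, migrates in result.items() if migrates])
# ['designs and slide decks', 'uploaded plugins']
```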

### What is not migrated

Users set up these items again:

* Links on each [project's page](/docs/third-party/claude-desktop/import#open-the-page-of-a-project), and [access to a project's folder in Chat](/docs/third-party/claude-desktop/import#make-an-imported-project-folder-readable-in-chat)
* [Design systems that they added on the computer](/docs/third-party/claude-desktop/design-and-slides#add-a-design-system-on-one-computer)
* Sidebar pins of sessions and scheduled tasks
* Marketplaces that they added, the plugins from those marketplaces, and optional organization plugins that the migration skipped
* App preferences for the model and notifications, and per-tool permissions other than those under [What is migrated](#what-is-migrated)
* "Always allow" choices in tasks in the Claude tab and in scheduled tasks
* Files attached to Code sessions, and some files attached in the Claude tab. These include configuration files such as `CLAUDE.md`, `.mcp.json`, and `.env`, and files that a nearly full disk had no room for.
* The sign-in to any connector that asks them to click **Connect**. If users sign in with your identity provider (OIDC), every connector they had signed in to asks again. A server that accepts a token in a header can use a [**Headers helper script**](/docs/third-party/claude-desktop/admin-console#keep-secrets-out-of-the-console) instead.

Users can bring in their claude.ai conversations, and any local sessions that the migration left out, with the [import wizard](/docs/third-party/claude-desktop/import#open-the-import-wizard). To allow this, turn on the **Enable import** switch (off by default) under **Claude.ai data import** on the **Capabilities** page.

### Scheduled tasks after migration

Each scheduled task arrives with **Default model**, and stays on or off as it was. If the user had already made a scheduled task in your organization, the user's earlier tasks in the same tab (Claude or Code) can arrive turned off instead. A task's permission mode can change:

* **A task that ran on Auto or in bypass permissions mode**: it arrives on **Auto** if its tab offers that mode when the device migrates. The Claude tab offers it only if [`autoModeEnabled`](/docs/third-party/claude-desktop/configuration#automodeenabled) is `true`. The Code tab offers it unless `autoModeEnabled` is `false` or a managed Claude Code setting turns Auto mode off.
* **Any other task, or one whose tab doesn't offer Auto**: it arrives without its permission mode. Until the user sets the mode again, a run that needs an approval waits for them.
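
The two tabs treat an unset `autoModeEnabled` differently. This minimal sketch restates the rules above to show the difference. The function, the mode and tab strings, and the `claude_code_blocks_auto` parameter are hypothetical labels, not values from the app.

```python
from typing import Optional


def migrated_mode(
    old_mode: str,
    tab: str,
    auto_mode_enabled: Optional[bool],      # None means the key is unset.
    claude_code_blocks_auto: bool = False,  # Hypothetical: a managed Claude Code setting.
) -> Optional[str]:
    """Return "auto", or None if the task arrives without a permission mode."""
    if tab == "claude":
        offers_auto = auto_mode_enabled is True
    elif tab == "code":
        offers_auto = auto_mode_enabled is not False and not claude_code_blocks_auto
    else:
        raise ValueError(f"unknown tab: {tab}")
    if old_mode in ("auto", "bypass") and offers_auto:
        return "auto"
    return None


print(migrated_mode("bypass", "claude", None))  # None
print(migrated_mode("bypass", "code", None))    # auto
```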

### Devices that migrated on an earlier release

If a device migrated before Claude Desktop 5.11492.0, send its user [the list of items to check](/docs/third-party/claude-desktop/import#if-the-automatic-copy-ran-on-an-earlier-version). An update can bring over some of the missing items, but only while [automatic import is on](#what-automatic-import-does). Turning on automatic import also migrates the devices that haven't migrated yet.

> [accordion] What an update brings over
>
> A device that migrated before one of these releases gets the items listed for that release the first time it starts that release or a later one, if the **Automatically import earlier third-party sessions** switch is on:
>
> * **7.37095.0**: designs and slide decks. Until then, they stay on the device but aren't listed.
> * **5.1231.0**: the work of a user who had projects, scheduled tasks, or instructions but no sessions. Projects and scheduled tasks that the user recreated appear twice, and a migrated task that was turned on runs in addition to the new task. The migrated task can arrive on **Auto** unless `autoModeEnabled` is `false` when the device updates.
> * **2.42304.0**: optional organization plugins from a marketplace at the same repository or URL as before
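
An update brings an item over when its release is later than the version the device migrated on and no later than the version it now runs. This minimal sketch applies that range check to the three releases above. The function and labels are hypothetical, and it doesn't track items that an earlier update already brought over.

```python
# Releases from this page, with short hypothetical labels.
RELEASES = [
    ((7, 37095, 0), "designs and slide decks"),
    ((5, 1231, 0), "work of users without sessions"),
    ((2, 42304, 0), "optional organization plugins"),
]


def brought_over(migrated_on: tuple, running: tuple, switch_on: bool) -> list:
    """List the items whose release falls in (migrated_on, running]."""
    if not switch_on:
        return []
    return [item for release, item in RELEASES if migrated_on < release <= running]


print(brought_over((4, 23118, 0), (7, 37095, 0), True))
# ['designs and slide decks', 'work of users without sessions']
```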

## Devices with a managed profile

A managed profile is a macOS configuration profile, a Windows registry policy, or the Linux `/etc/claude-desktop/managed-settings.json` file. If the profile sets any key other than [app-behavior keys](/docs/third-party/claude-desktop/mdm#update-keys-and-managed-precedence), the device uses the profile's configuration until its user moves the device to the admin console. You can [prevent the move or allow it only for your organization](/docs/third-party/claude-desktop/admin-console-sign-in#keep-a-device-on-its-managed-profile).

Moving a device requires Claude Desktop 2.37337.0 or later. To move a device:

1. If the profile sets an inference provider or bootstrap keys, choose **Log out** from the account menu, then **Or sign in with Claude.ai**. If that option is missing, remove [`deploymentMode`](/docs/third-party/claude-desktop/configuration#deploymentmode) from the profile, and [`disableDeploymentModeChooser`](/docs/third-party/claude-desktop/configuration#disabledeploymentmodechooser) from the profile and your bootstrap server's response.
2. Sign in to your organization.
3. If the app asks **Which organization do you want to work in?**, choose your organization. Otherwise, restart the app when it asks.

The device then stays on the console's configuration at later launches. Deploying the profile again doesn't move the device back, except as described under [Return a fleet to MDM](#return-a-fleet-to-mdm).

After the move, remove the profile's inference provider and bootstrap keys. The device keeps opening the console's configuration until its user signs out or switches away. While those keys stay, users can go back to the profile's configuration from the account menu or the sign-in screen. [**Require this organization in Claude Desktop**](/docs/third-party/claude-desktop/admin-console-sign-in#require-users-to-switch-to-your-organization) doesn't remove the profile from the **Which organization do you want to work in?** question.
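
The move can involve two rounds of key removal: one if **Or sign in with Claude.ai** is missing, and one after the move. This minimal sketch shows both on plain dictionaries. `exampleProviderKey`, the URL, and the `without` helper are hypothetical, so substitute the provider and bootstrap keys that your profile sets.

```python
def without(settings: dict, keys: set) -> dict:
    """Return a copy with the keys deleted, not left empty (hypothetical helper)."""
    return {key: value for key, value in settings.items() if key not in keys}


# Hypothetical profile; exampleProviderKey stands in for your provider keys.
profile = {
    "deploymentMode": "3p",
    "disableDeploymentModeChooser": True,
    "bootstrapUrl": "https://config.example.com/claude",
    "exampleProviderKey": "example",
}
bootstrap_response = {"disableDeploymentModeChooser": True}

# Before the move: restore the sign-in option in the profile and the server response.
before_move = without(profile, {"deploymentMode", "disableDeploymentModeChooser"})
bootstrap_response = without(bootstrap_response, {"disableDeploymentModeChooser"})

# After the move: remove the provider and bootstrap keys.
after_move = without(before_move, {"bootstrapUrl", "exampleProviderKey"})
print(sorted(before_move), after_move)  # ['bootstrapUrl', 'exampleProviderKey'] {}
```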

### Which settings apply on a device with a managed profile

On a device whose profile sets only [app-behavior keys](/docs/third-party/claude-desktop/mdm#update-keys-and-managed-precedence), the console's settings apply, except for the keys that Claude Desktop takes from the profile alone.

If the profile sets any other key, including `forceLoginOrgUUID`, a device on the console's configuration still takes these settings from the profile:

* The [network proxy keys](/docs/third-party/claude-desktop/network-proxy#pin-a-proxy-from-managed-configuration).
* [`disableWslSessions`](/docs/third-party/claude-desktop/configuration#disablewslsessions).
* The keys described under [Keep a device on its managed profile](/docs/third-party/claude-desktop/admin-console-sign-in#keep-a-device-on-its-managed-profile).
* [`isLocalDevMcpEnabled`](/docs/third-party/claude-desktop/configuration#islocaldevmcpenabled) set to `false`, for local (stdio) servers in the console's managed MCP servers only. The app starts such a server only if the profile's own [`managedMcpServers`](/docs/third-party/claude-desktop/configuration#managedmcpservers) lists a local (stdio) server of the same name, and it uses the profile's command, arguments, and environment. The profile's value doesn't block local MCP servers that users add. To keep blocking them, turn off **Allow local MCP servers** on the console's **Connectors** page.

Other settings come from the console, including the inference provider, restrictions, telemetry, and the update, relaunch window, and re-check keys. The profile's values, and its bootstrap server's, don't apply even where the console leaves a setting unset. The app doesn't fall back to the profile's provider or server when it can't reach `api.anthropic.com`.
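
For a profile that sets keys beyond the app-behavior keys, the precedence can be sketched as follows. The function and `exampleKey` are placeholders.

```python
# Also add the network proxy keys and the keys that keep a device on its profile.
PROFILE_OWNED = {"disableWslSessions"}


def effective_settings(console: dict, profile: dict) -> dict:
    """Start from the console; other profile values never fill the gaps."""
    merged = {k: v for k, v in console.items() if k not in PROFILE_OWNED}
    merged.update({k: v for k, v in profile.items() if k in PROFILE_OWNED})
    return merged


# exampleKey is hypothetical; it doesn't apply even though the console leaves it unset.
print(effective_settings({}, {"disableWslSessions": True, "exampleKey": 1}))
# {'disableWslSessions': True}
```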

> [accordion] Before the app downloads the configuration at launch
>
> The app applies [what it kept of the last download](/docs/third-party/claude-desktop/admin-console-data#configuration-kept-on-devices), not the profile's values.
>
> From Claude Desktop 7.37095.0, what the device keeps of the last download includes the console's **Block auto-updates** switch if it was turned on. Updates then stay blocked at each launch until the app downloads a configuration at launch with the switch turned off. The block ends at that launch or the next one, or when the user signs out. If the switch was off, nothing from the console blocks updates before the app downloads the configuration.

### Devices that need a network proxy

Keep the [network proxy keys](/docs/third-party/claude-desktop/network-proxy#pin-a-proxy-from-managed-configuration) in a managed profile, because the console can't set them. With only these keys in its profile, the device [ignores the console's `relaunchEnforcementHours`](/docs/third-party/claude-desktop/mdm#update-keys-and-managed-precedence) and uses the default of 24 hours.

To use another value, set both `relaunchEnforcementHours` and `configRecheckIntervalMinutes` in the profile. To keep both keys in the console instead, add [`forceLoginOrgUUID`](/docs/third-party/claude-desktop/admin-console-sign-in#allow-only-your-organization-with-mdm) to the profile, which also limits sign-in on the device to your organization.
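
The three options for a device with proxy keys can be compared in a minimal sketch. `exampleProxyKey`, the organization ID, the numbers other than the 24-hour default, and the function are hypothetical. The sketch assumes that the console sets `relaunchEnforcementHours`.

```python
DEFAULT_HOURS = 24


def relaunch_hours(profile: dict, console_hours: int) -> int:
    """Return the relaunch window for a profile that holds proxy keys (hypothetical)."""
    if "forceLoginOrgUUID" in profile:
        return console_hours  # The console keeps both keys.
    has_relaunch = "relaunchEnforcementHours" in profile
    if has_relaunch != ("configRecheckIntervalMinutes" in profile):
        raise ValueError("set both keys in the profile, or neither")
    return profile.get("relaunchEnforcementHours", DEFAULT_HOURS)


proxy = {"exampleProxyKey": "http://proxy.example.com:8080"}  # Hypothetical key.
both = {**proxy, "relaunchEnforcementHours": 72, "configRecheckIntervalMinutes": 60}
pinned = {**proxy, "forceLoginOrgUUID": "<your-organization-id>"}
print([relaunch_hours(p, console_hours=48) for p in (proxy, both, pinned)])  # [24, 72, 48]
```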

## Return a fleet to MDM

To move devices off the admin console, deploy one of these profiles:

* **MDM or bootstrap delivery**: your earlier profile, with [`deploymentMode`](/docs/third-party/claude-desktop/mdm#restrict-a-device-to-one-deployment-mode) set to `3p` and [`disableDeploymentModeChooser`](/docs/third-party/claude-desktop/configuration#disabledeploymentmodechooser) set to `true`. Devices return to the profile's configuration at the app's next launch.
* **Standard Claude Desktop**: a profile of standard Claude Desktop keys that sets [`forceLoginOrgUUID`](/docs/cowork/hipaa-setup#what-each-claude-desktop-key-does) to the ID of the organization that your users move to

> [!WARNING]
>
> Keep a key that [restricts the deployment mode](/docs/third-party/claude-desktop/mdm#restrict-a-device-to-one-deployment-mode) (or, for standard Claude Desktop, `forceLoginOrgUUID`) in the profile. On Claude Desktop 2.37337.0 or later, without the key the device goes back to the admin console's configuration at its next launch, without asking the user. If the user's sign-in to your organization has expired or you removed the user, the app shows your organization's sign-in screen or a **Restart required** prompt instead.
>
> A device that left the admin console's configuration on an earlier release also goes back to it once it updates, so add `disableDeploymentModeChooser` to the profile before devices update. A key that you add later takes effect at the device's next launch.

Conversations created under the console's configuration stay on the device but don't appear in the app's history under the profile. To let users [import them](/docs/third-party/claude-desktop/import#open-the-import-wizard), set [`claudeAiImport`](/docs/third-party/claude-desktop/configuration#claudeaiimport) with `enabled` set to `true` in the profile.
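
For MDM or bootstrap delivery, this minimal sketch adds the keys from this section to an earlier profile and prints the result as JSON. The function and the URL are hypothetical. The nested object for `claudeAiImport` is an assumption, so check the configuration reference for how your platform's profile format encodes it.

```python
import json


def return_to_mdm(earlier: dict, allow_import: bool = False) -> dict:
    """Return a copy of the earlier profile with the keys that hold devices on it."""
    profile = {**earlier, "deploymentMode": "3p", "disableDeploymentModeChooser": True}
    if allow_import:
        # Assumption: claudeAiImport is a nested object; keep its other fields.
        profile["claudeAiImport"] = {**earlier.get("claudeAiImport", {}), "enabled": True}
    return profile


earlier = {"bootstrapUrl": "https://config.example.com/claude"}  # Hypothetical URL.
print(json.dumps(return_to_mdm(earlier, allow_import=True), indent=2))
```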