# Restrict Claude Desktop sign-in to your organization
Source: https://claude.com/docs/third-party/claude-desktop/admin-console-sign-in

Keep devices on your Enterprise Admin Console settings, keep personal accounts out of Claude Desktop, and manage users in several organizations.

The [Enterprise Admin Console](/docs/third-party/claude-desktop/admin-console) alone doesn't keep a device on your organization's settings. The app applies the settings on the device and stores the sign-in in the user's own [application data directory](/docs/third-party/claude-desktop/data-storage#where-data-lives). A user can stop using your settings, for example by signing out, deleting the app data, or setting up their own inference provider in the app.

## Limit Claude Desktop to your organization

These controls still apply when a user stops using your settings:

* **Device management**: [deploy `forceLoginOrgUUID`](#allow-only-your-organization-with-mdm) in a machine-level managed profile. The app then ignores an inference provider that a user sets up in the app and limits standard Claude Desktop sign-in to your organization. You continue to manage settings in the console.
* **Network**: at your firewall or secure web gateway, block inference endpoints other than your provider's. The app needs `api.anthropic.com` and `claude.ai`, so don't block those hosts. Instead, use [tenant restrictions](https://support.claude.com/en/articles/13198485-enforce-network-level-access-control-with-tenant-restrictions) to limit them to your Claude organizations, including your admin console organization.
* **Inference provider**: in your provider's access policies, set who can send model requests to your provider, whichever app or configuration the requests come from.
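
The network control amounts to a small per-host decision. The following is a minimal sketch of that decision, not a rule set for any real gateway. Only `api.anthropic.com` and `claude.ai` come from this page; the `.example` hosts, the `Action` names, and `decide` are hypothetical.

```python
from enum import Enum


class Action(Enum):
    """Hypothetical gateway outcomes."""
    ALLOW = "allow"
    TENANT_RESTRICT = "allow with tenant restrictions"
    BLOCK = "block"
    DEFAULT = "use the existing policy"


# Hosts the app needs: restrict them to your organizations, don't block them.
CLAUDE_HOSTS = {"api.anthropic.com", "claude.ai"}
# Hypothetical placeholders: replace with your provider's hosts and your block list.
PROVIDER_HOSTS = {"inference.provider.example"}
OTHER_INFERENCE_HOSTS = {"inference.other.example"}


def decide(host: str) -> Action:
    """Return the action for one destination host."""
    # Host names are case-insensitive and can carry a trailing dot.
    host = host.lower().rstrip(".")
    if host in CLAUDE_HOSTS:
        return Action.TENANT_RESTRICT
    if host in PROVIDER_HOSTS:
        return Action.ALLOW
    if host in OTHER_INFERENCE_HOSTS:
        return Action.BLOCK
    # Assumption: other traffic follows the rest of your gateway policy.
    return Action.DEFAULT


print(decide("claude.ai").value)  # allow with tenant restrictions
```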

### Allow only your organization with MDM

Set [`forceLoginOrgUUID`](/docs/cowork/hipaa-setup#what-each-claude-desktop-key-does) to your Claude organization's ID. If the device's profile sets only [app-behavior keys](/docs/third-party/claude-desktop/mdm#update-keys-and-managed-precedence), adding this key changes [which settings apply](/docs/third-party/claude-desktop/admin-console-migration#which-settings-apply-on-a-device-with-a-managed-profile).

**1. Update devices**

Update to Claude Desktop 2.37337.0 or later. Earlier versions ignore the admin console when this key is set.
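
To find devices that still need the update, compare versions number by number, because a text comparison sorts `2.9999.0` after `2.37337.0`. This is a minimal sketch, assuming you can export each device's app version from your device management tool. The device names, their versions, and the function names are hypothetical.

```python
MIN_VERSION = "2.37337.0"


def parse_version(text: str) -> tuple:
    """Turn '2.37337.0' into (2, 37337, 0) so parts compare as numbers."""
    # Assumption: versions contain only dot-separated integers.
    return tuple(int(part) for part in text.split("."))


def needs_update(devices: dict) -> list:
    """Return the sorted names of devices below the minimum version."""
    minimum = parse_version(MIN_VERSION)
    return sorted(
        name for name, version in devices.items()
        if parse_version(version) < minimum
    )


# Hypothetical inventory export: device name to app version.
inventory = {
    "laptop-a": "2.9999.0",
    "laptop-b": "2.37337.0",
    "laptop-c": "4.16336.0",
}
print(needs_update(inventory))  # ['laptop-a']
```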

**2. Copy the key and value**

Go to **Organization settings > Desktop 3P > Connection**. Under **Desktop sign-in**, copy the **Key** and the **Value** from the **Allow only this organization with device management (MDM)** row. The value isn't [`deploymentOrganizationUuid`](/docs/third-party/claude-desktop/configuration#deploymentorganizationuuid), which is a UUID you generate.

**3. Add the key to the managed profile**

Put the key in one of the [locations the app reads](/docs/third-party/claude-desktop/mdm#4-deploy-the-configuration). Enter a single ID without braces or quotation marks. For several organizations, enter a JSON array as one string, such as `["ID-1","ID-2"]`.

* **Windows**: use a String value (`REG_SZ`) in the same hive as the profile's other keys. The app ignores user policy (`HKCU`) when machine policy (`HKLM`) holds any value.
* **macOS**: if the Mac has a machine profile for the app, add the key to that profile.
* **[Configuration template](/docs/third-party/claude-desktop/mdm#export-a-configuration-template)**: use the **Required organization** setting.
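
The value is always one string, whether it holds one ID or several. This sketch builds that string and shows it as a property list entry. It assumes organization IDs are UUIDs; `format_value` and both IDs are hypothetical, and the output is a fragment, not a complete macOS profile.

```python
import json
import plistlib
import uuid


def format_value(org_ids: list) -> str:
    """Build the forceLoginOrgUUID value for one or more organization IDs."""
    ids = []
    for raw in org_ids:
        # Remove braces and quotation marks picked up when copying.
        cleaned = raw.strip().strip('{}"')
        # Assumption: IDs are UUIDs. Raises ValueError on a malformed ID.
        uuid.UUID(cleaned)
        ids.append(cleaned)
    if not ids:
        raise ValueError("at least one organization ID is required")
    if len(ids) == 1:
        return ids[0]
    # Several IDs: a compact JSON array, stored as one string.
    return json.dumps(ids, separators=(",", ":"))


# Hypothetical IDs: use the Value copied from the console instead.
ORG_A = "11111111-1111-4111-8111-111111111111"
ORG_B = "22222222-2222-4222-8222-222222222222"

value = format_value([ORG_A, ORG_B])
# plistlib writes a Python str as <string>, not as <array>.
fragment = plistlib.dumps({"forceLoginOrgUUID": value})
print(fragment.decode("utf-8"))
```

The same string is what you would enter as the `REG_SZ` data on Windows.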

**4. Restart Claude Desktop**

Restart the app after the profile reaches the device. A user who signs in to standard Claude Desktop with an account that isn't in your organization sees "This account is not approved by your enterprise admin" and can only log out.

If the value doesn't include your organization's ID, or the app can't read the value, the app uses only the profile and the console's settings stop applying. Correct the value and restart Claude Desktop. If the console's settings don't return, have the user [sign in to your organization again](/docs/third-party/claude-desktop/admin-console-migration#devices-with-a-managed-profile).
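
A check before deployment can catch both failure cases. This is a minimal sketch based on the two value formats this page describes, not the app's own parser. `lists_own_org` and the IDs are hypothetical.

```python
import json


def lists_own_org(value: str, own_org_id: str) -> bool:
    """Return True if the value is readable and includes own_org_id."""
    if value.startswith("["):
        # Several IDs: the string must be a JSON array of strings.
        try:
            ids = json.loads(value)
        except json.JSONDecodeError:
            return False
        if not all(isinstance(item, str) for item in ids):
            return False
    else:
        # One ID: braces or quotation marks make the match below fail.
        ids = [value]
    return own_org_id in ids


print(lists_own_org('["ID-1","ID-2"]', "ID-1"))  # True
print(lists_own_org('["ID-2"]', "ID-1"))         # False
print(lists_own_org('["ID-1",', "ID-1"))         # False
```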

If the profile selects the Claude API, `forceLoginOrgUUID` alone doesn't limit **Sign in with Claude Console**. See [Limit Claude Console sign-in to your organizations](/docs/third-party/claude-desktop/claude-api#limit-claude-console-sign-in-to-your-organizations).

### Keep a device on its managed profile

On Claude Desktop 2.37337.0 or later, a user who belongs to any organization that uses the admin console can move a device to that organization's configuration by signing in. The organization doesn't have to be yours. To prevent the move, or to allow it only for your organization, set one of these keys in the device's [managed profile](/docs/third-party/claude-desktop/admin-console-migration#devices-with-a-managed-profile):

* **Prevent the move**: set `deploymentMode` to `3p` in a profile that says what the app connects to, or to `1p` in a profile that leaves the device on standard Claude Desktop. The app ignores the admin console, and a device that already moved leaves the console's configuration at its next launch. Devices on versions before 4.16336.0 also need `disableDeploymentModeChooser`, as described under [Restrict a device to one deployment mode](/docs/third-party/claude-desktop/mdm#restrict-a-device-to-one-deployment-mode).
* **Allow only your organization**: [set `forceLoginOrgUUID`](#allow-only-your-organization-with-mdm). The app ignores the admin console configuration of any other organization, and devices already on your organization's configuration stay on it. If the profile also sets an inference provider, the device runs on that provider unless a user signs in with a claude.ai account.

> [!WARNING]
>
> On a device that uses the admin console, adding one of these keys to a profile that sets only [app-behavior keys](/docs/third-party/claude-desktop/mdm#update-keys-and-managed-precedence) changes [which settings apply](/docs/third-party/claude-desktop/admin-console-migration#which-settings-apply-on-a-device-with-a-managed-profile). With `deploymentMode` set to `3p` or `1p`, or `disableDeploymentModeChooser` set to `true`, the profile becomes the device's whole configuration, and the device stops using the admin console. To keep users from dismissing the **Switch and restart** prompt, leave such a profile as it is and [require users to switch](#require-users-to-switch-to-your-organization).
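
The key choice and the warning can be sketched as two small functions: one picks the keys that prevent the move, and one flags a profile that would take a device off the admin console. The key names and the version come from this page. The function names are hypothetical, and using `true` for `disableDeploymentModeChooser` on earlier versions is an assumption to confirm in the linked section.

```python
def keys_to_prevent_move(sets_connection: bool, app_version: tuple) -> dict:
    """Return the profile keys that stop a move to the admin console."""
    # 3p when the profile says what the app connects to, otherwise 1p.
    keys = {"deploymentMode": "3p" if sets_connection else "1p"}
    if app_version < (4, 16336, 0):
        # Assumption: true is the value earlier versions need.
        keys["disableDeploymentModeChooser"] = True
    return keys


def stops_using_console(profile: dict) -> bool:
    """Return True if these keys make the profile the whole configuration."""
    return (
        profile.get("deploymentMode") in ("3p", "1p")
        or profile.get("disableDeploymentModeChooser") is True
    )


print(keys_to_prevent_move(True, (4, 16336, 0)))  # {'deploymentMode': '3p'}
print(stops_using_console({"forceLoginOrgUUID": "ID-1"}))  # False
```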

## Users in more than one Claude organization

If a user in your organization also belongs to an organization that doesn't use the admin console, Claude Desktop opens in that other organization and offers **Switch and restart** or **Not now**. A user who chooses **Not now** isn't asked again on that device, and can switch later from the account menu.

Each move into or out of your organization restarts the app. To leave, the user chooses **Log out** or another organization from the account menu, and signs in to Claude again. Leaving also ends their in-app sign-in to your inference provider.

### Require users to switch to your organization

To remove **Not now**, go to **Organization settings > Desktop 3P > Connection** and turn on the **Require this organization in Claude Desktop** switch under **Desktop sign-in**:

* **The prompt**: it appears the next time Claude Desktop starts or the user signs in, and the user can't dismiss it. Browsers aren't affected.
* **The account menu**: while the user is in your organization, the menu lists another organization only if that organization has the same switch on.
* **[Devices with a managed profile](/docs/third-party/claude-desktop/admin-console-migration#devices-with-a-managed-profile)**: if the profile sets an inference provider or bootstrap keys, no prompt appears while the app is open on the profile's configuration.

### When another organization blocks the switch

Another Claude Enterprise organization can [block other accounts](#block-other-accounts-in-claude-desktop). If that organization has the block on and yours doesn't, then after a user uses Claude Desktop while signed in to that organization, they can't switch to yours on the same computer login. Devices already on your configuration stay on it until their user signs out or switches away.

To keep your organization available, ask that organization's administrators to add your organization's ID to their **Allowed organizations** list. Copy the ID from **Value** under **Desktop sign-in** on the **Connection** page. If that organization doesn't use the admin console, the list is under **Security** in **Organization settings > Organization and access**.
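
Whether the switch goes through depends on both organizations' block settings and the other organization's list. A minimal sketch of that condition, with hypothetical names and IDs, assuming the user already used Claude Desktop while signed in to the other organization on this computer login:

```python
def can_switch(
    own_id: str,
    own_block_on: bool,
    other_block_on: bool,
    other_allowed: set,
) -> bool:
    """Return True if the other organization's block permits the switch."""
    if not other_block_on:
        return True
    # The block stops the switch only when your block is off and your
    # ID is missing from their Allowed organizations list.
    return own_block_on or own_id in other_allowed


# Hypothetical ID: blocked first, then added to their list.
print(can_switch("ID-1", False, True, set()))     # False
print(can_switch("ID-1", False, True, {"ID-1"}))  # True
```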

## Block other accounts in Claude Desktop

> [!NOTE]
>
> Under **Desktop sign-in** on the **Connection** page, the admin console shows the **Block other accounts after a member signs in** switch and the **Allowed organizations** row only if your organization has ever turned on the switch or already has a saved list. If the console doesn't show the switch, use device management (`forceLoginOrgUUID`) or tenant restrictions, as described under [Limit Claude Desktop to your organization](#limit-claude-desktop-to-your-organization).

The **Block other accounts after a member signs in** switch keeps personal accounts and other organizations' accounts out of Claude Desktop without device management. After a user uses Claude Desktop while signed in to your organization, the app blocks other accounts for that computer login, beginning at its next start. The block also applies on personal devices.

> [!WARNING]
>
> The person at the device can [remove the block](#unblock-other-accounts-in-claude-desktop), so the switch doesn't enforce sign-in. To enforce sign-in to your organization, deploy [`forceLoginOrgUUID`](#allow-only-your-organization-with-mdm) through device management. On a device that has the key, the key's value applies instead of the switch and the **Allowed organizations** list. On a device whose managed profile [restricts the deployment mode](/docs/third-party/claude-desktop/mdm#restrict-a-device-to-one-deployment-mode), the switch and the list don't apply, so set `forceLoginOrgUUID` in that profile.

Check what the block covers:

* **Accounts that stay allowed**: accounts in your organization and in the organizations on your **Allowed organizations** list. An account in your organization can also belong to another organization that has this switch on. Wherever that account uses Claude Desktop, the other organization and the organizations on its list stay allowed too.
* **In-app inference providers**: people can still set up an inference provider [in the app](/docs/third-party/claude-desktop/in-app-configuration) or use the [Claude API account sign-in](/docs/third-party/claude-desktop/claude-api#which-devices-offer-the-claude-api-account-sign-in). To stop both on devices that use standard Claude Desktop, [set `deploymentMode` to `1p`](/docs/third-party/claude-desktop/mdm#restrict-a-device-to-one-deployment-mode) in a managed profile. Set [`forceLoginOrgUUID`](#allow-only-your-organization-with-mdm) there too, because the block doesn't apply on those devices.
* **Outside the block**: sign-ins outside Claude Desktop, such as claude.ai in a browser and the mobile apps, and other computer logins on the same device.
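
Combining these rules with the precedence of `forceLoginOrgUUID` gives the set of allowed organizations for one computer login. This sketch is one reading of the rules on this page, not the app's implementation. `Org`, `allowed_org_ids`, their parameters, and the IDs are hypothetical.

```python
from dataclasses import dataclass
from typing import Optional


@dataclass(frozen=True)
class Org:
    """Hypothetical view of one organization's sign-in settings."""
    org_id: str
    block_on: bool
    allowed: frozenset = frozenset()


def allowed_org_ids(
    own: Org,
    other_orgs: list,
    forced_ids: Optional[set] = None,
    mode_restricted: bool = False,
) -> Optional[set]:
    """Return the allowed IDs, or None if your block doesn't apply."""
    # forceLoginOrgUUID applies instead of the switch and the list.
    if forced_ids is not None:
        return set(forced_ids)
    # A restricted deployment mode turns off the switch and the list.
    if mode_restricted or not own.block_on:
        return None
    allowed = {own.org_id} | own.allowed
    # The account's other organizations count only if their switch is on.
    for other in other_orgs:
        if other.block_on:
            allowed |= {other.org_id} | other.allowed
    return allowed


mine = Org("ID-1", True, frozenset({"ID-2"}))
partner = Org("ID-3", True, frozenset({"ID-4"}))
unlisted = Org("ID-5", False)
print(sorted(allowed_org_ids(mine, [partner, unlisted])))
# ['ID-1', 'ID-2', 'ID-3', 'ID-4']
```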

### What people see when other accounts are blocked

People can see these messages in standard Claude Desktop:

* **"This account is not approved by your enterprise admin"**: the account isn't in an allowed organization. The person can only log out.
* **"Restricted by your admin"**: the organization in the menu isn't allowed.
* **"Couldn't switch to the required organization" or "Waiting to switch to the required organization"**: the app couldn't move the account to one of its allowed organizations, and tries again on its own. The person can also reopen the app, or log out and sign in again.
* **"Organization not allowed on this computer"**: a Code session or a task tried to start in an organization that isn't allowed. Versions from 4.23118.0 up to, but not including, 6.6395.0 show "Couldn't verify your sign-in" instead.

While the app runs on your configuration with your block on, the account menu lists another organization only if it is allowed and has [**Require this organization in Claude Desktop**](#require-users-to-switch-to-your-organization) on.
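
Two of your switches can hide another organization from the account menu. This sketch combines both menu rules from this page for a user on your configuration. The names are hypothetical, and listing the organization when both of your switches are off is an assumption.

```python
def listed_in_menu(
    other_allowed: bool,
    other_requires: bool,
    own_block_on: bool,
    own_requires: bool,
) -> bool:
    """Return True if the account menu lists the other organization."""
    # Your block is on: it must be allowed and have the Require switch on.
    if own_block_on:
        return other_allowed and other_requires
    # Only your Require switch is on: it must have the same switch on.
    if own_requires:
        return other_requires
    # Assumption: with both switches off, the menu lists it.
    return True


# Being on the Allowed organizations list isn't enough by itself.
print(listed_in_menu(True, False, True, False))  # False
```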

### Unblock other accounts in Claude Desktop

You can allow one organization, or remove the block. The controls are under **Desktop sign-in** in **Organization settings > Desktop 3P > Connection**.

* **One organization**: click **Edit list** in the **Allowed organizations** row, add the organization's ID on its own line below your organization's ID, and click **Save**. If the block is off, save the list before you turn the block on.
* **Every device**: turn off the **Block other accounts after a member signs in** switch. Remove users from your organization only after their devices [get the change](#when-devices-get-a-change-to-the-block), because a removed user's device can't get it.
* **One device**: ask the person at the device to sign out of your organization, quit Claude Desktop, and delete the `saved-org-lock.json` file from the [application data directory](/docs/third-party/claude-desktop/data-storage#where-data-lives). The block returns if a user signs in to your organization there while the switch is on.

The block also ends by itself. If about 30 days pass without a user using Claude Desktop on the device while signed in to your organization, the block ends at the next app start.
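
The **One device** file removal can be sketched as follows. It assumes the person already signed out and quit the app. The function name is hypothetical, and the example uses a temporary directory in place of the real application data directory.

```python
import tempfile
from pathlib import Path

LOCK_FILE = "saved-org-lock.json"


def remove_lock_file(app_data_dir: Path) -> bool:
    """Delete the lock file. Return False if it wasn't there."""
    try:
        (app_data_dir / LOCK_FILE).unlink()
    except FileNotFoundError:
        return False
    return True


# Demonstration against a temporary stand-in directory.
with tempfile.TemporaryDirectory() as tmp:
    demo_dir = Path(tmp)
    (demo_dir / LOCK_FILE).write_text("{}")  # placeholder content
    first = remove_lock_file(demo_dir)
    second = remove_lock_file(demo_dir)
print(first, second)  # True False
```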

### When devices get a change to the block

A device gets a change to the **Block other accounts after a member signs in** switch or to the **Allowed organizations** list when a user next uses Claude Desktop there while signed in to your organization. When the change allows more accounts, the app applies it without a restart. Before Claude Desktop 6.28899.2, standard Claude Desktop applies the change at its next start, and a user might need to quit and open it twice.

To get the change to a device sooner:

* **A user is signed in to your organization there**: ask the user to quit Claude Desktop and open it again. Closing its window isn't enough.
* **A blocked account is signed in there**: the device doesn't get the change. Ask the person to log out and sign in to your organization. If the person has no account in your organization, follow the **One device** steps under [Unblock other accounts in Claude Desktop](#unblock-other-accounts-in-claude-desktop).
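
For a help desk, these rules reduce to two questions: what the person at the device should do, and whether a change that allows more accounts waits for a restart. A minimal sketch with hypothetical function names:

```python
def next_step(member_signed_in: bool, has_org_account: bool) -> str:
    """Return the action that gets the change to the device sooner."""
    if member_signed_in:
        # Closing the window isn't enough.
        return "quit and reopen the app"
    if has_org_account:
        # A blocked account doesn't get the change.
        return "log out and sign in to the organization"
    return "follow the One device steps"


def applies_without_restart(standard_desktop: bool, version: tuple) -> bool:
    """Return True if a change that allows more accounts needs no restart."""
    # Earlier versions of standard Claude Desktop wait for the next start.
    if standard_desktop and version < (6, 28899, 2):
        return False
    return True


print(next_step(False, False))  # follow the One device steps
print(applies_without_restart(True, (6, 6395, 0)))  # False
```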