# Configure Auto mode
Source: https://claude.com/docs/third-party/claude-desktop/auto-mode

Turn Auto mode on or off in Claude Desktop on 3P, add allow and block rules, choose the classifier model, and run vetted tools without review

In [**Auto mode**](/docs/third-party/claude-desktop/configuration#automodeenabled), a safety classifier reviews Claude's actions and blocks the ones it judges risky.

> [!NOTE]
>
> For who reviews actions on a gateway deployment, see [Auto mode checks](/docs/third-party/claude-desktop/gateway-auto-mode).

## Turn Auto mode on or off

[`autoModeEnabled`](/docs/third-party/claude-desktop/configuration#automodeenabled) controls **Auto mode**, which needs a [model that supports it](https://code.claude.com/docs/en/permission-modes#eliminate-prompts-with-auto-mode).

* **Not set**: Code sessions offer **Auto mode**, and new sessions start in it unless the user has already chosen another mode or a Claude Code `permissions.defaultMode` applies.
* **`true`**: also offers the mode in tasks in the Claude tab
* **`false`**: removes **Auto mode** from both tabs

While **Auto mode** is available, its safety classifier also decides whether to allow shell commands in **Plan** mode. In Claude Desktop 20.12914.0 or later, in Code sessions in **Plan** mode, the classifier also decides on calls to tools of your MCP servers and built-in connectors that the server marks as read-only. If the classifier allows the call, Claude uses the tool without asking the user, unless your configuration sets the tool to `ask`.

In Code sessions, a separately deployed Claude Code [managed-settings file](/docs/third-party/claude-desktop/code#interaction-with-claude-code%E2%80%99s-own-managed-settings) that sets `disableAutoMode` to `"disable"` also turns **Auto mode** off, whatever `autoModeEnabled` is set to.
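
The availability rules in this section can be sketched as a small decision function. This is a minimal model for planning a rollout, not Claude Desktop's own logic. The function name and the `"code"` and `"task"` labels are hypothetical, and the sketch assumes the session's model supports **Auto mode**.

```python
from typing import Optional


def auto_mode_offered(
    surface: str,
    auto_mode_enabled: Optional[bool],
    disable_auto_mode: Optional[str] = None,
) -> bool:
    """Hypothetical helper. Assumes the session's model supports Auto mode."""
    if surface not in ("code", "task"):  # hypothetical labels for the two tabs
        raise ValueError(f"unknown surface: {surface}")
    # In Code sessions, Claude Code's disableAutoMode wins over autoModeEnabled.
    if surface == "code" and disable_auto_mode == "disable":
        return False
    # Not set: only Code sessions offer the mode.
    if auto_mode_enabled is None:
        return surface == "code"
    # true offers the mode in both tabs, and false removes it from both.
    return auto_mode_enabled


for value in (None, True, False):
    print(value, auto_mode_offered("code", value), auto_mode_offered("task", value))
# None True False
# True True True
# False False False
```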

## Tune the Auto mode classifier

To tell the Auto mode safety classifier what your organization trusts, or to add block and allow rules, use [`autoModeRules`](/docs/third-party/claude-desktop/configuration#automoderules). The key takes the value of Claude Code's [`autoMode` settings](https://code.claude.com/docs/en/auto-mode-config), and applies to tasks and to Code sessions, including those on an SSH host.

**1. Write the rules**

For example, describe an internal service, add one allow rule, and add one block rule:

```json theme={null}
{
  "autoModeRules": {
    "environment": [
      "$defaults",
      "Key internal services: the ticket tracker at tickets.example.corp"
    ],
    "allow": [
      "$defaults",
      "Creating and updating tickets in the ticket tracker is allowed: routine support work"
    ],
    "hard_deny": [
      "$defaults",
      "Never publish a package"
    ]
  }
}
```

* **Start each list with `"$defaults"`** to keep the built-in rules. An `environment`, `allow`, or `hard_deny` list without it can [replace them](https://code.claude.com/docs/en/auto-mode-config#override-the-block-and-allow-rules).
* **Use [`disabledBuiltinTools`](/docs/third-party/claude-desktop/configuration#disabledbuiltintools) to block a tool for certain.** The `autoModeRules` entries aren't a guaranteed block: a model applies them, and an `allow` rule can overrule a `soft_deny` rule.
* **Use `hard_deny` for actions that a user shouldn't be able to allow after one block.** In Claude Desktop 19.39161.1 or later, after the classifier blocks a command in a Code session, Claude Code usually asks the user, who can allow it even when your `soft_deny` rule blocked it. It doesn't ask about a command that your `hard_deny` rule blocked, except after [repeated blocks](https://code.claude.com/docs/en/permission-modes#repeated-block-thresholds), when it asks about any blocked call.
* **A value that Claude Desktop can't read turns Auto mode off** until you correct it. Examples are a value with a misspelled member or with more than 16,384 characters of JSON.
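
Because an unreadable value turns the mode off, it can help to lint the rules before you deploy them. The following is a minimal sketch with a hypothetical `check_rules` helper. It accepts the four lists and the boolean `classifyAllShell` member, and checks the size of the JSON. Leave some margin below the limit.

```python
import json

MAX_CHARS = 16_384
# autoModeRules has four list members and one boolean member.
KNOWN_LISTS = ("environment", "allow", "soft_deny", "hard_deny")
KNOWN_BOOLEANS = ("classifyAllShell",)


def check_rules(rules: dict) -> list[str]:
    """Hypothetical pre-deployment check for an autoModeRules value."""
    problems = []
    for name, entries in rules.items():
        if name in KNOWN_BOOLEANS:
            if not isinstance(entries, bool):
                problems.append(f"{name} is not a boolean")
        elif name not in KNOWN_LISTS:
            problems.append(f"unknown member: {name}")
        elif not isinstance(entries, list) or entries[:1] != ["$defaults"]:
            problems.append(f"{name} does not start with $defaults")
    size = len(json.dumps(rules, ensure_ascii=False))
    if size > MAX_CHARS:
        problems.append(f"{size} characters exceeds {MAX_CHARS}")
    return problems


# A draft with two mistakes: no $defaults in allow, and a misspelled member.
draft = {
    "allow": ["Creating and updating tickets in the ticket tracker is allowed"],
    "hard_denny": ["$defaults", "Never publish a package"],
}
for problem in check_rules(draft):
    print(problem)
# allow does not start with $defaults
# unknown member: hard_denny
```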

**2. Set the key**

Set `autoModeRules` where your devices [get their configuration](/docs/third-party/claude-desktop/configuration-format#which-configuration-source-applies-on-a-device). A device on the [Enterprise Admin Console's configuration](/docs/third-party/claude-desktop/admin-console-migration#which-settings-apply-on-a-device-with-a-managed-profile) ignores the key from the other sources. For those devices, set `autoModeRules` in the [admin console](/docs/third-party/claude-desktop/admin-console#what-you-can-configure).

**3. Confirm that the rules apply**

Add a `hard_deny` rule for a harmless shell command on one device, such as `"Never run the logger command"`. Quit and reopen Claude Desktop, and start a session in **Auto mode**. Ask Claude to run that command, and check that the classifier blocks it.
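
One way to prepare the test device's configuration without changing your production rules is to add the test rule to a copy. This is a minimal sketch, assuming you keep the configuration as JSON; `with_test_rule` is a hypothetical helper.

```python
import copy
import json

TEST_RULE = "Never run the logger command"


def with_test_rule(config: dict) -> dict:
    """Hypothetical helper: return a copy of config with the test rule added."""
    test_config = copy.deepcopy(config)  # leave the production config unchanged
    rules = test_config.setdefault("autoModeRules", {})
    # If there is no hard_deny list yet, start one with $defaults to keep the built-in rules.
    hard_deny = rules.setdefault("hard_deny", ["$defaults"])
    if TEST_RULE not in hard_deny:
        hard_deny.append(TEST_RULE)
    return test_config


production = {"autoModeRules": {"hard_deny": ["$defaults", "Never publish a package"]}}
print(json.dumps(with_test_rule(production), indent=2))
```

After the check, return the device to the production configuration so that the test rule doesn't stay in place.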

## Set Auto mode rules in Claude Code managed settings

You can also deploy Claude Code's [`autoMode` settings](https://code.claude.com/docs/en/auto-mode-config) in [Claude Code managed settings](https://code.claude.com/docs/en/managed-settings) on each device. Use them for a `claude` command that runs in a terminal or in a session's shell, which doesn't get `autoModeRules`. A session that gets both combines the lists.

**1. Check which sessions read the settings**

* **Tasks** read the managed settings on the device, and don't get `autoMode` entries from [server-managed settings](https://code.claude.com/docs/en/server-managed-settings).
* **Local Code sessions** read the managed settings on the device too, unless server-managed settings or [a Claude apps gateway's `code` settings](https://code.claude.com/docs/en/claude-apps-gateway-config#apply-code-settings-in-the-code-tab) [take priority](https://code.claude.com/docs/en/managed-settings#how-claude-code-combines-managed-sources). They also read `autoMode` entries from the user's own `~/.claude/settings.json`, which tasks don't read. To draft those entries, the user can run `/auto-mode-setup` in a local Code session.
* **For Code sessions on an SSH host**, see [Managed configuration on the remote host](/docs/third-party/claude-desktop/ssh-policy#managed-configuration-on-the-remote-host).
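
The cases for tasks and local Code sessions can be summarized as a lookup of the files on the device that supply `autoMode` entries. This is a sketch of the list above, not a Claude Code API; the function, its parameters, and the session labels are hypothetical.

```python
def device_auto_mode_sources(session: str, overridden: bool = False) -> list[str]:
    """Hypothetical helper: on-device sources of autoMode entries for a session.

    overridden means that server-managed settings or a gateway's code
    settings take priority over the managed settings on the device.
    """
    managed = "device managed settings"
    if session == "task":
        return [managed]  # tasks don't read the user's own settings file
    if session == "local_code":
        sources = [] if overridden else [managed]
        return sources + ["~/.claude/settings.json"]
    raise ValueError("sessions on an SSH host are outside this sketch")


print(device_auto_mode_sources("local_code", overridden=True))
# ['~/.claude/settings.json']
```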

**2. Write the settings**

For example, on a device with no other Claude Code managed settings, use this file to describe an internal service:

```json managed-settings.json theme={null}
{
  "parentSettingsBehavior": "merge",
  "autoMode": {
    "environment": [
      "$defaults",
      "Key internal services: the ticket tracker at tickets.example.corp"
    ]
  }
}
```

* **Keep `parentSettingsBehavior`.** Without it, Claude Code ignores the [managed policy](/docs/third-party/claude-desktop/code-keys#applied-as-managed-policy) values that Claude Desktop supplies to tasks and Code sessions, except [in a Code session that gets `code` settings from a Claude apps gateway](/docs/third-party/claude-desktop/code#interaction-with-claude-code%E2%80%99s-own-managed-settings).
* **If the device already has a Claude Code managed-settings file, profile, or `HKLM` registry policy, add the `autoMode` block to it.** By default, Claude Code [reads most keys from one managed source](https://code.claude.com/docs/en/managed-settings#how-claude-code-combines-managed-sources), so a second source is either ignored or hides the first.
* **Leaving `"$defaults"` out removes the built-in rules from some lists only.** In tasks and local Code sessions, Claude Code combines your lists with the `environment`, `allow`, and `soft_deny` lists that Claude Desktop sends, which start with `"$defaults"`.
  * **`allow` or `environment`**: if your list has entries but leaves out `"$defaults"`, Claude Desktop's list doesn't restore the built-in entries for that list. Claude Desktop's own entries in that list still apply. Before Claude Desktop 6.6395.0, Claude Desktop's list restored the built-in `environment` entries.
  * **`soft_deny`**: a list without `"$defaults"` keeps the built-in `soft_deny` rules, because Claude Desktop's list restores them
  * **`hard_deny`**: a list without `"$defaults"` can replace the built-in `hard_deny` rules
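
The per-list outcomes above can be sketched as follows. This is a simplified model for tasks and local Code sessions, assuming Claude Desktop 6.6395.0 or later and a list that has entries; `builtin_rules_outcome` is a hypothetical name.

```python
def builtin_rules_outcome(name: str, entries: list[str]) -> str:
    """Hypothetical helper: what happens to the built-in rules of one list.

    Assumes Claude Desktop 6.6395.0 or later and a non-empty list.
    """
    if "$defaults" in entries:
        return "kept"
    outcomes = {
        "environment": "not restored",
        "allow": "not restored",
        "soft_deny": "kept",  # Claude Desktop's list restores these rules
        "hard_deny": "can be replaced",
    }
    return outcomes[name]


# Each list holds one placeholder rule and leaves out $defaults.
for name in ("environment", "allow", "soft_deny", "hard_deny"):
    print(f"{name}: {builtin_rules_outcome(name, ['example rule'])}")
# environment: not restored
# allow: not restored
# soft_deny: kept
# hard_deny: can be replaced
```

Starting every list with `"$defaults"` gives the same outcome for all four, which avoids depending on these differences.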

**3. Deploy the settings**

Follow [Add a key to Claude Code managed settings](/docs/third-party/claude-desktop/code-managed-settings) on each device.

* **In a macOS configuration profile for Claude Code**: use the same keys as in `managed-settings.json`, with nested settings as dictionaries and lists as arrays
* **In a Windows registry policy**: put the file's JSON in the `Settings` value under `HKLM\SOFTWARE\Policies\ClaudeCode`
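
To keep the platforms consistent, you can build the settings once and render each form from the same data. This is a minimal sketch: `add_auto_mode` and the `existing` settings are hypothetical, and the property list holds only the settings keys, not the payload metadata that a complete configuration profile needs.

```python
import json
import plistlib


def add_auto_mode(existing: dict, auto_mode: dict) -> dict:
    """Hypothetical helper: add autoMode to settings the device already has.

    Any autoMode block in existing is overwritten, not merged.
    """
    return {**existing, "parentSettingsBehavior": "merge", "autoMode": auto_mode}


# Hypothetical settings that are already deployed on the device.
existing = {"permissions": {"allow": ["mcp__tickets__create_ticket"]}}
settings = add_auto_mode(existing, {
    "environment": [
        "$defaults",
        "Key internal services: the ticket tracker at tickets.example.corp",
    ]
})

# macOS: plistlib writes dicts as <dict> and lists as <array>.
plist_xml = plistlib.dumps(settings).decode("utf-8")
# Windows: the whole file as one JSON string for the Settings value.
registry_value = json.dumps(settings)

print(plist_xml)
print(registry_value)
```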

**4. Check the entries**

On a device that has the Claude Code CLI, run `claude auto-mode config` in a terminal to check that the CLI reads your entries. The command lists your entries among the built-in rules, along with any entries from the user's `~/.claude/settings.json`. It doesn't list the entries that Claude Desktop adds to tasks and local Code sessions.
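
To script this check across devices, you can search the command's output for each entry you deployed. This sketch assumes the command prints entries verbatim to standard output, which might not hold for text with quotes or other escaped characters; `missing_entries` is a hypothetical helper.

```python
import shutil
import subprocess

ENTRIES = ["Key internal services: the ticket tracker at tickets.example.corp"]


def missing_entries(output: str, entries: list[str]) -> list[str]:
    """Hypothetical helper: return the entries that don't appear in output."""
    # Assumption: each entry is printed verbatim, so a substring match is enough.
    return [entry for entry in entries if entry not in output]


claude = shutil.which("claude")  # None when the CLI isn't on PATH
if claude:
    result = subprocess.run(
        [claude, "auto-mode", "config"], capture_output=True, text=True, check=True
    )
    print(missing_entries(result.stdout, ENTRIES) or "all entries are listed")
else:
    print("the Claude Code CLI isn't installed on this device")
```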

## Choose the Auto mode classifier model

In **Auto mode**, sessions [ask your model provider for a review first](https://code.claude.com/docs/en/permission-modes#server-side-classifier-review), except on a gateway where [server-side Auto mode checks](/docs/third-party/claude-desktop/gateway-auto-mode) are off. When the provider doesn't review the session, Claude Code's built-in safety check does.

The built-in safety check uses Claude Sonnet 5 by default, and [some sessions use a different model](https://code.claude.com/docs/en/permission-modes#default-classifier-model). The check sends Claude Code's ID for Sonnet 5, such as `claude-sonnet-5` on a gateway or `us.anthropic.claude-sonnet-5` with your region's prefix on Amazon Bedrock.

If you set [`inferenceModels`](/docs/third-party/claude-desktop/configuration#inferencemodels) without that exact ID, or if the check's first request in a session fails, the check can use the session's own model. To keep the check on one model, set `autoModeClassifierModel` to a model that your provider serves, such as Claude Sonnet 5. The model you choose doesn't affect your provider's reviews.
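
The two fallback conditions can be written out to show why the exact ID matters. This is a sketch with a hypothetical `may_use_session_model` function, assuming no classifier model is set.

```python
from typing import Optional


def may_use_session_model(
    default_id: str,
    inference_models: Optional[list[str]],
    first_request_failed: bool = False,
) -> bool:
    """Hypothetical helper. Assumes autoModeClassifierModel isn't set."""
    # None means inferenceModels isn't set. Otherwise, the match must be exact.
    unlisted = inference_models is not None and default_id not in inference_models
    return unlisted or first_request_failed


# The same list matches the gateway ID but not the Amazon Bedrock ID.
models = ["claude-sonnet-5"]
print(may_use_session_model("claude-sonnet-5", models))               # False
print(may_use_session_model("us.anthropic.claude-sonnet-5", models))  # True
```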

> [!NOTE]
>
> The built-in safety check [ends for all organizations](/docs/third-party/claude-desktop/gateway-auto-mode#keep-auto-mode-working-after-the-built-in-safety-check-ends). Choosing a model doesn't bring the check back once it has [ended](/docs/third-party/claude-desktop/gateway-auto-mode#what-users-see-after-the-built-in-safety-check-ends).
>
> After the check ends for all organizations, `autoModeClassifierModel` has no effect in Claude Desktop 19.9903.1 or later. Claude Desktop then asks the provider for the review even where server-side Auto mode checks are off. Remove `autoModeClassifierModel` once the built-in safety check has ended and you have updated every device.

**1. Pick the model ID**

This example sets Claude Sonnet 4.6. Replace the IDs with your provider's:

```json theme={null}
{
  "inferenceModels": ["claude-sonnet-5", "claude-sonnet-4-6"],
  "autoModeClassifierModel": "claude-sonnet-4-6"
}
```

* **Use [your provider's ID](/docs/third-party/claude-desktop/models#model-list-and-default-model) for an Anthropic model that it serves.** Claude Desktop ignores a value that it can tell is something else, such as the Claude API's ID on Amazon Bedrock. If the provider refuses the ID, every action that the built-in safety check reviews is [blocked](https://code.claude.com/docs/en/errors#auto-mode-cannot-determine-the-safety-of-an-action).
* **If you set [`inferenceModels`](/docs/third-party/claude-desktop/configuration#inferencemodels), also list the ID there and in any [permission policy](/docs/third-party/claude-desktop/admin-console#per-group-permission-policies) that sets the model list.** A model that isn't listed doesn't take effect.
* **Don't use Claude Opus 5, Sonnet 5.5, or Opus 5.5.** Claude Code [ignores an ID that names one of these models](https://code.claude.com/docs/en/permission-modes#classifier-model-not-reviewing) and chooses the model as if you hadn't set this key.
* **A weaker model may allow actions that the default would block.**
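
Two of these conditions, a listed ID and a model that isn't ignored, can be checked before deployment. This is a minimal sketch: `check_classifier_model` and the `support` policy are hypothetical, and the IDs for the ignored models are `claude-opus-5`, `claude-sonnet-5-5`, and `claude-opus-5-5`. It can't tell whether your provider accepts the ID.

```python
# Claude Opus 5, Sonnet 5.5, and Opus 5.5. endswith also matches a prefixed ID, such as on Amazon Bedrock.
IGNORED_IDS = ("claude-opus-5", "claude-sonnet-5-5", "claude-opus-5-5")


def check_classifier_model(config: dict, policy_models: dict) -> list[str]:
    """Hypothetical check. policy_models maps a policy name to its model list."""
    model = config["autoModeClassifierModel"]
    problems = []
    if model.endswith(IGNORED_IDS):
        problems.append(f"{model} names a model that Claude Code ignores")
    # The list matters only when inferenceModels is set.
    if "inferenceModels" in config and model not in config["inferenceModels"]:
        problems.append(f"{model} is missing from inferenceModels")
    for policy, models in policy_models.items():
        if model not in models:
            problems.append(f"{model} is missing from policy {policy}")
    return problems


config = {
    "inferenceModels": ["claude-sonnet-5", "claude-sonnet-4-6"],
    "autoModeClassifierModel": "claude-sonnet-4-6",
}
# "support" is a hypothetical permission policy that sets its own model list.
print(check_classifier_model(config, {"support": ["claude-sonnet-5"]}))
# ['claude-sonnet-4-6 is missing from policy support']
```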

**2. Set the classifier model**

To choose the model for tasks and Code sessions, set [`autoModeClassifierModel`](/docs/third-party/claude-desktop/configuration#automodeclassifiermodel) where your devices [get their configuration](/docs/third-party/claude-desktop/configuration-format#which-configuration-source-applies-on-a-device):

* **MDM profile or bootstrap server**: add the key to the profile or to the server's response
* **[In-app configuration window](/docs/third-party/claude-desktop/in-app-configuration)**: enter the model's ID in the **Auto mode classifier model** field under **Capabilities**
* **[Enterprise Admin Console](/docs/third-party/claude-desktop/admin-console#what-you-can-configure)**: open **Organization settings**, go to the **Capabilities** page under **Desktop 3P**, enter the model's ID in the **Auto mode classifier model** field, and click **Save changes**. A device on the [console's configuration](/docs/third-party/claude-desktop/admin-console-migration#which-settings-apply-on-a-device-with-a-managed-profile) ignores the key from the other sources.

**3. Check for a model set in Claude Code**

Check whether, and where, your devices also set [`CLAUDE_CODE_AUTO_MODE_MODEL`](https://code.claude.com/docs/en/permission-modes#choose-the-classifier-model), Claude Code's environment variable for this model:

* **In [Claude Code managed settings](https://code.claude.com/docs/en/managed-settings) on the device**: tasks and local Code sessions use the value in place of `autoModeClassifierModel`. Use the same ID in both. Otherwise, a device switches to the managed value without warning when it updates to Claude Desktop 5.11492.5 or later. Earlier versions ignore the value. To deploy these settings, see [Set Auto mode rules in Claude Code managed settings](#set-auto-mode-rules-in-claude-code-managed-settings).
* **In a user's `~/.claude/settings.json`**: tasks and Code sessions ignore the value
* **In a user's shell profile, the device's environment variables, or [the variables that a user saves in Code](https://code.claude.com/docs/en/desktop#environment-variables-in-local-sessions)**: tasks and Code sessions ignore the value. Before Claude Desktop 5.11492.0, Code sessions could use it.
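
The managed-settings case can change a device's model during an update. The following sketch shows that switch. The variable sits under the `env` key of the managed settings, and the sketch covers only the managed value; the function names are hypothetical.

```python
SWITCH_VERSION = (5, 11492, 5)  # first version that uses the managed value


def parse_version(text: str) -> tuple:
    """Hypothetical helper: turn '5.11492.5' into a comparable tuple."""
    return tuple(int(part) for part in text.split("."))


def effective_model(version: str, desktop_value: str, managed: dict) -> str:
    """Hypothetical helper: desktop_value is autoModeClassifierModel."""
    # The variable is set under the env key of the managed settings.
    managed_value = managed.get("env", {}).get("CLAUDE_CODE_AUTO_MODE_MODEL")
    if managed_value and parse_version(version) >= SWITCH_VERSION:
        return managed_value
    return desktop_value


# The two IDs differ, so the update changes the model.
managed = {"env": {"CLAUDE_CODE_AUTO_MODE_MODEL": "claude-sonnet-5"}}
print(effective_model("5.11492.0", "claude-sonnet-4-6", managed))  # claude-sonnet-4-6
print(effective_model("5.11492.5", "claude-sonnet-4-6", managed))  # claude-sonnet-5
```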

**4. Confirm the model on one device**

1. Quit and reopen Claude Desktop
2. Start a session in **Auto mode** on a model other than the one you set
3. Have Claude call a connector tool. If Code shows a card with **Stop** and **Continue**, select **Continue**.
4. Check your provider's or gateway's logs for requests to the model you set

If these requests don't appear, open `cli-diagnostics-log.txt` in the [diagnostic report](/docs/third-party/claude-desktop/installation#verifying-the-deployment). A [`verdict` line](/docs/third-party/claude-desktop/gateway-auto-mode#auto-mode-check-results-in-the-diagnostic-report) from your test means that your provider reviewed the action, so the missing requests are expected. If the log has no such line, see [When your model doesn't review](https://code.claude.com/docs/en/permission-modes#classifier-model-not-reviewing).
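
The order of these checks can be sketched as a short script. It assumes that both logs are plain text trimmed to the time of your test, that the provider's log contains the model ID as written, and that a `verdict` line contains that word; `interpret_test` is a hypothetical helper.

```python
import re
import sys
from pathlib import Path


def interpret_test(provider_log: str, diagnostics_log: str, model_id: str) -> str:
    """Hypothetical helper. Assumes both logs cover only the test period."""
    # Match the whole ID, so that a longer ID with the same prefix doesn't count.
    if re.search(rf"(?<![\w.-]){re.escape(model_id)}(?![\w-])", provider_log):
        return "the built-in check used your model"
    # Assumption: a verdict line contains the word "verdict".
    if "verdict" in diagnostics_log:
        return "the provider reviewed the action"
    return "see When your model doesn't review"


# Arguments: provider log path, cli-diagnostics-log.txt path, model ID
if __name__ == "__main__" and len(sys.argv) == 4:
    print(interpret_test(
        Path(sys.argv[1]).read_text(encoding="utf-8"),
        Path(sys.argv[2]).read_text(encoding="utf-8"),
        sys.argv[3],
    ))
```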

## Run vetted connector tools without classifier review

In [**Auto mode**](/docs/third-party/claude-desktop/configuration#automodeenabled) in the Claude tab, the safety classifier reviews Claude's calls to a connector tool whose [`toolPolicy`](/docs/third-party/claude-desktop/configuration#tool-permissions-for-managed-mcp-servers) in `managedMcpServers` is `"allow"`, and can block them. To run a tool without that review, add a `permissions.allow` rule for it to your Claude Code managed settings, beside any `autoMode` block:

```json managed-settings.json theme={null}
{
  "parentSettingsBehavior": "merge",
  "permissions": {
    "allow": ["mcp__tickets__create_ticket"]
  }
}
```

Write the rule as [`mcp__<server>__<tool>`](https://code.claude.com/docs/en/permissions#mcp), from the `name` of the server's `managedMcpServers` entry and the tool's name. In both names, replace each character that isn't an ASCII letter or digit, `_`, or `-` with `_`. For example, a server named `Ticket Tracker` becomes `Ticket_Tracker`. The rule doesn't cover the server's other tools.
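
The replacement rule maps to one regular expression. This is a minimal sketch for generating rules from your configuration; `allow_rule` and `sanitize` are hypothetical helpers.

```python
import re


def sanitize(name: str) -> str:
    """Replace each character other than an ASCII letter, digit, _, or - with _."""
    return re.sub(r"[^A-Za-z0-9_-]", "_", name)


def allow_rule(server: str, tool: str) -> str:
    """Hypothetical helper: build the permissions.allow rule for one tool."""
    return f"mcp__{sanitize(server)}__{sanitize(tool)}"


print(allow_rule("Ticket Tracker", "create_ticket"))
# mcp__Ticket_Tracker__create_ticket
```

The character class lists ASCII ranges explicitly because Python's `\w` also matches non-ASCII letters, which the rule replaces.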

> [!WARNING]
>
> Claude runs a connector tool named in `permissions.allow` with no classifier review, whatever the call's arguments and even if the server marks the tool as destructive. A `permissions.ask` or `permissions.deny` rule for the same tool still applies. Keep `parentSettingsBehavior` set to `"merge"` in that file, so that a `toolPolicy` of `"ask"` for the tool still asks the user.
>
> In a Code session, an allow rule for a [Claude in Chrome](/docs/third-party/claude-desktop/browser#claude-in-chrome) tool doesn't skip the review: the safety classifier still reviews calls such as navigating, typing, or running a script, and where the classifier can't run, Claude Code asks the user. Claude Desktop 20.24353.0 or later runs Claude in Chrome calls without a review when the session is in bypass permissions mode. Earlier versions do so only after the built-in safety check ends.
>
> List only tools that you would let run unattended, and leave destructive ones out. The rule matches by name. If a user's own MCP server has the same server name, the rule also covers a tool of the same name on it.
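
Before you deploy the file, it can help to list the connector tools that it would let run unattended. This is a rough audit sketch: `unreviewed_tools` and the `delete_ticket` tool are hypothetical, it compares rules by exact text only, and it doesn't account for `toolPolicy` values or Claude in Chrome tools.

```python
def unreviewed_tools(settings: dict) -> list[str]:
    """Hypothetical audit: MCP allow rules with no identical ask or deny rule."""
    permissions = settings.get("permissions", {})
    # Assumption: rules name single tools, so exact string comparison is enough.
    held = set(permissions.get("ask", [])) | set(permissions.get("deny", []))
    return [
        rule
        for rule in permissions.get("allow", [])
        if rule.startswith("mcp__") and rule not in held
    ]


settings = {
    "parentSettingsBehavior": "merge",
    "permissions": {
        # delete_ticket is a hypothetical tool. Its ask rule still applies.
        "allow": ["mcp__tickets__create_ticket", "mcp__tickets__delete_ticket"],
        "ask": ["mcp__tickets__delete_ticket"],
    },
}
if settings.get("parentSettingsBehavior") != "merge":
    print("set parentSettingsBehavior to merge")
print(unreviewed_tools(settings))
# ['mcp__tickets__create_ticket']
```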