# Deploy Claude Desktop on 3P with Amazon Bedrock
Source: https://claude.com/docs/third-party/claude-desktop/bedrock

Set up AWS, choose an authentication path for your organization, and configure Claude Desktop on 3P to use Claude models on Amazon Bedrock

This page is for IT administrators who deploy Claude Desktop on 3P with Amazon Bedrock. If you only need the list of configuration keys, skip to [Configuration keys](#configuration-keys).

## Choose an authentication approach

Amazon Bedrock supports several ways to authenticate, and the right one depends on whether your end users already work with AWS and whether you need per-user identity in CloudTrail.

| Scenario | Use | Per-device prerequisite | Per-user CloudTrail identity | Notes |
| - | - | - | - | - |
| Proof of concept, single team | [Bearer token](#bearer-token) (`inferenceBedrockBearerToken`) | None | No (shared key) | A long-lived secret distributed in the managed profile. Simplest to start; not recommended for broad rollout. |
| Broad rollout to users without AWS tooling | [In-app AWS sign-in](#in-app-aws-sign-in) (`inferenceBedrockSso*`) | None | Yes | Users sign in through IAM Identity Center inside the app. No AWS CLI required. |
| Developers who already use the AWS CLI | [Named profile](#named-profile) (`inferenceBedrockProfile`) | AWS CLI v2 and a pushed `~/.aws/config` | Yes | IT can distribute the AWS config file directly; the app runs `aws sso login` for the user when the session expires. |
| You run an authenticating proxy in front of Amazon Bedrock | [Identity provider sign-in](#sign-in-with-your-identity-provider) (`inferenceIdpOidc`) | None | At your proxy | Users sign in with your identity provider; the proxy calls Amazon Bedrock with its own AWS credentials. |
| You already operate an LLM gateway (Anthropic Messages API) | [Gateway provider](/docs/third-party/claude-desktop/gateway) instead of Amazon Bedrock | None | At your gateway | The gateway holds the AWS credentials; the app authenticates only to the gateway. |

Where a long-lived key in the managed profile isn't acceptable, you can also set [`inferenceCredentialHelper`](/docs/third-party/claude-desktop/configuration#inferencecredentialhelper) to an executable that prints an Amazon Bedrock bearer token to stdout at runtime.
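
A minimal sketch of such a helper, assuming the token is stored in the macOS Keychain. The item name `bedrock-api-key` and the function names are hypothetical; check the linked reference for the exact output contract before you deploy a helper.

```python
#!/usr/bin/env python3
import subprocess
import sys

# Hypothetical Keychain item name; use whatever your tooling provisions.
KEYCHAIN_SERVICE = "bedrock-api-key"


def main(run=subprocess.run, out=None):
    """Print only the token to stdout; send diagnostics to stderr."""
    try:
        result = run(
            ["security", "find-generic-password", "-s", KEYCHAIN_SERVICE, "-w"],
            capture_output=True,
            text=True,
            check=True,
        )
    except (OSError, subprocess.CalledProcessError) as err:
        print(f"could not read the token: {err}", file=sys.stderr)
        return 1

    token = result.stdout.strip()
    if not token:
        print("the Keychain item is empty", file=sys.stderr)
        return 1

    print(token, file=out)  # out=None writes to stdout
    return 0


# The `security` command exists only on macOS.
if __name__ == "__main__" and sys.platform == "darwin":
    sys.exit(main())
```

Keeping error messages on stderr means that nothing except the token reaches stdout.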

When more than one credential is configured, the app uses the first one present in this order: identity provider sign-in, in-app AWS sign-in, named profile, credential helper, bearer token. To remove ambiguity, set `inferenceCredentialKind` explicitly (see the [Configuration reference](/docs/third-party/claude-desktop/configuration#inferencecredentialkind)).
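
The following sketch models that order for a configuration that leaves `inferenceCredentialKind` unset, so you can predict which credential a profile selects. It is an illustration, not the app's code: `first_credential` is a hypothetical name.

```python
from typing import Optional

SSO_KEYS = (
    "inferenceBedrockSsoStartUrl",
    "inferenceBedrockSsoRegion",
    "inferenceBedrockSsoAccountId",
    "inferenceBedrockSsoRoleName",
)

# Highest precedence first. In-app sign-in needs all four SSO keys.
PRECEDENCE = (
    ("identity provider sign-in", ("inferenceIdpOidc",)),
    ("in-app AWS sign-in", SSO_KEYS),
    ("named profile", ("inferenceBedrockProfile",)),
    ("credential helper", ("inferenceCredentialHelper",)),
    ("bearer token", ("inferenceBedrockBearerToken",)),
)


def first_credential(config: dict) -> Optional[str]:
    """Hypothetical helper: return the first credential whose keys are all set."""
    for label, keys in PRECEDENCE:
        if all(key in config for key in keys):
            return label
    return None


print(first_credential({
    "inferenceBedrockProfile": "claude-desktop",
    "inferenceBedrockBearerToken": "EXAMPLE_KEY",
}))  # named profile
```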

## Set up AWS

Perform these steps once, whichever authentication approach you chose. You need an AWS role that can use Amazon Bedrock, can manage IAM Identity Center, and has the AWS Marketplace permissions listed in [AWS's model access documentation](https://docs.aws.amazon.com/bedrock/latest/userguide/model-access.html#model-access-permissions).

**1. Enable Claude models in Amazon Bedrock**

Use [AWS's list of models by region](https://docs.aws.amazon.com/bedrock/latest/userguide/models-region-compatibility.html#model-regions-anthropic) to confirm that AWS offers the Claude models you intend to deploy in the region you plan to set as [`inferenceBedrockRegion`](/docs/third-party/claude-desktop/configuration#inferencebedrockregion). Then enable those models in the AWS account that hosts Amazon Bedrock:

* **Commercial AWS account**: in the [Amazon Bedrock console](https://console.aws.amazon.com/bedrock/) for that region, go to the **Model catalog**, select a Claude model, and submit the use case details if AWS asks for them. Then send one request to each model, for example from the console's playground. With that first request, you accept the model's end user license agreement, and AWS enables the model for everyone in the account. Your users don't need the AWS Marketplace permissions.
* **AWS GovCloud (US) account**: enable the models in the linked commercial AWS account first, then in the GovCloud account, as described in [Access Amazon Bedrock foundation models in AWS GovCloud (US)](https://docs.aws.amazon.com/bedrock/latest/userguide/model-access.html#model-access-govcloud) in the AWS documentation.
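
In a commercial account, you can script the first request instead of using the playground. A minimal sketch, assuming `boto3` is installed, the Amazon Bedrock Converse API is used for the request, and your AWS credentials hold the permissions listed above. The function names are hypothetical.

```python
def send_first_requests(client, model_ids):
    """Hypothetical helper: send one short request to each model."""
    results = {}
    for model_id in model_ids:
        response = client.converse(
            modelId=model_id,
            messages=[{"role": "user", "content": [{"text": "Hello"}]}],
            inferenceConfig={"maxTokens": 16},  # keep the request small
        )
        results[model_id] = response["stopReason"]
    return results


def main():
    import boto3  # assumption: boto3 is installed

    # Use the region that you plan to set as inferenceBedrockRegion.
    client = boto3.client("bedrock-runtime", region_name="us-west-2")
    print(send_first_requests(client, ["us.anthropic.claude-sonnet-5"]))
```

The sketch doesn't call `main()` on its own, because the first request accepts each model's end user license agreement. Call it only after you review those terms.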

**2. Create an IAM Identity Center permission set**

Skip this step if you chose the bearer-token or identity provider sign-in approach. The named-profile and in-app AWS sign-in approaches both use IAM Identity Center to issue per-user AWS credentials.

In the [IAM Identity Center console](https://console.aws.amazon.com/singlesignon/), create a permission set with an inline policy that allows Amazon Bedrock inference. The minimal policy is:

```json theme={null}
{
  "Version": "2012-10-17",
  "Statement": [{
    "Effect": "Allow",
    "Action": [
      "bedrock:InvokeModel",
      "bedrock:InvokeModelWithResponseStream"
    ],
    "Resource": "*"
  }]
}
```

Set the permission set's **Session duration** to between 8 and 12 hours. This value sets how long each set of temporary AWS credentials lasts before the app requests a new set from IAM Identity Center. It does not control how often users sign in. Sign-in frequency follows the access portal session duration, described under [What users experience](#what-users-experience).

**3. Federate Identity Center to your IdP (optional)**

If your organization uses Microsoft Entra ID, Okta, or another SAML identity provider, you can configure it as the identity source for IAM Identity Center so users sign in with their existing corporate credentials. The per-device steps on this page are unchanged. See [Connect to an external identity provider](https://docs.aws.amazon.com/singlesignon/latest/userguide/manage-your-identity-source-idp.html) in the AWS documentation.

**4. Assign users to the permission set**

In IAM Identity Center, assign the permission set to the AWS account that hosts Amazon Bedrock, and add the users or groups who should have access.
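
Steps 2 and 4 can also be scripted. A minimal sketch, assuming `admin` is a `boto3.client("sso-admin")` for your Identity Center region and that you assign one group. The `provision` function and its parameters are hypothetical.

```python
import json

# The minimal inference policy from step 2.
POLICY = {
    "Version": "2012-10-17",
    "Statement": [{
        "Effect": "Allow",
        "Action": [
            "bedrock:InvokeModel",
            "bedrock:InvokeModelWithResponseStream",
        ],
        "Resource": "*",
    }],
}


def provision(admin, instance_arn, account_id, group_id,
              name="ClaudeDesktopAccess", hours=8):
    """Hypothetical helper: create the permission set and assign one group."""
    if not 8 <= hours <= 12:
        raise ValueError("use a session duration between 8 and 12 hours")

    created = admin.create_permission_set(
        InstanceArn=instance_arn,
        Name=name,
        SessionDuration=f"PT{hours}H",  # ISO 8601 duration
    )
    arn = created["PermissionSet"]["PermissionSetArn"]

    admin.put_inline_policy_to_permission_set(
        InstanceArn=instance_arn,
        PermissionSetArn=arn,
        InlinePolicy=json.dumps(POLICY),
    )

    # Give the group access to the account that hosts Amazon Bedrock.
    admin.create_account_assignment(
        InstanceArn=instance_arn,
        PermissionSetArn=arn,
        TargetId=account_id,
        TargetType="AWS_ACCOUNT",
        PrincipalId=group_id,
        PrincipalType="GROUP",
    )
    return arn
```

The account assignment completes asynchronously, so confirm in the console that it succeeded before you test sign-in.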

**5. Record the values you need for device configuration**

From the IAM Identity Center **Settings** page, note:

* **AWS access portal URL**: of the form `https://d-xxxxxxxxxx.awsapps.com/start` (or your custom subdomain)
* **Identity Center region**: the region where Identity Center is enabled, which may differ from your Amazon Bedrock region
* **AWS account ID**: the 12-digit ID of the AWS account that you assigned the permission set to
* **Permission set name**: the name you gave the permission set above

## Prepare devices

### Bearer token

No per-device preparation is required. In the [Amazon Bedrock console](https://console.aws.amazon.com/bedrock/home#/api-keys), generate an API key. The key's underlying IAM principal must be allowed the `bedrock:CallWithBearerToken` action; without it, requests return an authorization error even though the key was created. You will place the key in the managed configuration; see [Configure the app](#configure-the-app).
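
To check a key before you distribute it, you can send one request with it. A minimal sketch, assuming the regional Amazon Bedrock runtime endpoint and its Converse operation; the function names are hypothetical.

```python
import json
import urllib.error
import urllib.parse
import urllib.request


def build_request(api_key, region, model_id):
    """Hypothetical helper: build a Converse request that uses the API key."""
    model = urllib.parse.quote(model_id, safe="")  # IDs can contain ':' or '/'
    # Assumption: the standard regional runtime endpoint, no custom base URL.
    url = f"https://bedrock-runtime.{region}.amazonaws.com/model/{model}/converse"
    body = {
        "messages": [{"role": "user", "content": [{"text": "Hello"}]}],
        "inferenceConfig": {"maxTokens": 16},
    }
    return urllib.request.Request(
        url,
        data=json.dumps(body).encode(),
        headers={
            "Authorization": f"Bearer {api_key}",
            "Content-Type": "application/json",
        },
        method="POST",
    )


def check_key(api_key, region, model_id):
    """Return the HTTP status code of one test request."""
    request = build_request(api_key, region, model_id)
    try:
        with urllib.request.urlopen(request, timeout=30) as response:
            return response.status
    except urllib.error.HTTPError as err:
        return err.code
```

If the request returns an authorization error, check both the `bedrock:CallWithBearerToken` permission and the model's access status.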

### In-app AWS sign-in

No per-device preparation is required. The sign-in experience uses **your organization's AWS IAM Identity Center instance**; the app registers an OIDC client dynamically with your Identity Center at runtime, so you do not create or distribute a client ID. Distribute the four `inferenceBedrockSso*` keys in the managed configuration (see [Configure the app](#configure-the-app)).

For token storage and the limits of this approach, see [How in-app AWS sign-in works](#how-in-app-aws-sign-in-works).
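
As a rough preview of what the managed configuration holds for this approach, the following sketch renders the keys as `.mobileconfig` key/string pairs. The values are this page's placeholders and `render_payload` is a hypothetical helper; the file you deploy should come from the app's **Export** button.

```python
import json
from xml.sax.saxutils import escape


def render_payload(values):
    """Hypothetical helper: render each setting as a plist key/string pair."""
    return "\n".join(
        f"<key>{escape(key)}</key>\n<string>{escape(value)}</string>"
        for key, value in values.items()
    )


payload = render_payload({
    "inferenceProvider": "bedrock",
    "inferenceBedrockRegion": "us-west-2",
    "inferenceCredentialKind": "interactive",
    # All four SSO keys must be set; these values are placeholders.
    "inferenceBedrockSsoStartUrl": "https://d-xxxxxxxxxx.awsapps.com/start",
    "inferenceBedrockSsoRegion": "us-east-1",
    "inferenceBedrockSsoAccountId": "123456789012",
    "inferenceBedrockSsoRoleName": "BedrockInference",
    # This credential type can't discover models, so list them as a JSON string.
    "inferenceModels": json.dumps(["us.anthropic.claude-sonnet-5"]),
})
print(payload)
```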

#### Allow network egress

The sign-in flow and token refresh reach the IAM Identity Center endpoints for the region you set as `inferenceBedrockSsoRegion`:

* `oidc.<sso-region>.amazonaws.com`
* `portal.sso.<sso-region>.amazonaws.com`

These hosts are included automatically in the **Egress** section of the in-app configuration window when the SSO keys are set, so if you built your firewall allowlist from that output, no additional changes are needed. The browser step also reaches your AWS access portal (`*.awsapps.com`) and, if federated, your external identity provider.
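
To spot-check the allowlist from a test device, a short sketch can expand the two host names and try a connection to each. It assumes direct outbound HTTPS on port 443 (a device behind an HTTP proxy needs a different test), and the function names are hypothetical.

```python
import socket


def sso_hosts(sso_region):
    """Return the Identity Center hosts for inferenceBedrockSsoRegion."""
    return [
        f"oidc.{sso_region}.amazonaws.com",
        f"portal.sso.{sso_region}.amazonaws.com",
    ]


def unreachable_hosts(sso_region, connect=socket.create_connection):
    """Hypothetical helper: list hosts that can't be reached over TCP port 443."""
    blocked = []
    for host in sso_hosts(sso_region):
        try:
            # Assumption: the device connects directly, without an HTTP proxy.
            with connect((host, 443), timeout=5):
                pass
        except OSError:
            blocked.append(host)
    return blocked
```

For example, `unreachable_hosts("us-east-1")` returns an empty list when both connections succeed. It doesn't test the access portal or your identity provider, which the browser reaches.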

### Named profile

To use a named profile:

1. Install AWS CLI v2 on each device.
2. Define the named profile in each device's AWS config file, `~/.aws/config` (macOS and Linux) or `%USERPROFILE%\.aws\config` (Windows). You can distribute that file through your device-management tooling, so that users don't need to run `aws configure sso`.
3. Set `inferenceBedrockProfile` to the profile's name in the [managed configuration](#configure-the-app).

A profile that uses IAM Identity Center looks like this:

```ini theme={null}
[profile claude-desktop]
sso_session = corp
sso_account_id = 123456789012
sso_role_name = ClaudeDesktopAccess
region = us-west-2

[sso-session corp]
sso_start_url = https://d-xxxxxxxxxx.awsapps.com/start
sso_region = us-east-1
sso_registration_scopes = sso:account:access
```
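
Before you push the file to a fleet, you can check that the profile and its `sso-session` section match. A minimal sketch for a profile other than `default` that lists any key from the example above that the file lacks; `find_problems` is a hypothetical helper.

```python
import configparser

# The keys shown in the example profile.
PROFILE_KEYS = ("sso_session", "sso_account_id", "sso_role_name", "region")
SESSION_KEYS = ("sso_start_url", "sso_region", "sso_registration_scopes")


def find_problems(config_text, profile):
    """Hypothetical helper: list missing sections and keys for one profile."""
    parser = configparser.ConfigParser(interpolation=None)
    parser.read_string(config_text)

    section = f"profile {profile}"
    if section not in parser:
        return [f"missing [{section}]"]
    problems = [f"[{section}] lacks {key}"
                for key in PROFILE_KEYS if key not in parser[section]]

    # The profile points to its sso-session section by name.
    session_name = parser[section].get("sso_session")
    if session_name:
        session = f"sso-session {session_name}"
        if session not in parser:
            problems.append(f"missing [{session}]")
        else:
            problems += [f"[{session}] lacks {key}"
                         for key in SESSION_KEYS if key not in parser[session]]
    return problems
```

Pass the file's contents and the value of `inferenceBedrockProfile`; an empty list means the check found nothing missing.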

When the cached IAM Identity Center token is missing or expired, the app prompts the user to sign in and runs `aws sso login --profile claude-desktop` itself, which opens the browser for IAM Identity Center sign-in and caches a token under `~/.aws/sso/cache/`. Users can also run the command in a terminal; the app and the CLI share the same token cache. When the token can be refreshed silently, the app does so without prompting.

In [SSH remote sessions](/docs/third-party/claude-desktop/ssh-bedrock#amazon-bedrock-with-a-named-profile), Claude Code signs in on the host, not on the device. Each host needs a profile of the same name. If that profile needs a sign-in, users sign in to the profile on the host.

#### Locations of the AWS CLI and its configuration files

To run `aws sso login`, the app locates the AWS CLI by searching the launch environment's `PATH`, the user's login-shell `PATH`, and standard install locations such as `/usr/local/bin` and `/opt/homebrew/bin` on macOS. If your fleet installs the AWS CLI somewhere else, or you want every device to use one specific binary, set `inferenceBedrockAwsCliPath` to the absolute path of the executable.

If your AWS configuration files are not at the default location, set `inferenceBedrockAwsDir` to the directory that contains them.

### Sign in with your identity provider

Use this approach when a proxy in front of Amazon Bedrock validates tokens from your OpenID Connect identity provider, such as Microsoft Entra ID or Okta. Each user signs in with the identity provider, and Claude Desktop sends the user's token as `Authorization: Bearer` on every inference request to the proxy at `inferenceBedrockBaseUrl`. The proxy calls Amazon Bedrock with its own AWS credentials. Claude Code sessions started from the app use the same token (`AWS_BEARER_TOKEN_BEDROCK`) and proxy URL. This approach requires Claude Desktop 2.7032.0 or later.

Set `inferenceCredentialKind` to `external-idp` (in the in-app configuration window, set **Credential kind** to **Identity provider sign-in (OIDC)**). Example `.mobileconfig` payload (Okta):

```xml theme={null}
<key>inferenceProvider</key>
<string>bedrock</string>
<key>inferenceBedrockRegion</key>
<string>us-west-2</string>
<key>inferenceBedrockBaseUrl</key>
<string>https://bedrock-proxy.example.corp</string>
<key>inferenceCredentialKind</key>
<string>external-idp</string>
<key>inferenceIdpOidc</key>
<string>{"issuer":"https://YOUR_ORG.okta.com","clientId":"YOUR_CLIENT_ID","redirectPort":53180}</string>
<key>inferenceModels</key>
<string>["us.anthropic.claude-sonnet-5"]</string>
```

[`inferenceIdpOidc`](/docs/third-party/claude-desktop/configuration#inferenceidpoidc) takes the same fields as the gateway provider's [`inferenceGatewayOidc`](/docs/third-party/claude-desktop/gateway#inferencegatewayoidc), and you register the identity-provider application the same way; see [Set up single sign-on](/docs/third-party/claude-desktop/gateway-sso#set-up-single-sign-on). To sign in through the [OS identity broker](/docs/third-party/claude-desktop/entra-broker) instead of the browser (Microsoft Entra ID only), set `inferenceIdpAuthFlow` to `broker`.

If all of the following apply, add a second redirect URI before developers use Claude Code 2.1.336 or later:

* You manage this configuration from the Enterprise Admin Console.
* Developers sign in to your organization from Claude Code in the terminal.
* The sign-in flow isn't `broker`.

For the steps, see [Register the redirect URI for the terminal](/docs/third-party/claude-desktop/admin-console-claude-code#register-the-redirect-uri-for-the-terminal). If the sign-in flow is `broker`, Claude Code in the terminal can't use the proxy until you [allow browser sign-in](/docs/third-party/claude-desktop/entra-broker#allow-browser-sign-in-where-your-gateway-uses-the-entra-broker). The steps to allow browser sign-in include how to add the redirect URI.

Notes:

* `inferenceBedrockBaseUrl` (your proxy) is required: Amazon Bedrock endpoints, including VPC endpoints, reject identity-provider tokens. Without a proxy, use [in-app AWS sign-in](#in-app-aws-sign-in).
* The app doesn't discover models with this approach, so list the model IDs in `inferenceModels`.
* The proxy receives the OIDC ID token by default and must check that its `aud` is your `clientId`; for a proxy that validates OAuth access tokens, set `bearerTokenType` and `scopes` in [`inferenceIdpOidc`](/docs/third-party/claude-desktop/configuration#inferenceidpoidc).
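
On the proxy side, the ID token check might look like the following sketch. It assumes a JWT library has already verified the token's signature against your identity provider's keys, and it shows only the header parsing and the claim checks. The function names are hypothetical; the issuer and client ID are the placeholders from the Okta example.

```python
import time


def bearer_token(authorization):
    """Hypothetical helper: extract the token from an Authorization header."""
    scheme, _, token = authorization.partition(" ")
    if scheme.lower() != "bearer" or not token:
        raise ValueError("expected an 'Authorization: Bearer' header")
    return token


def claims_are_valid(claims, issuer, client_id, now=None):
    """Check iss, aud, and exp.

    Assumption: a JWT library has already verified the token's signature.
    Never trust claims from an unverified token.
    """
    now = time.time() if now is None else now
    aud = claims.get("aud")
    audiences = aud if isinstance(aud, list) else [aud]  # aud: string or list
    return (
        claims.get("iss") == issuer
        and client_id in audiences
        and claims.get("exp", 0) > now
    )


claims = {"iss": "https://YOUR_ORG.okta.com", "aud": "YOUR_CLIENT_ID", "exp": 2000}
print(claims_are_valid(claims, "https://YOUR_ORG.okta.com", "YOUR_CLIENT_ID", now=1000))  # True
```

Without the `aud` check, the proxy would accept tokens that the same identity provider issued for other applications.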

## Configure the app

1. On an evaluation device, open the [in-app configuration window](/docs/third-party/claude-desktop/in-app-configuration#open-the-configuration-window) (**Developer > Configure Third-Party Inference…**).

2. In the **Connection** section, set **Inference provider** to **Bedrock**.

3. In the **Bedrock credentials** card, fill in the [connection fields](#connection-fields).

4. Under **Models**, add a **Model list** entry using the Amazon Bedrock inference-profile ID, for example `us.anthropic.claude-sonnet-5`. With a bearer token or credential helper, [the list is optional](#list-your-amazon-bedrock-models).

   In an AWS GovCloud (US) region (`us-gov-*`), use inference-profile IDs that start with `us-gov.` in place of `us.`. To allow the app through your firewall in these regions, see the FIPS endpoints on the **Amazon Bedrock** tab under [Inference provider hosts](/docs/third-party/claude-desktop/firewall#inference-provider-hosts).

5. Click **Export** to produce a `.mobileconfig` (macOS) or `.reg` (Windows) file, and [deploy the file with MDM](/docs/third-party/claude-desktop/mdm).
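
If you generate model lists for both commercial and GovCloud regions, the prefix rule in step 4 can be sketched as a small rewrite. `model_id_for_region` is a hypothetical helper, and it doesn't confirm that AWS offers the resulting profile in your region.

```python
def model_id_for_region(model_id, region):
    """Hypothetical helper: swap 'us.' for 'us-gov.' in GovCloud regions."""
    if region.startswith("us-gov-") and model_id.startswith("us."):
        return "us-gov." + model_id[len("us."):]
    return model_id


print(model_id_for_region("us.anthropic.claude-sonnet-5", "us-gov-west-1"))
# us-gov.anthropic.claude-sonnet-5
```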

### Connection fields

Enter the values for the authentication approach that you chose:

| Field | Bearer token | In-app AWS sign-in | Named profile |
| - | - | - | - |
| Credential kind | **Static API key** | **Interactive sign-in** | **Cloud vendor profile** |
| AWS region | for example, `us-west-2` | for example, `us-west-2` | for example, `us-west-2` |
| AWS bearer token | your Amazon Bedrock API key | *field hidden* | *field hidden* |
| Bedrock base URL | *optional* | *optional* | *optional* |
| AWS profile name | *field hidden* | *field hidden* | `claude-desktop` |
| AWS config directory | *field hidden* | *field hidden* | *only if not `~/.aws`* |
| AWS CLI path | *field hidden* | *field hidden* | *optional* |
| AWS SSO start URL | *field hidden* | `https://d-xxxxxxxxxx.awsapps.com/start` | *field hidden* |
| AWS SSO region | *field hidden* | for example, `us-east-1` | *field hidden* |
| AWS SSO account ID | *field hidden* | `123456789012` | *field hidden* |
| AWS SSO role name | *field hidden* | your permission set name, for example `BedrockInference` | *field hidden* |
| Bedrock service tier | *optional* | *optional* | *optional* |

For the other authentication approaches, select a different **Credential kind**:

* **[Identity provider sign-in](#sign-in-with-your-identity-provider)**: select **Identity provider sign-in (OIDC)**
* **[Credential helper](/docs/third-party/claude-desktop/configuration#inferencecredentialhelper)**: select **Helper script**

### Configuration keys

Set `inferenceProvider` to `bedrock`, supply a region, and provide exactly one credential source.

For what each label means, see [Entry labels](/docs/third-party/claude-desktop/configuration#entry-labels).

#### `inferenceBedrockRegion`

string

Since 1.2581.0

**AWS region.** AWS region for the Bedrock runtime endpoint.

***

#### `inferenceBedrockBaseUrl`

string

Consent required (A value that a bootstrap server delivers applies only after the user approves it, unless machine-scoped device management set that server's address. The `trustBootstrapDelivery` key overrides that default. A value set in an MDM profile, the local configuration file or the Enterprise Admin Console needs no approval.)

Origin-pinned (A URL that a bootstrap server delivers must share the origin of `bootstrapUrl`, or Claude Desktop drops it. The limit is lifted when `bootstrapOidc` is set, and it does not apply to a value set in an MDM profile, the local configuration file or the Enterprise Admin Console.)

Since 1.2581.0

**Bedrock base URL.** For VPC endpoints or gateway proxies. Enter `https://` and the host, plus any path it needs. Amazon's Bedrock Mantle hosts need `/anthropic`.

***

#### `inferenceBedrockServiceTier`

enum

Since 1.5186.0

**Bedrock service tier.** Sent as the `X-Amzn-Bedrock-Service-Tier` header. Leave unset for on-demand.

One of: `flex`, `priority`

***

#### `inferenceBedrockBearerToken`

string

Since 1.2581.0

**AWS bearer token.** Static bearer token for inference. For providers that support profile or helper-script credentials, prefer those.

***

#### `inferenceBedrockSsoStartUrl`

string

Consent required

Since 1.6259.0

**AWS SSO start URL.** Enables in-app AWS sign-in (no AWS CLI needed). Set with the three SSO fields below.

***

#### `inferenceBedrockSsoRegion`

string

Consent required

Since 1.6259.0

**AWS SSO region.** IAM Identity Center home region.

***

#### `inferenceBedrockSsoAccountId`

string

Consent required

Since 1.6259.0

**AWS SSO account ID.** 12-digit AWS account ID assigned to users in IAM Identity Center.

***

#### `inferenceBedrockSsoRoleName`

string

Consent required

Since 1.6259.0

**AWS SSO role name.** IAM Identity Center permission set that lets users run Claude in the account above.

> **More detail**
>
> The permission set needs:
>
> * **Bedrock:** `bedrock:InvokeModel*`
> * **Claude Platform on AWS:** `aws-external-anthropic:CreateInference`, `sts:GetWebIdentityToken` and `sts:TagGetWebIdentityToken`
>
> Code sessions over SSH to a Linux or macOS host sign in with an AWS profile on that host that uses this account and role. Each user sets up the profile on the host with `aws configure sso --use-device-code`, which needs no browser on the host.

***

#### `inferenceBedrockProfile`

string

Consent required

Since 1.2581.0

**AWS profile name.** AWS named profile to use for inference credentials.

> **More detail**
>
> Code sessions over SSH to a Linux or macOS host sign in with that host's profile of this name.
>
> * **Set up:** each user needs the profile on each host.
> * **Permissions:** give it inference access only. Claude's `aws` commands there use it too.
> * **Launcher:** with `claudeCodeProcessWrapperEnabled` on, a host's launcher takes precedence.
> * **Unset, or files outside the home:** see `inferenceBedrockAwsDir`.

***

#### `inferenceBedrockAwsDir`

string

Consent required

Since 1.2581.0

**AWS config directory.** Folder with AWS config/credentials. Defaults to `~/.aws` when no bearer token is set.

> **More detail**
>
> Code sessions over SSH read the AWS files from the same folder under the user's home folder on the host. If the folder is not inside the home folder on this computer, those sessions need a launcher. When `inferenceBedrockProfile` is unset, sessions use the `default` profile, but never from `~/.aws`; with that folder, they also need a launcher. Use regular files, not links, in a folder of their own. Keep any `credential_process` program in a location that the user cannot write to.

***

#### `inferenceBedrockAwsCliPath`

string

Consent required

Since 1.13576.0

**AWS CLI path.** Absolute path to the `aws` executable. Leave unset to find it on `PATH`.

***

#### List your Amazon Bedrock models

Set `inferenceModels` to a list of Amazon Bedrock inference-profile IDs, for example `us.anthropic.claude-sonnet-5`. With a bearer token or credential helper, Claude Desktop auto-discovers available Claude models from your account if `inferenceModels` is unset. With the other credential types, the list is required.

Application-inference-profile ARNs and provisioned-throughput ARNs are also accepted; pair them with a [`labelOverride`](/docs/third-party/claude-desktop/configuration#inferencemodels) so the picker shows a readable name instead of the raw ARN. Also set [`behavesAs`](/docs/third-party/claude-desktop/models#map-an-unrecognized-model-id-to-a-claude-model) to the Claude model behind the ARN, so that `maxEffort` and `defaultModelEffort` apply to the model. Sessions on the ARN then also assume that model's context window. See the [Configuration reference](/docs/third-party/claude-desktop/configuration#inferencemodels).

Without a list, the model picker can offer every Claude inference profile that your account lists, including `global.` profiles, and a new session can start on a `global.` profile. AWS can process a request to a `global.` profile in [any commercial AWS Region](https://docs.aws.amazon.com/bedrock/latest/userguide/inference-profiles-support.html). A sub-agent that asks for a model by a tier alias, such as `opus`, can also change prefix: when your account lists no profile with the session's prefix for that model, the sub-agent uses another profile for the model.

To limit the models that sessions and sub-agents run on to one prefix, such as `eu.`, set `inferenceModels` to IDs with that prefix only. A sub-agent then uses a listed ID or the session's own model.
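
One way to build such a list is to query the account's inference profiles and keep the Claude IDs with your prefix. A minimal sketch, assuming `bedrock` is a `boto3.client("bedrock")` whose credentials can list inference profiles, and that Claude profile IDs contain `anthropic.claude` right after the prefix. `models_with_prefix` is a hypothetical helper.

```python
import json


def models_with_prefix(bedrock, prefix):
    """Hypothetical helper: return a JSON list of Claude profile IDs for one prefix."""
    model_ids = []
    params = {"typeEquals": "SYSTEM_DEFINED"}
    while True:
        page = bedrock.list_inference_profiles(**params)
        for profile in page["inferenceProfileSummaries"]:
            profile_id = profile["inferenceProfileId"]
            # Assumption: Claude IDs look like '<prefix>anthropic.claude-...'.
            if profile_id.startswith(prefix + "anthropic.claude"):
                model_ids.append(profile_id)
        if not page.get("nextToken"):
            break
        params["nextToken"] = page["nextToken"]  # fetch the next page
    return json.dumps(sorted(model_ids))
```

Review the output of `models_with_prefix(bedrock, "eu.")` and remove any models you haven't enabled before you set it as `inferenceModels`.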

### Keep Auto mode working after the built-in safety check ends

In [**Auto mode**](/docs/third-party/claude-desktop/configuration#automodeenabled), a safety check reviews Claude's actions and blocks the ones it judges risky. Sessions ask your model provider for the review. Each request that asks for the review describes the session to the provider, with details such as folder paths and a user name.

Claude Code, which runs Claude Desktop's sessions, has a built-in safety check that reviews actions when your provider doesn't. The built-in safety check ends on February 16, 2027, at 10 AM Pacific Time (18:00 UTC), for all organizations. In announcements about this change, "client-side checks" means the built-in safety check, and "server-side checks" means the provider's review.

After the built-in safety check ends, sessions that get the provider's review work as before. An action that needs a review and doesn't get one [waits for a user's approval or doesn't run](/docs/third-party/claude-desktop/gateway-auto-mode#what-users-see-after-the-built-in-safety-check-ends). To keep Auto mode working, do the following before the check ends:

1. **Confirm that your provider reviews actions.** For each model that your users can select, follow [Test Auto mode checks on one device](/docs/third-party/claude-desktop/gateway-auto-mode#test-auto-mode-checks-on-one-device), starting at the step **Start a Code session in Auto mode**. Skip any instruction about the **Server-side Auto mode checks** setting, which has no effect with this provider. The test passes when the diagnostic report shows a `verdict` line and doesn't show a `no_verdict` line.

   Where the [results table](/docs/third-party/claude-desktop/gateway-auto-mode#auto-mode-check-results-in-the-diagnostic-report) tells you to check a gateway, check the proxy that you set with a base URL key, if you use one.

2. **Update Claude Desktop to 19.9903.1 or later on every device.** After the check ends, turns in Auto mode can fail on earlier versions. If you install Claude Code on SSH hosts yourself, [update those hosts first](/docs/third-party/claude-desktop/ssh-remote-sessions#install-new-versions-before-devices-update).
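
If you script the pass condition from step 1, note that `no_verdict` contains `verdict`, so a plain substring search would count a failure as a pass. A minimal sketch that takes the result lines you copy from the report; `check_passes` is a hypothetical helper.

```python
import re


def check_passes(report_text):
    """Hypothetical helper: pass on `verdict` with no `no_verdict`."""
    # '_' is a word character, so \bverdict\b doesn't match inside no_verdict.
    has_verdict = re.search(r"\bverdict\b", report_text) is not None
    has_no_verdict = re.search(r"\bno_verdict\b", report_text) is not None
    return has_verdict and not has_no_verdict


print(check_passes("verdict"))     # True
print(check_passes("no_verdict"))  # False
```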

If your provider still doesn't review actions for a model that your users need when the built-in safety check ends, turn off **Allow Auto mode** ([`autoModeEnabled`](/docs/third-party/claude-desktop/configuration#automodeenabled)). This removes Auto mode from the Claude tab and the Code tab once each user [quits and reopens Claude Desktop](/docs/third-party/claude-desktop/configuration-format#when-a-configuration-change-on-a-device-takes-effect).

After the built-in safety check ends, sessions ask your provider for the review even if the `CLAUDE_CODE_AUTO_MODE_SERVER` variable is `0`. If you rely on that variable to stop Code sessions from sending session details to your provider, turn off **Allow Auto mode** before the check ends.

### Review of shell commands in Manual mode

In Claude Desktop 19.39161.1 or later, a session in the Claude tab in **Manual** mode asks your inference provider to review Claude's shell commands and the sub-agents that Claude starts, even where [`autoModeEnabled`](/docs/third-party/claude-desktop/configuration#automodeenabled) is `false`. That includes a scheduled task's runs, and a chat where [advanced file analysis](/docs/third-party/claude-desktop/chat#advanced-file-analysis) is on. No Claude Desktop setting turns this review off.

* **What the provider receives**: each request from such a session includes details about the session, such as folder paths and a user name.
* **If the review flags a command**: the command doesn't run, and Claude doesn't ask the user.
* **If a command gets no verdict**: your [`builtinToolPolicy`](/docs/third-party/claude-desktop/configuration#builtintoolpolicy) decides. By default, the command runs, but Claude can refuse it if the request's content prevented the review, for example because the request was too long. With `Bash` set to `"ask"`, Claude asks the user first.
* **If you send requests through your own proxy**: have the proxy pass each request through unchanged. If the proxy refuses requests that ask for the review, turns in the Claude tab can fail.

On earlier models, Claude's main conversation doesn't ask for the review and sends no session details for it, so your `builtinToolPolicy` decides on every command. These models are the Claude 3 models (including 3.5 and 3.7), Claude Opus 4 and 4.1, and Claude Sonnet 4 and 4.5.
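
The flagged and no-verdict cases above can be summarized as a small decision function. This is an illustration, not the app's logic: the function, its parameters, and the outcome strings are hypothetical, and it covers only the cases this section describes.

```python
def command_outcome(flagged, bash_policy=None, content_prevented_review=False):
    """Hypothetical helper for a command that was flagged or got no verdict."""
    if flagged:
        return "blocked, user not asked"

    # No verdict: builtinToolPolicy decides.
    if bash_policy == "ask":
        return "ask the user"
    if content_prevented_review:
        return "runs, but Claude can refuse it"  # for example, request too long
    return "runs"


print(command_outcome(flagged=False, bash_policy="ask"))  # ask the user
```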

## What users experience

| Approach | First launch | Re-authentication |
| - | - | - |
| Bearer token | The app shows a welcome screen, and the user clicks its button to continue. | Never, until you rotate the key in the managed profile. |
| In-app AWS sign-in | The app shows a **Sign in with AWS** page; the user approves in the browser, and the app closes the sign-in page. | When the IAM Identity Center access portal session expires (defaults to 8 hours; configurable up to 90 days). The app prompts in-app; no terminal needed. |
| Named profile | The same welcome screen if the AWS SSO cache is fresh; otherwise the app prompts in-app and runs `aws sso login` for the user, which opens the browser. | When the IAM Identity Center session expires, the app prompts in-app and re-runs `aws sso login`. |
| Identity provider sign-in | The app shows a sign-in page; the user signs in at your identity provider. | When the token expires, the app renews it silently; it prompts again if the renewal fails. See [Refresh tokens and session lifetime](/docs/third-party/claude-desktop/gateway-sso#refresh-tokens-and-session-lifetime). |

For in-app AWS sign-in, the browser flow runs on the host (outside the sandbox), so it uses the user's existing identity-provider session and any security keys or passkeys configured on the device. The **AWS access portal session duration** setting (**IAM Identity Center > Settings > Authentication**) controls how long users stay signed in across app restarts. To force a user to sign in again sooner, delete their active session from the IAM Identity Center console.

If you use a named profile, leave `inferenceBedrockAwsCliPath` unset, and the app can't find the AWS CLI, the app can't run `aws sso login` for the user. It tells the user to install the AWS CLI and sign in again.

## How in-app AWS sign-in works

When all four `inferenceBedrockSso*` keys are set, the app shows a **Sign in with AWS** page at first launch. Clicking the button starts an OAuth device-authorization flow with your IAM Identity Center's OIDC endpoint and opens the AWS access portal in the system browser. The app displays a short verification code so the user can confirm that the browser prompt matches the app that requested it. Identity Center redirects the user to whichever identity provider you have configured (Entra ID, Okta, Google Workspace, or the Identity Center built-in directory).

* **After sign-in**: the app stores the IAM Identity Center access token and refresh token encrypted with the operating system's secure storage (Keychain on macOS, DPAPI on Windows) and dismisses the sign-in page.
* **At the start of each task or Code session**: the app exchanges the stored token with IAM Identity Center for short-lived AWS credentials scoped to the configured account and permission set, and writes them to the session's AWS credentials files, described under [Transient credential files](/docs/third-party/claude-desktop/data-storage#transient-credential-files). The session reads them through `AWS_SHARED_CREDENTIALS_FILE` and `AWS_PROFILE`, so the secret values are never passed as environment variables.
* **If the stored token expires or is revoked**: the app shows a **Sign in again** prompt; clicking it reopens the AWS access portal in the browser. If you deploy a different `inferenceBedrockSsoStartUrl`, the app finds no stored token for the new URL and shows the sign-in page on next launch.
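
The same kind of flow can be sketched with the AWS SDK, which shows the role of the two endpoints you allow through the firewall. This is not the app's code: it assumes `oidc` is a `boto3.client("sso-oidc")` and `sso` is a `boto3.client("sso")`, both for the Identity Center region. The function names, the client name, and the requested scope are assumptions.

```python
import time
import webbrowser

DEVICE_GRANT = "urn:ietf:params:oauth:grant-type:device_code"


def sign_in(oidc, start_url, open_url=webbrowser.open, sleep=time.sleep):
    """Hypothetical helper: run the OAuth device-authorization flow."""
    # Register a client dynamically, so no client ID has to be distributed.
    registration = oidc.register_client(
        clientName="example-client",     # hypothetical name
        clientType="public",
        scopes=["sso:account:access"],   # assumption: same scope as the CLI profile
    )
    client = {
        "clientId": registration["clientId"],
        "clientSecret": registration["clientSecret"],
    }

    auth = oidc.start_device_authorization(startUrl=start_url, **client)
    print("Verification code:", auth["userCode"])
    open_url(auth["verificationUriComplete"])

    # Poll until the user approves; other errors, such as expiry, propagate.
    interval = auth.get("interval", 5)
    while True:
        sleep(interval)
        try:
            return oidc.create_token(
                grantType=DEVICE_GRANT, deviceCode=auth["deviceCode"], **client
            )
        except oidc.exceptions.AuthorizationPendingException:
            continue
        except oidc.exceptions.SlowDownException:
            interval += 5  # back off when the server asks


def role_credentials(sso, token, account_id, role_name):
    """Exchange the access token for short-lived AWS credentials."""
    response = sso.get_role_credentials(
        accountId=account_id,
        roleName=role_name,
        accessToken=token["accessToken"],
    )
    return response["roleCredentials"]
```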

### Notes and limitations

* **All four keys required.** A partial set does not enable in-app sign-in. If `inferenceCredentialKind` is set to `interactive`, the app treats the configuration as invalid, logs an error that names the missing keys, and does not connect until they are supplied. If `inferenceCredentialKind` is not set, the app uses whichever other credential the configuration provides, or reports that no credential is configured.
* **One account and role per deployment.** Every user in a given managed configuration signs in to the same AWS account and assumes the same permission set. To give different groups different Amazon Bedrock permissions, deploy distinct configuration profiles with different `inferenceBedrockSsoRoleName` values.
* **Mid-session credential refresh.** The app checks the AWS credentials' expiry before each turn. When the credentials are close to expiring, the app silently exchanges the stored IAM Identity Center token for new AWS credentials.
* **Code sessions in WSL.** In Claude Desktop 20.10192.0 or later, in-app AWS sign-in also works in Code sessions in Windows Subsystem for Linux (WSL). Claude Code in the WSL distribution reads the credentials file from the Windows drive, so the distribution must mount that drive, as it does by default. Earlier versions can refuse to start these sessions.
* **Connection probe.** The in-app **Test connection** button completes the AWS sign-in if needed, then sends a short test request to a model from your **Models** list through the app's Claude Code runtime. Add at least one model first, because this credential type cannot discover models automatically. If the app has not yet finished downloading its Claude Code runtime, the test reports that it cannot run; wait a moment and try again. Named-profile mode behaves the same way.

## Troubleshoot

To check each key's value and whether the provider settings are valid, see [Verifying the deployment](/docs/third-party/claude-desktop/installation#verifying-the-deployment). To find out why the app doesn't enter 3P mode, see [Troubleshoot installation and setup](/docs/third-party/claude-desktop/installation-troubleshooting#the-app-shows-the-claude-ai-sign-in-screen). Application log locations are listed in [User identity and local data](/docs/third-party/claude-desktop/data-storage#where-data-lives).