# Deploy with a bootstrap server
Source: https://claude.com/docs/third-party/claude-desktop/bootstrap

Host an HTTPS endpoint that returns each user's configuration, for organizations without MDM or with role-based configuration too complex for per-group profiles

A **bootstrap server** is an HTTPS endpoint you host that authenticates each user against your identity provider and returns that user's configuration as JSON. Use it when your organization doesn't have MDM, or when configuration varies too widely for per-group profiles: per-user gateway credentials, per-team model allowlists, or per-user OpenTelemetry attribution. When one configuration or a few group-scoped profiles cover your fleet, [deploying with MDM](/docs/third-party/claude-desktop/mdm) is simpler; most MDMs support role-based distribution.

> [!WARNING]
>
> Your bootstrap server is fully trusted. Its response can set inference credentials, the egress allowlist, MCP servers, and every other key in the [published schema](#response-schema). Treat compromise of this endpoint as credential compromise: restrict who can deploy it, log every response, and harden it as you would any secrets-issuing service.

## Set up a bootstrap server

1. Choose how the app [authenticates to your server](#authentication), and follow the steps for that mode.
2. Host an HTTPS endpoint that [authenticates and authorizes each caller](#server-responsibilities). You can start from the [reference Node.js handler](#mapping-groups-to-profiles).
3. Return the caller's configuration as a [JSON response](#response). Include every key that you want applied, because a key that your server can set isn't inherited from MDM.
4. Put the [bootstrap keys](#mdm-configuration-keys), which point at your server, on each device in one of these ways:
   * **With MDM:** deploy a profile that sets `bootstrapUrl`, plus `bootstrapOidc` if you use a separate identity provider, or `bootstrapHeaders`/`bootstrapHeadersHelper` if you authenticate with request headers.
   * **Without MDM:** give each user a small JSON file containing those keys, which they load from **Developer → Configure Third-Party Inference… → Import configuration**. A user can change or remove imported keys, so this path alone doesn't keep a device on your server's configuration.
5. Open Claude Desktop on a test device, and sign in if the app asks you to. If your settings don't apply, see [Troubleshooting](#troubleshooting).

On a device whose MDM profile carries the bootstrap keys, a user who signs in to any organization that uses the [Enterprise Admin Console](/docs/third-party/claude-desktop/admin-console) can move the device to that organization's configuration. The app then stops contacting your server. To prevent that, restrict the device to Claude Desktop on 3P in the profile itself, as described under [Restrict a device to one deployment mode](/docs/third-party/claude-desktop/mdm#restrict-a-device-to-one-deployment-mode).

## How it works

When a bootstrap response is available, it **is** the effective configuration. The MDM profile supplies the trust anchor (`bootstrapUrl`, optional `bootstrapOidc` or `bootstrapHeaders`/`bootstrapHeadersHelper`, and the `bootstrapEnabled` opt-out), and Claude Desktop does not consult MDM for any key the bootstrap server is permitted to set. A bootstrap-settable key that your response **omits** is treated as unset, not inherited from MDM.
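
One way to picture this rule is a minimal model, not the app's actual code: device-only keys come from MDM, bootstrap-settable keys come from the response, and nothing crosses over. The function name, the two short key lists, and the host names are hypothetical; the real bootstrap-settable keys come from the published schema, and the device-only keys are labeled **MDM only** in the configuration reference.

```javascript
// Hypothetical subsets of the real key lists, for illustration only.
const DEVICE_ONLY = new Set(["bootstrapUrl", "bootstrapOidc", "bootstrapEnabled"]);
const BOOTSTRAP_SETTABLE = new Set([
  "inferenceProvider",
  "inferenceModels",
  "allowedEgressHosts",
]);

// Hypothetical model: each source contributes only the keys it owns.
function effectiveConfig(mdm, response) {
  const pick = (obj, keys) =>
    Object.entries(obj).filter(([key]) => keys.has(key));
  return Object.fromEntries([
    ...pick(mdm, DEVICE_ONLY),
    ...pick(response, BOOTSTRAP_SETTABLE),
  ]);
}

const effective = effectiveConfig(
  {
    bootstrapUrl: "https://bootstrap.example.corp/user/bootstrap",
    allowedEgressHosts: ["pypi.org"], // set in MDM, omitted by the response
  },
  { inferenceProvider: "gateway" },
);
console.log(effective);
```

In this model `allowedEgressHosts` ends up unset even though the MDM profile carries it, which is why the response needs to include every key you want applied.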

The app gets its configuration in this order:

1. Your managed configuration (MDM or imported) sets `bootstrapUrl`, plus `bootstrapOidc` if you use a separate identity provider, or `bootstrapHeaders`/`bootstrapHeadersHelper` if you authenticate with request headers.
2. At launch, the app authenticates via one of the [modes below](#authentication) and sends `GET <bootstrapUrl>` with the resulting `Authorization: Bearer <token>` or the request headers you configured.
3. Your server validates the token, **authorizes** the caller against your directory or entitlement source, and returns a JSON object whose keys are the same managed-configuration key names documented in the [configuration reference](/docs/third-party/claude-desktop/configuration).
4. The app validates each key against the [response schema](#response-schema), drops anything it doesn't recognize, and applies the result as the effective configuration.
5. The response is cached in memory (until your `expiresAt`, or 1 hour by default). The app also re-checks in the background every [`configRecheckIntervalMinutes`](/docs/third-party/claude-desktop/configuration#configrecheckintervalminutes) (10 minutes by default, 2 to 30 allowed) with a conditional request, so an unchanged configuration costs your server a `304` (see [Caching and `expiresAt`](#caching-and-expiresat)).

If the user has not yet signed in, or the fetch fails with no cached response from this session, the app starts in a degraded state with no inference provider configured and prompts the user to sign in, unless the device can use [its own inference connection](#devices-that-set-their-own-inference-connection). To plan for outages, see [Availability](#availability).

## Server responsibilities

The response can carry inference credentials, so an unauthenticated or under-authorized endpoint leaks those credentials to anyone who can reach the URL. Host the endpoint on your private network (VPC, corporate intranet, or behind your zero-trust access proxy) rather than the public internet; reachability from managed devices is sufficient.

**Authenticate.** Verify the bearer token's signature against your identity provider's JWKS, and check `iss`, `aud`, and `exp`. Reject anything else with `401`.

**Authorize.** Verifying the token proves *who* the caller is, not that they're entitled to a configuration. Check the caller's identity claim against your directory before returning a response:

| Identity provider | Stable per-user claim | Group/role claim |
| - | - | - |
| Microsoft Entra ID | `oid` (directory object ID) | `roles` (app roles) or `groups` |
| Okta | `uid` or `sub` | `groups` (via a custom claim rule) |
| Generic OIDC | `sub` | provider-specific |

Return `403` when the token is valid but the caller is not entitled. Do not authorize on `email` or `preferred_username` alone; those claims are mutable and may be absent for guest or external-identity users.
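
A minimal sketch of authorizing on the stable claim from the table, assuming the token's signature, `iss`, `aud`, and `exp` have already been verified. The `authorize` function, the provider labels, and the `entitledIds` set (standing in for your directory lookup) are hypothetical.

```javascript
// Stable per-user claims from the table, in order of preference.
// The provider labels are hypothetical.
const STABLE_CLAIMS = { entra: ["oid"], okta: ["uid", "sub"], oidc: ["sub"] };

// Hypothetical helper. `payload` is an already-verified token payload, and
// `entitledIds` stands in for a directory or entitlement lookup.
function authorize(provider, payload, entitledIds) {
  const id = STABLE_CLAIMS[provider]
    .map((claim) => payload[claim])
    .find((value) => typeof value === "string" && value !== "");
  // A missing stable claim is treated as not entitled; email is never a fallback.
  if (id === undefined || !entitledIds.has(id)) return { status: 403 };
  return { status: 200, id };
}

const entitledIds = new Set(["example-object-id"]);
console.log(authorize("entra", { oid: "example-object-id" }, entitledIds));
```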

**Key the response on the caller** when configuration needs to differ. A single default profile returned to every entitled user is valid; vary by user or group only where you need per-user credentials, model allowlists, or telemetry attribution.

### Mapping groups to profiles

The common pattern is one profile per directory group or app role. For Entra, define an app role on the registration (for example `cowork-power-user`), assign it to a group via **Enterprise applications → Users and groups**, and select the profile from the token's `roles` claim. For Okta, the equivalent is a `groups` claim on your custom authorization server; match on `payload.groups`. When you move a user between groups in your directory, the app picks up the change at the next refetch, with no profile re-push to devices; the new configuration takes effect when the user's app next launches.

The following reference Node.js handler shows token validation, role-based authorization, and profile selection:

```js theme={null}
import { createRemoteJWKSet, jwtVerify } from "jose";

const TENANT = process.env.ENTRA_TENANT;
const CLIENT_ID = process.env.CLIENT_ID;
// Signing keys for the tenant, used to verify each token's signature.
const JWKS = createRemoteJWKSet(
  new URL(`https://login.microsoftonline.com/${TENANT}/discovery/v2.0/keys`),
);

// Keys shared by every profile.
const BASE = {
  inferenceProvider: "gateway",
  inferenceGatewayBaseUrl: "https://YOUR_GATEWAY_HOST",
  inferenceGatewayAuthScheme: "bearer",
};
const PROFILES = {
  default: { ...BASE, inferenceModels: ["claude-sonnet-5"] },
  power: {
    ...BASE,
    inferenceModels: ["claude-opus-5", "claude-sonnet-5"],
    allowedEgressHosts: ["pypi.org", "registry.npmjs.org"],
  },
};
// App roles that are entitled to any configuration at all.
const ENTITLED_ROLES = new Set(["cowork-user", "cowork-power-user"]);

// Express-style handler (uses res.set, res.status, and res.json).
export async function handleBootstrap(req, res) {
  // Keep shared caches from storing per-user credentials.
  res.set("Cache-Control", "no-store");

  // Authenticate: check signature, iss, aud, and exp. A missing token fails here too.
  const token = (req.headers.authorization ?? "").replace(/^Bearer /, "");
  let payload;
  try {
    ({ payload } = await jwtVerify(token, JWKS, {
      issuer: `https://login.microsoftonline.com/${TENANT}/v2.0`,
      audience: CLIENT_ID,
      algorithms: ["RS256"],
    }));
  } catch {
    return res.status(401).json({ error: "invalid_token" });
  }

  // Authorize: the token is valid, but the caller also needs an entitled role.
  const roles = payload.roles ?? [];
  if (!roles.some((r) => ENTITLED_ROLES.has(r))) {
    return res.status(403).json({ error: "not_entitled" });
  }

  // Select the profile and expire it one hour from now (epoch milliseconds).
  const profile = roles.includes("cowork-power-user")
    ? PROFILES.power
    : PROFILES.default;
  return res
    .status(200)
    .json({ ...profile, expiresAt: Date.now() + 3600_000 });
}
```

Set `Cache-Control: no-store` on the response. Without it, a reverse proxy or CDN between the app and your endpoint may cache one user's credentials and serve them to the next user.
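
The handler above selects on Entra's `roles` claim. For Okta, the selection step might look like this sketch, assuming the `groups` claim arrives as an array of group names. The group names and `selectProfile` are hypothetical, and the issuer, audience, and JWKS URL would also need Okta's values.

```javascript
// Hypothetical group names, ordered so that the most specific group wins.
const GROUP_TO_PROFILE = [
  ["claude-power-users", "power"],
  ["claude-users", "default"],
];

// Returns a profile name, or null when the caller should get a 403.
// Assumption: payload.groups is an array of group names.
function selectProfile(payload) {
  const groups = Array.isArray(payload.groups) ? payload.groups : [];
  const match = GROUP_TO_PROFILE.find(([group]) => groups.includes(group));
  return match ? match[1] : null;
}

console.log(selectProfile({ groups: ["claude-users", "claude-power-users"] })); // power
```

An ordered list keeps the outcome deterministic for a user who belongs to more than one group.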

## Authentication

To get its configuration, the app sends either the signed-in user's bearer token or request headers that you configure. If you configure no headers and the user needs to sign in, the app first sends a request with no bearer token. Answer that request with `401`.

Choose a mode by setting its keys alongside `bootstrapUrl`:

| Mode | When to use it | MDM keys |
| - | - | - |
| **Separate identity provider (PKCE)** | Users sign in through your existing OIDC provider (Microsoft Entra ID, Okta, Ping, or another provider that doesn't require a client secret). The app runs an OAuth authorization-code grant with PKCE in the system browser. | `bootstrapUrl` and `bootstrapOidc` |
| **Bootstrap server as authorization server (device code)** | Your bootstrap server (or the gateway it fronts) implements RFC 8414 discovery and the RFC 8628 device-code grant. One sign-in covers both the configuration fetch and inference when they share an origin. | `bootstrapUrl` only |
| **Request headers (no per-user sign-in)** | The endpoint authenticates the device or a service account rather than the user: a static `Authorization: Basic …` or API-key header, or a short-lived token that a script on the device fetches from your secrets manager. No browser step; the response cannot vary by signed-in user unless your headers identify one. | `bootstrapUrl` plus `bootstrapHeaders`, `bootstrapHeadersHelper`, or both |

### Separate identity provider (PKCE)

**1. Register a public client in your identity provider**

Register a native or public application with a loopback redirect URI and no client secret. The registration is identical to the one used for [gateway single sign-on](/docs/third-party/claude-desktop/gateway-sso#set-up-single-sign-on); if you already have that, reuse it. See the [provider notes](#provider-notes) below for redirect-URI specifics.

For Microsoft Entra ID, also set an **Application ID URI** on the registration (App registration → **Expose an API** → **Set**; accept the default `api://CLIENT_ID`). The `CLIENT_ID/.default` scope in the next step does not resolve without it.

**2. Choose the scope your server will validate**

The app sends the OAuth **access token** as the bearer. Your server validates that token's `aud`, so the scope you request must produce a token whose audience your server accepts. This is provider-specific:

| Provider | Scope to request | Resulting `aud` |
| - | - | - |
| Microsoft Entra ID | `openid offline_access CLIENT_ID/.default` | your client ID |
| Okta (custom authorization server) | `openid offline_access YOUR_API_SCOPE` | your authorization server's audience |
| Generic OIDC | `openid offline_access` plus your API's resource scope | provider-specific |

Include `offline_access` so the app receives a refresh token and can renew silently between launches.

> [!WARNING]
>
> For Entra, use the bare-GUID form `CLIENT_ID/.default`, **not** `api://CLIENT_ID/.default`. The `api://` form works on the initial authorization request but fails on the refresh grant with `AADSTS90009` when the client and resource are the same application.

**3. Validate the token in your server**

See [Server responsibilities](#server-responsibilities). What the token's `iss` and `aud` look like depends on your provider:

| Provider | `iss` to expect | `aud` to expect | JWKS URL |
| - | - | - | - |
| Microsoft Entra ID (token version `2`) | `https://login.microsoftonline.com/TENANT/v2.0` | your client ID | `https://login.microsoftonline.com/TENANT/discovery/v2.0/keys` |
| Okta (custom authorization server) | `https://YOUR_DOMAIN.okta.com/oauth2/AUTH_SERVER_ID` | the audience configured on that authorization server | `<issuer>/v1/keys` |

**Entra token version.** A new Entra app registration emits v1-format access tokens by default, with `iss` = `https://sts.windows.net/TENANT/` and `aud` = `api://CLIENT_ID`. Set the accepted-token-version field in the registration's **Manifest** to `2` so tokens match the table above. The portal shows this field as either `accessTokenAcceptedVersion` or `api.requestedAccessTokenVersion` depending on the manifest view; set whichever you see. If you cannot change it, your server must accept both the v1 and v2 forms.
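
If you have to accept both forms, one option is to pass both values to `jwtVerify`, whose `issuer` and `audience` options in `jose` each take a string or an array. This sketch builds that options object; `entraVerifyOptions` is a hypothetical name, and it assumes the JWKS URL in the table verifies both token versions, which is worth confirming against a real token from your tenant.

```javascript
// Hypothetical helper: options for jwtVerify(token, JWKS, options).
// Assumption: the same JWKS verifies both v1 and v2 tokens.
function entraVerifyOptions(tenant, clientId) {
  return {
    issuer: [
      `https://login.microsoftonline.com/${tenant}/v2.0`, // v2
      `https://sts.windows.net/${tenant}/`, // v1 (note the trailing slash)
    ],
    audience: [clientId, `api://${clientId}`], // v2 form, then v1 form
    algorithms: ["RS256"],
  };
}

console.log(entraVerifyOptions("TENANT", "CLIENT_ID"));
```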

**Group and role claims.** Entra does not emit `groups` or `roles` in access tokens by default. Enable the groups claim under App registration → **Token configuration**, or define **App roles** and assign users via **Enterprise applications**. The `oid` claim is always present. For Okta, create a custom authorization server with an audience that your bootstrap server validates, and add a `groups` claim with a group filter to that authorization server.

**4. Configure and export from Claude Desktop**

Install Claude Desktop on an admin workstation (see [Installation](/docs/third-party/claude-desktop/installation)). [Open the configuration window](/docs/third-party/claude-desktop/in-app-configuration#open-the-configuration-window). In the **Source** section, fill in the **Bootstrap config URL** card:

| Field | Value |
| - | - |
| Bootstrap config URL | `https://YOUR_BOOTSTRAP_HOST/user/bootstrap` |
| Bootstrap OIDC parameters → Client ID | `YOUR_CLIENT_ID` |
| Bootstrap OIDC parameters → Issuer URL | `https://login.microsoftonline.com/YOUR_TENANT_ID/v2.0` |
| Bootstrap OIDC parameters → Scopes | `openid offline_access YOUR_CLIENT_ID/.default` |
| Bootstrap OIDC parameters → Redirect port | leave empty for Entra; set for Okta |

Click **Sign in** to test against your typed values. Once authenticated, the card shows the keys your server supplied. Click **Export** and choose the format your MDM expects, such as `.mobileconfig` or `.reg`. An ADMX template holds no values, so with ADMX you enter them in your management console. See [Deploy the configuration](/docs/third-party/claude-desktop/mdm#4-deploy-the-configuration) for per-platform instructions.

#### Provider notes

| Provider | Redirect URI to register | Redirect port field |
| - | - | - |
| Microsoft Entra ID | `http://127.0.0.1/callback` under **Mobile and desktop applications** | Leave empty (any local port allowed) |
| Okta | `http://127.0.0.1:53180/callback` (any fixed port) on a **Native** application | Set to the registered port |
| Other OIDC | `http://127.0.0.1/callback` | Set only if exact-port match is enforced |

Register the redirect URI with `127.0.0.1` rather than `localhost`, because the app sends `http://127.0.0.1:<port>/callback` by default. If your identity provider accepts only `localhost` in a registered redirect URI, set the `redirectHost` field of [`bootstrapOidc`](/docs/third-party/claude-desktop/configuration#bootstrapoidc) to `localhost` and register `http://localhost/callback` instead, or `http://localhost:<port>/callback` when you set a redirect port.

Authentication for inference is independent of bootstrap and depends on what your response provisions; see the relevant provider page ([gateway SSO](/docs/third-party/claude-desktop/gateway-sso), [Google Cloud's Agent Platform](/docs/third-party/claude-desktop/vertex), [Amazon Bedrock](/docs/third-party/claude-desktop/bedrock), [Microsoft Foundry](/docs/third-party/claude-desktop/foundry), [Claude Platform on AWS](/docs/third-party/claude-desktop/claude-platform-on-aws), [Claude Models on Google Cloud (Anthropic managed)](/docs/third-party/claude-desktop/google-cloud-anthropic-managed)).

### Bootstrap server as authorization server (device code)

Set only `bootstrapUrl` in MDM. The app discovers your authorization endpoints via RFC 8414 and runs an RFC 8628 device-code grant. The bearer is reused for inference when `inferenceGatewayBaseUrl` shares the `bootstrapUrl` origin and `inferenceCredentialKind` is `interactive`, so the user signs in once for the configuration fetch and for inference.

**1. Publish RFC 8414 discovery metadata**

Serve a metadata document under the `bootstrapUrl` path. If `bootstrapUrl` ends in `/bootstrap` or `/user/bootstrap`, that suffix is stripped to form the issuer base.

```text theme={null}
GET https://YOUR_BOOTSTRAP_HOST/.well-known/oauth-authorization-server
```

```json theme={null}
{
  "issuer": "https://YOUR_BOOTSTRAP_HOST",
  "token_endpoint": "https://YOUR_BOOTSTRAP_HOST/oauth/token",
  "device_authorization_endpoint": "https://YOUR_BOOTSTRAP_HOST/oauth/device"
}
```

Every endpoint URL must share the `bootstrapUrl` origin. Metadata that points off-origin is rejected.
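
A small pre-deployment check can catch both rules, sketched here with hypothetical helpers rather than the app's own logic. It assumes the endpoint URLs are the metadata fields whose names end in `_endpoint`.

```javascript
// Hypothetical helper: strip a trailing /bootstrap or /user/bootstrap.
function issuerBase(bootstrapUrl) {
  const url = new URL(bootstrapUrl);
  const path = url.pathname.replace(/\/(user\/)?bootstrap$/, "");
  return url.origin + path.replace(/\/$/, "");
}

// Hypothetical helper: names of endpoint fields that point off-origin.
// Assumption: endpoint URLs are the fields ending in "_endpoint".
function offOriginEndpoints(metadata, bootstrapUrl) {
  const origin = new URL(bootstrapUrl).origin;
  return Object.keys(metadata).filter(
    (key) =>
      key.endsWith("_endpoint") && new URL(metadata[key]).origin !== origin,
  );
}

const bootstrapUrl = "https://bootstrap.example.corp/user/bootstrap";
console.log(issuerBase(bootstrapUrl)); // https://bootstrap.example.corp
console.log(
  offOriginEndpoints(
    {
      token_endpoint: "https://idp.example.corp/oauth/token",
      device_authorization_endpoint: "https://bootstrap.example.corp/oauth/device",
    },
    bootstrapUrl,
  ),
);
```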

**2. Implement the device-code grant**

A `POST` to `device_authorization_endpoint` returns:

```json theme={null}
{
  "device_code": "EXAMPLE-DEVICE-CODE-OPAQUE-TO-CLIENT",
  "user_code": "ABCD-EFGH",
  "verification_uri": "https://YOUR_BOOTSTRAP_HOST/activate",
  "verification_uri_complete": "https://YOUR_BOOTSTRAP_HOST/activate?user_code=ABCD-EFGH",
  "interval": 5,
  "expires_in": 600
}
```

`verification_uri` and `verification_uri_complete` must share the `bootstrapUrl` origin; federate behind your own pages rather than returning an upstream provider's URL directly. The app opens the verification URL in the user's browser and shows the user code.

The app polls `token_endpoint` with `grant_type=urn:ietf:params:oauth:grant-type:device_code` and the `device_code`. Return `{"error":"authorization_pending"}` until the user approves, then:

```json theme={null}
{ "access_token": "eyJhbGciOiJSUzI1NiIs...", "expires_in": 3600 }
```

The app limits the polling interval to between 1 and 30 seconds, and the grant times out after 5 minutes. The app limits the token lifetime you return to between 5 minutes and 30 days.
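
Expressed in seconds, and assuming out-of-range values are clamped to the nearest bound, those limits work out as in this sketch. The function names are hypothetical.

```javascript
// Assumption: values outside a range are moved to the nearest bound.
const clamp = (value, min, max) => Math.min(Math.max(value, min), max);

// Hypothetical helpers; inputs and outputs are in seconds.
const effectiveInterval = (interval) => clamp(interval, 1, 30);
const effectiveLifetime = (expiresIn) =>
  clamp(expiresIn, 5 * 60, 30 * 24 * 60 * 60);

console.log(effectiveInterval(60)); // 30
console.log(effectiveLifetime(60)); // 300
console.log(effectiveLifetime(3600)); // 3600
```

Returning an `expires_in` inside the range keeps the app's view of the token lifetime the same as your server's.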

When `inferenceGatewayBaseUrl` shares the `bootstrapUrl` origin and the same sign-in therefore also serves inference, you may also return a `refresh_token` (optionally with `refresh_token_expires_in` in seconds). As the access token nears expiry during use, Claude Desktop renews it with an RFC 6749 `grant_type=refresh_token` POST to your `token_endpoint` rather than interrupting the user. The configuration fetch at launch still asks the user to sign in if the access token itself has already expired. Answer `400` with `{"error":"invalid_grant"}` to revoke the refresh token and require a fresh sign-in.
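
The branching in `token_endpoint` can be sketched as a function from the parsed form parameters to a status and body. The in-memory maps, `handleToken`, and the `mint` callback that creates tokens are hypothetical stand-ins; the `400` status and the extra error codes (`expired_token`, `access_denied`, `unsupported_grant_type`) come from RFC 8628 and RFC 6749.

```javascript
const DEVICE_GRANT = "urn:ietf:params:oauth:grant-type:device_code";

// Hypothetical stores; a real server needs storage shared across replicas.
const deviceCodes = new Map(); // device_code -> { status, user, expiresAt }
const refreshTokens = new Map(); // refresh_token -> user

// `mint(kind, user)` is a hypothetical callback that returns a new token string.
function handleToken(params, mint, now = Date.now()) {
  const fail = (error) => ({ status: 400, body: { error } });
  const access = (user) => ({
    access_token: mint("access", user),
    expires_in: 3600,
  });

  if (params.grant_type === DEVICE_GRANT) {
    const entry = deviceCodes.get(params.device_code);
    if (!entry) return fail("invalid_grant");
    if (now >= entry.expiresAt) return fail("expired_token");
    if (entry.status === "pending") return fail("authorization_pending");
    deviceCodes.delete(params.device_code); // redeem each code only once
    if (entry.status !== "approved") return fail("access_denied");
    const refresh = mint("refresh", entry.user);
    refreshTokens.set(refresh, entry.user);
    return {
      status: 200,
      body: { ...access(entry.user), refresh_token: refresh },
    };
  }

  if (params.grant_type === "refresh_token") {
    const user = refreshTokens.get(params.refresh_token);
    // An unknown or revoked refresh token forces a fresh sign-in.
    if (user === undefined) return fail("invalid_grant");
    return { status: 200, body: access(user) };
  }

  return fail("unsupported_grant_type");
}
```

In this sketch, your activation page changes an entry's `status` to `approved` or `denied`, and deleting an entry from `refreshTokens` revokes it.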

**3. Serve the configuration endpoint**

On `GET <bootstrapUrl>` with a valid bearer, look up the user from the token claims and return their configuration (see [the HTTP contract](#the-http-contract)).

### Request headers (no per-user sign-in)

Use this mode instead of embedding `user:password@` in `bootstrapUrl`, which the app refuses.

Set one or both of these keys, described under [MDM configuration keys](#mdm-configuration-keys):

* `bootstrapHeaders`: a JSON object of headers to send on every bootstrap fetch
* `bootstrapHeadersHelper`: the absolute path of an executable that prints such an object on stdout

When either key is set and `bootstrapOidc` is not, the app treats the headers as sufficient authentication and fetches the configuration without prompting the user to sign in.
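
A helper only has to print one JSON object of headers on stdout. This is a minimal sketch: `fetchToken` is a hypothetical placeholder for the call to your secrets manager, and reporting failure through stderr and a nonzero exit code is an assumption about what a well-behaved helper does, not documented app behavior.

```javascript
// Hypothetical placeholder: replace with a call to your secrets manager.
async function fetchToken() {
  return "REPLACE_WITH_SHORT_LIVED_TOKEN";
}

// Serialize the headers as a single JSON object.
function formatHeaders(token) {
  if (!token) throw new Error("no token available");
  return JSON.stringify({ Authorization: `Bearer ${token}` });
}

fetchToken()
  .then((token) => process.stdout.write(formatHeaders(token) + "\n"))
  .catch((err) => {
    // Assumption: errors go to stderr so that stdout carries only the JSON object.
    console.error(err.message);
    process.exitCode = 1;
  });
```

On macOS or Linux, a script like this also needs a `#!/usr/bin/env node` first line and execute permission before `bootstrapHeadersHelper` can point at it.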

If your server answers `401` or `403`, the app discards the cached helper output so the next fetch (the next background check, or a relaunch) re-runs the helper.

* **`401` or `403` at launch**: the app also shows a sign-in prompt. That sign-in succeeds only if your server implements the [device-code grant](#bootstrap-server-as-authorization-server-device-code), so a headers-only server should return `401`/`403` only for a genuinely unusable credential.
* **`401` or `403` on a background check**: the app keeps the running configuration and retries at the next check without prompting.

A signed-in user's bearer token replaces any `Authorization` header you configured. The app reads `bootstrapHeaders` and `bootstrapHeadersHelper` from device management or the local configuration file only, never from the bootstrap response, and header values are masked in the diagnostic report. [Origin pinning](#origin-pinning) applies in this mode exactly as in device-code mode.

## The HTTP contract

### Request

```http theme={null}
GET /user/bootstrap HTTP/1.1
Host: YOUR_BOOTSTRAP_HOST
Authorization: Bearer eyJhbGciOiJSUzI1NiIs...
If-None-Match: "abc123"
```

In request-headers mode the `Authorization` line is whatever your configured headers supply.

The path is whatever you set in `bootstrapUrl`; there is no required path. Redirects are **not** followed: a `3xx` is treated as an error so a same-origin open redirect cannot exfiltrate the bearer. The request times out after 30 seconds.

### Response

Return `200 OK` with `Content-Type: application/json` and a JSON object whose keys are a subset of the [published response schema](#response-schema). Keys use the exact managed-configuration key names. For a device running a Claude Desktop version earlier than 19.28495.0, return the [earlier name](/docs/third-party/claude-desktop/configuration#earlier-names-of-six-keys) of any key that has one. The app ignores keys that it doesn't recognize. An [invalid value](#invalid-values-in-a-response) can turn a restriction on.

```json theme={null}
{
  "inferenceProvider": "gateway",
  "inferenceGatewayBaseUrl": "https://llm-gateway.example.corp",
  "inferenceCredentialKind": "interactive",
  "inferenceModels": ["claude-opus-5", "claude-sonnet-5"],
  "managedMcpServers": [{ "name": "internal-tools", "url": "https://mcp.example.corp/sse", "transport": "sse" }],
  "allowedEgressHosts": ["*.example.corp", "pypi.org"],
  "otlpResourceAttributes": { "user.email": "alice@example.corp", "team": "trading" },
  "expiresAt": 1778700000
}
```

| Status | App behavior |
| - | - |
| `200` | Parse and apply. |
| `304` | Re-serve the cached response (the app sends `If-None-Match` when it has one). |
| `401`, `403` | Discard the cached token and prompt the user to sign in again. A `401` on a background refresh keeps the running configuration. When the same sign-in also serves inference, the app treats that `401` as an ended session and asks the user to sign in again; otherwise it retries at the next check without prompting. |
| Other non-2xx, or `3xx` | Fetch error. Falls back to the last good response from this session if one exists; otherwise the app stays in the degraded sign-in state. |
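
To answer background checks with `304`, the server needs an `ETag` that stays the same while the configuration does. One possible approach, sketched here, derives it from a revision number that you bump on every change. The `PROFILES` table and `respond` are hypothetical, and the sketch assumes the app echoes the `ETag` back verbatim as a single `If-None-Match` value.

```javascript
// Hypothetical profile store; bump `revision` whenever `config` changes.
const PROFILES = {
  default: { revision: 7, config: { inferenceProvider: "gateway" } },
};

// Call this only after the caller is authenticated and authorized.
function respond(profileName, ifNoneMatch) {
  const { revision, config } = PROFILES[profileName];
  const etag = `"${profileName}-${revision}"`;
  const headers = { ETag: etag, "Cache-Control": "no-store" };
  // Assumption: If-None-Match holds exactly the ETag sent earlier.
  if (ifNoneMatch === etag) return { status: 304, headers };
  return {
    status: 200,
    headers: { ...headers, "Content-Type": "application/json" },
    body: JSON.stringify(config),
  };
}

const first = respond("default", undefined);
console.log(first.status); // 200
console.log(respond("default", first.headers.ETag).status); // 304
```

An `ETag` hashed from the whole body never matches if the body carries an `expiresAt` computed from the current time, because the body then differs on every request.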

> [!WARNING]
>
> A `200` that is not a JSON object (an empty body, an HTML page from a captive portal or load balancer, or a JSON array) is a parse error. Make sure intermediate proxies do not rewrite the response.

### Response schema

The full set of bootstrap-settable keys is published as a machine-readable JSON Schema, generated from the same source as the [configuration reference](/docs/third-party/claude-desktop/configuration) and updated with each release:

* [`/third-party/claude-desktop/schemas/bootstrap-config-v2.schema.json`](/docs/third-party/claude-desktop/schemas/bootstrap-config-v2.schema.json) (recommended): nested response format with a discriminated `inference` object.
* [`/third-party/claude-desktop/schemas/bootstrap-config-v1.schema.json`](/docs/third-party/claude-desktop/schemas/bootstrap-config-v1.schema.json): flat format, with the managed-configuration key names at the top level as in the example above and in the [configuration reference](/docs/third-party/claude-desktop/configuration). The app accepts either format. This schema lists `coworkEgressAllowedHosts`, `coworkSessionRetentionDays`, `coworkVmDiskSizeGB`, and `coworkVmIpv6Enabled`, which are [earlier names](/docs/third-party/claude-desktop/configuration#earlier-names-of-six-keys). Claude Desktop 19.28495.0 or later accepts the newer names of these four keys too. The other two renamed keys, for endpoint detection and response (EDR), aren't in the bootstrap schemas.

Reference the schema with `"$schema"` in your response template, or with `# yaml-language-server: $schema=…` in YAML, for autocomplete and validation.

Each configuration key in both schemas carries an `x-availableInVersion` annotation naming the first Claude Desktop release that reads it. The app sends its version as `Claude/<version>` in the `User-Agent` header of the bootstrap request, so a server can vary its response by client version if it needs to.
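
As a sketch of varying the response by version, a server could send earlier key names to clients before 19.28495.0. The helper names are hypothetical, the three-part numeric version format is assumed from the versions on this page, and the pairing of `allowedEgressHosts` with `coworkEgressAllowedHosts` is an assumption to check against the configuration reference.

```javascript
// Assumption: newer name -> earlier name. Verify in the configuration reference.
const EARLIER_NAMES = { allowedEgressHosts: "coworkEgressAllowedHosts" };
const RENAMED_IN = [19, 28495, 0];

// Assumption: the version has three numeric parts. Returns null if not found.
function clientVersion(userAgent) {
  const match = /Claude\/(\d+)\.(\d+)\.(\d+)/.exec(userAgent ?? "");
  return match ? match.slice(1).map(Number) : null;
}

// True when version a sorts before version b, compared part by part.
function isBefore(a, b) {
  const i = a.findIndex((part, k) => part !== b[k]);
  return i !== -1 && a[i] < b[i];
}

// Older or unidentified clients get the earlier names.
function adaptKeys(profile, userAgent) {
  const version = clientVersion(userAgent);
  if (version && !isBefore(version, RENAMED_IN)) return profile;
  return Object.fromEntries(
    Object.entries(profile).map(([k, v]) => [EARLIER_NAMES[k] ?? k, v]),
  );
}

console.log(adaptKeys({ allowedEgressHosts: ["pypi.org"] }, "Claude/3.6556.1"));
```

Any caller can set `User-Agent`, so it suits compatibility choices like this one but not authorization.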

> [!NOTE]
>
> Organization plugins and skills can be delivered over the network by returning `allowedPluginMarketplaces` in the bootstrap response (see [Plugin marketplaces](/docs/third-party/claude-desktop/plugin-marketplaces)), or through the filesystem `org-plugins/` directory described in [Deploy plugins from a directory](/docs/third-party/claude-desktop/organization-plugins).

A small set of keys, labeled **MDM only** in the [configuration reference](/docs/third-party/claude-desktop/configuration), are read from the device only. The app ignores them in your server's response. They include these keys:

* `bootstrapUrl`, `bootstrapOidc`, `bootstrapHeaders`, `bootstrapHeadersHelper`, `bootstrapEnabled`, and `trustBootstrapDelivery`: these keys tell the app which bootstrap server to use, how to sign in to it, and whether to trust it, so the server can't change them.
* `egressProxyUrl` and `egressProxyPacUrl`: the app may need the [network proxy](/docs/third-party/claude-desktop/network-proxy#pin-a-proxy-from-managed-configuration) to reach your endpoint in the first place, so these keys are read from device management or the local configuration file only.
* [`deploymentMode`](/docs/third-party/claude-desktop/mdm#restrict-a-device-to-one-deployment-mode): the app reads it from the device only.
* [`disableWslSessions`](/docs/third-party/claude-desktop/configuration#disablewslsessions): the app reads it from an MDM profile only.

The app also ignores loopback hosts (`127.0.0.1`, `localhost`, `[::1]`) in any URL-valued key of a response, regardless of scheme.

`managedMcpServers` entries are not restricted by transport: remote (`http`/`sse`) servers, local `stdio` commands, and the built-in `microsoft365` and `websearch` connectors can all be delivered in the bootstrap response. Because a `stdio` entry names a command that runs on the device, a bootstrap response can start local processes. Entries whose server URL or OAuth authorization-server URL is loopback or non-HTTPS are still dropped, and the desktop log (see [Troubleshooting](#troubleshooting)) records which keys were dropped and why.
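
You could catch such entries before shipping a profile with a check like this sketch. `droppedServers` and the sample entries are hypothetical. It looks only at the `url` field shown in the response example, assumes `stdio` entries have no `url`, and doesn't inspect the OAuth authorization-server URL.

```javascript
const LOOPBACK_HOSTS = new Set(["127.0.0.1", "localhost", "[::1]"]);

// Hypothetical lint: names of entries with a loopback or non-HTTPS url.
function droppedServers(servers) {
  return servers
    .filter((server) => {
      // Assumption: stdio entries carry no url, so this check skips them.
      if (server.url === undefined) return false;
      const url = new URL(server.url);
      return url.protocol !== "https:" || LOOPBACK_HOSTS.has(url.hostname);
    })
    .map((server) => server.name);
}

console.log(
  droppedServers([
    { name: "internal-tools", url: "https://mcp.example.corp/sse" },
    { name: "local-dev", url: "https://localhost:8443/sse" },
  ]),
);
```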

### Invalid values in a response

When a key's value is invalid, such as a value of the wrong type, the app can apply a restrictive value in its place. For example, an invalid `isLocalDevMcpEnabled` counts as `false`. A `null` or an empty string counts as unset, not as invalid. To see what the app does with a key's invalid value, find the key's `x-whenUnreadable` annotation in the [response schema](#response-schema):

* **`{"applies": <value>}`**: the app applies that value
* **`{"unusable": true}`**: the app treats the key as set but unusable. For example, an invalid `managedMcpServers` list keeps the tools of plugins' servers blocked.
* **No annotation**: the app treats the key as unset
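
These rules can be modeled as a short decision function. This is an illustration rather than the app's code: `resolveKey`, the `isValid` callback (standing in for schema validation), and the `state` labels are hypothetical.

```javascript
// Hypothetical model. `annotation` is the key's x-whenUnreadable value, if any.
function resolveKey(value, isValid, annotation) {
  // null and the empty string count as unset, not as invalid.
  if (value === undefined || value === null || value === "") {
    return { state: "unset" };
  }
  if (isValid(value)) return { state: "set", value };
  // The value is invalid, so the annotation decides the outcome.
  if (annotation && "applies" in annotation) {
    return { state: "set", value: annotation.applies };
  }
  return { state: annotation?.unusable ? "unusable" : "unset" };
}

const isBoolean = (value) => typeof value === "boolean";
// An invalid isLocalDevMcpEnabled, such as a value of the wrong type, counts as false.
console.log(resolveKey(["on"], isBoolean, { applies: false }));
```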

### Keys that require user consent

Some bootstrap-deliverable values point at local commands and credential files, change where a user signs in, or change where requests are sent. Examples are `inferenceCredentialHelper` and its related keys, `inferenceVertexCredentialsFile`, the AWS profile keys, the inference base URL keys, and connector or marketplace entries that name a local command or helper. The app applies these values only after the user approves them.

When a response delivers such a value for the first time, the app applies none of that response until the user approves it. The app opens an **Apply settings from your organization?** dialog that lists each pending value, and nothing in that response takes effect while the dialog waits. Clicking **Allow** records the approval and applies the whole response. Clicking **Quit**, pressing Esc, or closing the dialog quits the app, and it asks again the next time it opens.

Approval is per delivered value. If the server later changes an approved value, the dialog appears again. For a `managedMcpServers` or `allowedPluginMarketplaces` entry, one approval covers the entry's executable-related fields as a unit.

The desktop log (see [Troubleshooting](#troubleshooting)) names the keys awaiting consent and records the user's decision.

Whether the dialog appears depends on how `bootstrapUrl` reached the device:

* Deployed through machine-scoped device management (`HKLM` policy on Windows, a configuration profile on macOS, `/etc/claude-desktop` on Linux): delivered values are trusted without prompting, because the admin already made a device-level decision.
* Read from a local configuration file, or from user-scope registry policy: the dialog is shown by default.

The [`trustBootstrapDelivery`](/docs/third-party/claude-desktop/configuration#trustbootstrapdelivery) key overrides the default in either direction. The key is accepted from device management or the local configuration file only, never from the bootstrap response itself. When the rest of your configuration is a local file, set the key in that same file next to `bootstrapUrl`. Delivering only this key through device management makes the whole installation managed, and the app then ignores the local file entirely, including its `bootstrapUrl`.
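
Put together, the default and the override reduce to roughly this sketch. It assumes `trustBootstrapDelivery` is a boolean, and the function name and source labels are hypothetical.

```javascript
// Hypothetical source labels: "machine-mdm", "local-file", "user-registry".
// Assumption: trustBootstrapDelivery is true, false, or undefined (not set).
function asksForConsent(urlSource, trustBootstrapDelivery) {
  // An explicit value overrides the default in either direction.
  if (trustBootstrapDelivery !== undefined) return !trustBootstrapDelivery;
  // Only machine-scoped device management is trusted by default.
  return urlSource !== "machine-mdm";
}

console.log(asksForConsent("local-file", undefined)); // true
console.log(asksForConsent("machine-mdm", false)); // true
```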

In Claude Desktop 20.10192.0 or later, the [in-app configuration window](/docs/third-party/claude-desktop/in-app-configuration) shows the key as a **Trust bootstrap-delivered settings** menu with **Not set**, **Trust**, and **Ask each user**. Before Claude Desktop 20.10192.0, a profile that you export from the window leaves the key out when you turn the setting off. If you want the app to ask each user on devices where device management sets `bootstrapUrl`, select **Ask each user** and export the profile again.

The app asks for consent only for values that a bootstrap response delivers. The same keys delivered through device management apply without prompting. Versions that predate a key's availability ignore that key in a bootstrap response (the [configuration changelog](/docs/third-party/claude-desktop/configuration-changelog) records when each key became available), so a response can safely carry keys ahead of a fleet upgrade.

### Caching and `expiresAt`

| Field | Type | Description |
| - | - | - |
| `$schemaVersion` | `integer` | Wire-format marker: `2` for the nested format (bootstrap-config-v2, what the app's own JSON export writes), `1` for the flat format (bootstrap-config-v1). Optional: the client infers the format from the document shape; set it to state the format explicitly. |
| `expiresAt` | `number` | Unix epoch (seconds or milliseconds) after which the client should re-fetch this document. Optional; when absent the client uses its default refresh interval. |

**`$schemaVersion` details.** If you leave it out, the client infers the version from the document shape: 2 if any cluster key is present, otherwise 1.

**`expiresAt` details.** If you leave it out, the app caches the response for 1 hour. A number ≥ 10¹² is read as Unix epoch **milliseconds**, and a smaller number as **seconds**.

A failed re-fetch keeps the last good response from the current session and retries. The app only enters the degraded state when there has never been a usable response this session.
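
The unit rule for `expiresAt` can be sketched as follows; `expiryMs` is a hypothetical name.

```javascript
// Hypothetical helper: normalize expiresAt to epoch milliseconds.
function expiryMs(expiresAt) {
  // Values at or above 10^12 are already milliseconds; smaller ones are seconds.
  return expiresAt >= 1e12 ? expiresAt : expiresAt * 1000;
}

console.log(expiryMs(1778700000)); // 1778700000000
console.log(expiryMs(1778700000000)); // 1778700000000
```

The value is an absolute time, so a duration such as `3600` would be read as a moment in January 1970.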

### Origin pinning

When no `bootstrapOidc` is set (device-code or request-headers mode), `inferenceGatewayBaseUrl`, `inferenceVertexBaseUrl`, `inferenceBedrockBaseUrl`, and `inferenceFoundryBaseUrl` must share the `bootstrapUrl` origin, or the app ignores the key. Origin pinning covers only these keys. A response can still choose the inference provider, the account that receives requests, and MCP servers on other hosts, so [protect your bootstrap server](#server-responsibilities) in every mode.

When you supply `bootstrapOidc`, your bootstrap server and gateway are independent hosts you control, so origin pinning is disabled and the response can name any HTTPS host. In this mode the bootstrap server's integrity is the only control on where inference traffic is sent.
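
A check like this minimal sketch could flag, before you send a response, the keys that origin pinning would drop. It assumes a flat-format response and compares URL origins (scheme, host, and port). The function name and the `example.com` hosts are hypothetical.

```javascript
// The four keys that origin pinning covers.
const PINNED_KEYS = [
  "inferenceGatewayBaseUrl",
  "inferenceVertexBaseUrl",
  "inferenceBedrockBaseUrl",
  "inferenceFoundryBaseUrl",
];

// Hypothetical helper: lists pinned keys whose origin differs from bootstrapUrl.
// Assumes a flat-format response with valid absolute URLs.
function keysDroppedByPinning(response, deviceConfig) {
  // Pinning is disabled when the device sets bootstrapOidc.
  if (deviceConfig.bootstrapOidc) return [];
  const bootstrapOrigin = new URL(deviceConfig.bootstrapUrl).origin;
  return PINNED_KEYS.filter(
    (key) => key in response && new URL(response[key]).origin !== bootstrapOrigin,
  );
}

// Hypothetical hosts: the gateway is on a different subdomain, so it is flagged.
console.log(
  keysDroppedByPinning(
    { inferenceGatewayBaseUrl: "https://gateway.example.com" },
    { bootstrapUrl: "https://config.example.com/bootstrap" },
  ),
);
```

A different subdomain or port is a different origin, while a different path on the same host is not.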

## Availability

Run the endpoint across multiple replicas or regions behind a load balancer. Do not rely on response caching for availability, because responses are per-user and carry credentials. If your configuration data lives in a database, a read replica of that store improves availability without caching responses.
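
One way to keep a load balancer, proxy, or CDN from storing these per-user responses is the standard HTTP `Cache-Control: no-store` header. This is a sketch for a Node.js `http.ServerResponse`; the helper name `sendConfig` is hypothetical.

```javascript
// Hypothetical helper: writes one user's configuration as an uncacheable response.
// `res` is a Node.js http.ServerResponse.
function sendConfig(res, config) {
  res.writeHead(200, {
    "Content-Type": "application/json",
    // Tells HTTP caches between the app and the server not to store the body.
    "Cache-Control": "no-store",
  });
  res.end(JSON.stringify(config));
}
```

The header addresses HTTP caches. To tell the app when to re-fetch, use `expiresAt` in the response body.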

The app holds the full response **in memory** and doesn't save it for the next launch, but [files that the app writes for crash reporting](/docs/third-party/claude-desktop/data-storage#crash-files) can hold values from the response. If your bootstrap server is unreachable, users see the following:

* **When Claude Desktop launches**: the user stays in the degraded sign-in state until the server recovers, unless the device can use [its own inference connection](#devices-that-set-their-own-inference-connection). On Claude Desktop 3.6556.1 or later, the tasks, Code sessions, projects, and scheduled tasks already on the device stay listed during that time. On those versions, what scheduled tasks do depends on the device's own configuration:
  * **It sets no complete connection to your inference provider**: the tasks don't run until the app gets its configuration from your server. Then each task that missed a run runs once.
  * **It sets a connection that [differs from your server's](#devices-that-set-their-own-inference-connection), in Claude Desktop 20.24353.0 or later**: the tasks don't run until the app gets a valid connection from your server.
  * **It sets a complete connection, in any other case**: due tasks run with that connection, without the connectors, restrictions, and other settings that only your server sends. To keep a restriction on these runs, set it in the device's configuration too. Claude Desktop 20.12914.0 or later first waits for three failed attempts to reach your server, which takes about two minutes. Earlier versions don't wait.
* **While Claude Desktop is running**: the app keeps the in-memory response and retries, so the outage doesn't disrupt active users until they relaunch.

### Devices that set their own inference connection

A device's own configuration can set both `bootstrapUrl` and a connection to an inference provider. If your server last named a different connection, Claude Desktop 20.24353.0 or later waits at launch for a valid connection from your server. While the app waits, users can't start sessions and scheduled tasks don't run.

Two connections differ when, for example, they name a different provider, address, region, project, or workspace. A rotated or per-user key can also count as a different connection, and so can an invalid value in your server's connection. After you correct an invalid value, have users restart Claude Desktop.
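
To spot a mismatch before an outage, you could compare a device profile with your server's response. This sketch assumes flat-format keys and covers only the provider and base URL keys named on this page. It isn't the app's own comparison, so add the region, project, workspace, and credential keys that your provider uses. The function name and values are hypothetical.

```javascript
// Assumption: a partial list. Extend it with your provider's other connection keys.
const CONNECTION_KEYS = [
  "inferenceProvider",
  "inferenceGatewayBaseUrl",
  "inferenceVertexBaseUrl",
  "inferenceBedrockBaseUrl",
  "inferenceFoundryBaseUrl",
];

// Hypothetical helper: lists keys whose values differ, including keys that
// only one side sets.
function differingConnectionKeys(deviceProfile, serverResponse) {
  return CONNECTION_KEYS.filter((key) => deviceProfile[key] !== serverResponse[key]);
}

// Hypothetical hosts.
console.log(
  differingConnectionKeys(
    { inferenceGatewayBaseUrl: "https://old.example.com" },
    { inferenceGatewayBaseUrl: "https://new.example.com" },
  ),
);
```

An empty result doesn't prove that the app treats the connections as the same, because a rotated key or an invalid value can also count as a difference.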

#### Restore service while your server is unavailable

On a device that [waits for your server's connection](#devices-that-set-their-own-inference-connection), correcting the connection in the device's profile doesn't restore service by itself. You also need to turn off `bootstrapEnabled`.

> [!WARNING]
>
> With `bootstrapEnabled` set to `false`, the app uses the settings in the profile. Your server's settings, including restrictions and OpenTelemetry export, apply only if you copy them into the profile. Deploy all of the profile changes together.
>
> Keep retention periods out of the profile. With a period in the profile, the app can [delete idle sessions](/docs/third-party/claude-desktop/data-storage#automatic-deletion-of-idle-sessions) minutes after the restart, including sessions that your server's settings keep, for example under a legal hold. Deleted sessions can't be recovered.
>
> If your organization uses the Enterprise Admin Console under HIPAA, wait for the outage to end instead, because these steps turn off the app's HIPAA restrictions.

If your organization uses the Enterprise Admin Console, check these points before you start:

* **Devices**: follow the steps only for devices whose profile sets `bootstrapUrl` to the console's address. A device that [moved to the console when its user signed in](/docs/third-party/claude-desktop/admin-console-migration#devices-with-a-managed-profile) ignores `bootstrapEnabled` and keeps waiting for the console.
* **Claude Code settings**: while `bootstrapEnabled` is `false`, the hooks, restrictions, and other [settings in the console's JSON](/docs/third-party/claude-desktop/admin-console-claude-code#add-claude-code-settings-as-json) don't apply in Claude Desktop, even if you copy the JSON into the profile. If you rely on those settings, wait for the outage to end instead.
* **Unsent messages and browser data**: have users save any unsent messages outside the app before each restart. Users lose those messages when the app stops using the console, and again when the app returns to the console. At both restarts, the app can also delete the built-in browser's saved tabs, addresses, and website sign-ins.

If your server sends different settings to different groups, replace the profile with [one profile for each group](/docs/third-party/claude-desktop/mdm#creating-profiles-for-multiple-user-groups), so that users keep their own connection and restrictions. Follow these steps for each profile.

1. Remove the old inference keys and any other outdated settings from the profile.
2. Add the connection, model list, restrictions, and other settings that your server sends. Write them in [the profile's own format](/docs/third-party/claude-desktop/configuration-format), with keys such as `inferenceProvider`.
   * **Credentials**: if your server sends each user their own inference credential, create a temporary credential for the profile. Leave out other credentials and identifiers that belong to one user, such as a personal token for an MCP server.
   * **Plugin marketplaces**: copy every `allowedPluginMarketplaces` entry, because the app uninstalls the plugins of a marketplace that the profile leaves out.
   * **Built-in browser**: if you turned on the built-in browser in the Enterprise Admin Console, set `builtinBrowserEnabled` to `true` to keep the browser on. Also copy the console's **Browser site permissions** into the keys that [restrict which sites Claude can open](/docs/third-party/claude-desktop/browser#restrict-which-sites-claude-can-open), or Claude can open sites that you block in the console.
3. Remove `chatSessionRetentionDays`, `taskSessionRetentionDays` (or its earlier name, `coworkSessionRetentionDays`), and `codeSessionRetentionDays` from the profile, including values that the profile had before the outage. On Windows, also delete these values from the registry, because Windows keeps values that a `.reg` file leaves out. Your server's retention periods apply again when the app uses your server.
4. If you use the Enterprise Admin Console, remove `automatic3pImport` from the profile's [`claudeAiImport`](/docs/third-party/claude-desktop/configuration#claudeaiimport) value, even if the profile had that setting before the outage. On Windows, also remove the setting from the registry. If the setting stays on, the app can repeat the [automatic import](/docs/third-party/claude-desktop/import#automatic-import-of-earlier-third-party-sessions), and scheduled tasks that users deleted can return and run.
5. To keep users' earlier chats listed, add the [`deploymentOrganizationUuid`](/docs/third-party/claude-desktop/configuration#deploymentorganizationuuid) that your server sends, or remove that key if your server sends none. If `bootstrapUrl` points at the Enterprise Admin Console, use the UUID in that URL.
6. Set `disableEssentialTelemetry` and `disableNonessentialTelemetry` to `true`. Without a bootstrap server, both kinds of [telemetry](/docs/third-party/claude-desktop/telemetry) are on by default.
7. Set [`bootstrapEnabled`](#bootstrapenabled) to `false`.
8. Deploy the profile, and have users restart Claude Desktop. Users can then start sessions.
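
Steps 2 through 7 can be sketched as a transform on the profile's keys. The sketch assumes that `cleanedProfile` is the result of step 1, that `serverSettings` is already in the profile's format with per-user credentials replaced, and that `claudeAiImport` is held as an object. The function and parameter names are hypothetical, and the code doesn't touch the Windows registry.

```javascript
// Retention keys that must stay out of the profile (step 3).
const RETENTION_KEYS = [
  "chatSessionRetentionDays",
  "taskSessionRetentionDays",
  "coworkSessionRetentionDays",
  "codeSessionRetentionDays",
];

// Hypothetical helper: returns a new profile and leaves its inputs unchanged.
function buildOutageProfile(cleanedProfile, serverSettings, usesAdminConsole) {
  // Step 2: the server's settings override the profile's.
  const profile = { ...cleanedProfile, ...serverSettings };

  // Step 3: drop retention periods from both sources.
  for (const key of RETENTION_KEYS) delete profile[key];

  // Step 4: assumes claudeAiImport is an object here, not a JSON string.
  if (usesAdminConsole && profile.claudeAiImport) {
    const { automatic3pImport, ...rest } = profile.claudeAiImport;
    profile.claudeAiImport = rest;
  }

  // Step 5: keep the UUID only if serverSettings supplies one.
  if (!("deploymentOrganizationUuid" in serverSettings)) {
    delete profile.deploymentOrganizationUuid;
  }

  // Steps 6 and 7.
  profile.disableEssentialTelemetry = true;
  profile.disableNonessentialTelemetry = true;
  profile.bootstrapEnabled = false;
  return profile;
}
```

For the Enterprise Admin Console, put the UUID from `bootstrapUrl` into `serverSettings` as `deploymentOrganizationUuid`. Run the transform once for each group's profile, and review the result before you deploy it.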

When your server is available again, set `bootstrapEnabled` to `true`, remove the inference keys from the profile, and have users restart Claude Desktop. Then revoke the temporary credential, if you created one.

### Settings that a device keeps between launches

Each device keeps a small record from the last response it applied, and applies the settings in that record at the next launch until the app applies a new response. Signing out of Claude Desktop deletes the record. It holds these values, when the response sets them:

* `deploymentOrganizationUuid` and `deploymentDisplayName`
* `disableEssentialTelemetry`, `disableNonessentialTelemetry`, `disableDeploymentModeChooser`, `microsoftAuthBroker`, `modelCatalogUrl`, and `quickEntryDefaultShortcut`
* Some restrictions that the response turns on, such as `isLocalDevMcpEnabled` set to `false`
* In Claude Desktop 7.37095.0 or later, [`disableAutoUpdates`](/docs/third-party/claude-desktop/configuration#disableautoupdates) set to `true`. Updates then stay blocked at each launch, with no time limit, until a launch at which the app gets a usable response from your server that leaves out the key or sets it to `false`. The block ends at that launch or the next one. A `401`, a `5xx`, or a response to a request with nobody signed in doesn't end it, but signing out does.
* In Claude Desktop 19.28495.1 or later, a mark that the response leaves Claude's virtual machine unused, for example by setting `desktopHome` to `off`. At the next launch, the app then neither downloads nor starts the virtual machine until it applies a response from your server.

Apart from those values, the record can hold only the following:

* `skipWebFetchPreflight` set to `true`
* The tools and rules that `disabledBuiltinTools` blocks. The app uses the saved list if the device's own configuration doesn't set that key.
* A mark that `allowedEgressHosts` limits hosts. With that mark, the app treats the list as empty for previews in Code sessions until it applies a response, unless the device's own configuration sets that key.
* A mark that [your own MCP server handles Web Fetch](/docs/third-party/claude-desktop/web-tools#route-web-fetch-through-your-own-mcp-server). With that mark, Web Fetch is off until the app applies a response, unless the device's own configuration sets `managedMcpServers`.
* A mark that your server named [a different inference connection from the device's own](#devices-that-set-their-own-inference-connection)
* A mark that your server named the [Claude API](/docs/third-party/claude-desktop/claude-api) as the inference provider
* Some restrictions from a response that is [waiting for a restart](#when-configuration-changes-take-effect)

To be sure that one of these settings applies before the app gets a response, set it in the device's own configuration too.

The record holds no credentials, MCP servers, or other lists, such as the folders the app may use. It also doesn't hold whether the Claude and Code tabs are available. Apart from the marks for a different connection and for the Claude API, the record holds no inference provider settings.
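
As a minimal sketch of setting such values on the device too, the following code copies chosen keys from a flat-format server response into a device profile. The helper name, the URL, and the choice of keys are assumptions for illustration.

```javascript
// Hypothetical helper: copies the listed keys, where the response sets them,
// into a new copy of the device profile.
function pinOnDevice(deviceProfile, serverResponse, keys) {
  const pinned = keys
    .filter((key) => key in serverResponse)
    .map((key) => [key, serverResponse[key]]);
  return { ...deviceProfile, ...Object.fromEntries(pinned) };
}

// Hypothetical URL and an example selection of restrictions.
const pinnedProfile = pinOnDevice(
  { bootstrapUrl: "https://config.example.com/bootstrap" },
  { isLocalDevMcpEnabled: false, disableNonessentialTelemetry: true },
  ["isLocalDevMcpEnabled", "disableNonessentialTelemetry"],
);
console.log(JSON.stringify(pinnedProfile, null, 2));
```

Keep these keys in your server's response as well, because a key that your server can set isn't inherited from MDM.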

### App updates before the first response

On macOS and Windows, if machine-wide device management sets `bootstrapUrl` to a server of your own, Claude Desktop checks for updates only after it has applied a response from that server in that OS user account. Signing out doesn't stop the checks.

At the first launch in each OS user account, and after you point `bootstrapUrl` at another host, the app gets no update until it applies a response. If your server requires a sign-in, the user must sign in first. Until then, **Check for Updates…** shows a message that begins "Your organization’s settings haven’t loaded yet". If users can't sign in with the version that they have, distribute a newer version through your MDM.

### When configuration changes take effect

When a background re-check returns changed values and a second check about 30 seconds later returns the same values, the change takes effect in one of these ways:

* **Without a restart**: a few settings, such as the banner, the display name, the token limit, `relaunchEnforcementHours`, and `configRecheckIntervalMinutes`. Later versions add more changes that need no restart:

  * In Claude Desktop 20.3155.0 or later, a change to the [egress allowlist](/docs/third-party/claude-desktop/web-tools#changes-to-the-egress-allowlist)
  * In Claude Desktop 20.10192.0 or later, a change to [`autoModeEnabled`](/docs/third-party/claude-desktop/configuration#automodeenabled), and turning on `artifactsEnabled`, `artifactsDesignEnabled`, or `artifactsSlidesEnabled`
  * In Claude Desktop 20.12914.0 or later, a change to `inferenceModels`, setting `artifactsDesignEnabled` or `artifactsSlidesEnabled` to `false`, and adding a folder to `allowedWorkspaceFolders` without `isDefaultSelected` and without the `mode` `ro`. Making a folder writable, or removing `allowedWorkspaceFolders`, needs no restart either.

  If the response also changes a setting that needs a restart, a feature that you turn on, a changed model list, and changes to the folders wait for that restart.

  In Claude Desktop 20.24353.0 or later, these changes also need no restart, unless the response also changes a setting that does:

  * A change to `organizationInstructions`, `defaultModel`, or `disabledBuiltinTools`
  * A change to `isLocalDevMcpEnabled`, `isDesktopExtensionEnabled`, or `isDesktopExtensionSignatureRequired`. If you turn off local MCP servers or extensions while a Code session has work running, the app still asks for a restart.
  * A change to `sshHostAllowlist`, unless you remove the key or empty the list
  * A change to the [sensitivity labels](/docs/third-party/claude-desktop/connectors-m365-local-permissions#block-content-by-sensitivity-label) of the local Microsoft 365 connector
  * [Many changes to managed MCP servers](/docs/third-party/claude-desktop/managed-mcp-servers#change-rename-or-remove-a-server)

  For work that is already running on an SSH host, see [Work that can stop after a configuration change](/docs/third-party/claude-desktop/ssh-disconnects#work-that-can-stop-after-a-configuration-change).
* **At once, and with a restart**: these changes start to apply before the restart. The app still asks for the restart, because running work can keep its access to folders and servers until then.

  * In Claude Desktop 20.12914.0 or later, removing a folder from `allowedWorkspaceFolders`, making a folder read-only, or setting the key for the first time. These changes can interrupt running sessions.
  * In Claude Desktop 20.24353.0 or later, setting `disableEssentialTelemetry` or `disableNonessentialTelemetry` to `true`
  * In Claude Desktop 20.24353.0 or later, setting `allowedPluginMcpServers` for the first time, removing entries from that list without adding any, or adding entries to `deniedPluginMcpServers`, unless a new `managedMcpServers` entry is waiting for that restart
* **After a restart**: every other setting, including inference credentials, local servers in `managedMcpServers`, and, before Claude Desktop 20.12914.0, the model list. The app prompts the user to restart.

  In Claude Desktop 1.40609.0 or later, the user can keep working for [`relaunchEnforcementHours`](/docs/third-party/claude-desktop/configuration#relaunchenforcementhours), 24 hours by default. After that window, the app blocks further use until it restarts. It relaunches on its own after two minutes with no keyboard or pointer input and no Claude task running.

  In Claude Desktop 20.12914.0 or later, this relaunch also waits up to six hours for a command that runs in the foreground of a Terminal tab, an upload, unsaved work in an artifact, or an import or export. On a Mac, it can wait up to six more hours for a locked keychain. Time in which the device sleeps doesn't count, and the changed settings wait until the relaunch. To have the app wait for none of these, set `relaunchEnforcementHours` to `0`, which leaves users no time to finish.

Return `relaunchEnforcementHours` in the bootstrap response to change the window, and `configRecheckIntervalMinutes` to change how often running apps check for a new response. If a device's profile sets only [app-behavior keys](/docs/third-party/claude-desktop/mdm#update-keys-and-managed-precedence), the app can take these keys from the profile alone and ignore the response's values.

In the nested response format ([`bootstrap-config-v2`](#response-schema)), the two timing keys are under `lifecycle`, as `lifecycle.relaunchEnforcementHours` and `lifecycle.configRecheckIntervalMinutes`. Releases before 1.46388.1 read the window from `bootstrap.relaunchEnforcementHours` and don't read the `lifecycle` path, so move the value when your fleet updates. The key name in the flat format is unchanged.
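
This sketch shows where the two timing keys go in each format, for a fleet on 1.46388.1 or later. The helper name `timingSection` and the values of 8 hours and 15 minutes are hypothetical, and a real response carries your other keys too.

```javascript
// Hypothetical helper: places the timing keys for the given schema version.
function timingSection(schemaVersion, relaunchHours, recheckMinutes) {
  const timing = {
    relaunchEnforcementHours: relaunchHours,
    configRecheckIntervalMinutes: recheckMinutes,
  };
  // Version 2 nests the keys under lifecycle; version 1 keeps them at the top level.
  return schemaVersion === 2
    ? { $schemaVersion: 2, lifecycle: timing }
    : { $schemaVersion: 1, ...timing };
}

// Example values only.
console.log(JSON.stringify(timingSection(2, 8, 15), null, 2));
console.log(JSON.stringify(timingSection(1, 8, 15), null, 2));
```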

### Rotate an inference credential

When rotating an inference credential, keep the previous credential valid until your fleet has relaunched.

* **Devices that are running**: allow at least one re-check interval plus the relaunch window. With the defaults, that is `configRecheckIntervalMinutes` (10 minutes) plus `relaunchEnforcementHours` (24 hours), so about a day. In Claude Desktop 20.12914.0 or later, the relaunch can also wait for [unfinished work or a locked keychain](#when-configuration-changes-take-effect), so keep the previous credential valid for about three days.
* **Devices that are off**: keep the previous credential valid until their next launch.
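
The arithmetic for running devices can be sketched as follows. The helper name is hypothetical, and the result is a lower bound, not a safe revocation time.

```javascript
// Hypothetical helper: minimum overlap, in minutes, for a running device.
function minimumOverlapMinutes({
  recheckMinutes = 10, // configRecheckIntervalMinutes default
  relaunchHours = 24, // relaunchEnforcementHours default
  extraWaitHours = 0, // up to 6 for unfinished work, plus 6 for a locked keychain
} = {}) {
  return recheckMinutes + (relaunchHours + extraWaitHours) * 60;
}

console.log(minimumOverlapMinutes()); // 1450 (24 hours 10 minutes)
console.log(minimumOverlapMinutes({ extraWaitHours: 12 })); // 2170 (36 hours 10 minutes)
```

Time in which a device sleeps doesn't count toward the extra waits, so the elapsed time can be much longer than this figure. The three-day guidance leaves room for that.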

## MDM configuration keys

[Entry labels](/docs/third-party/claude-desktop/configuration#entry-labels) says what each label means.

### `bootstrapEnabled`

boolean

Default: true

MDM only (You can set the key only in an MDM profile or the local configuration file. Claude Desktop ignores it in a bootstrap server's response. Where a key's description says MDM profile only, you cannot set the key in the local configuration file either.)

Since 1.10628.0

**Use bootstrap config.** Fetch and apply settings from the bootstrap config URL at launch. Turn off to keep the URL saved but skip the fetch.

***

### `bootstrapUrl`

string

MDM only

Since 1.10628.0

**Bootstrap config URL.** HTTPS endpoint that returns a per-user JSON config overlay. Values from the response override local settings and become read-only.

***

### `bootstrapOidc`

object

MDM only

Since 1.10628.0

**Bootstrap OIDC parameters.** Your organization’s OpenID Connect identity provider. The user’s token from a browser sign-in is sent as Bearer to the bootstrap server.

> [accordion] More detail
>
> When unset, the bootstrap sign-in uses a device code on the bootstrap server's own origin.
>
> In an MDM profile, write this key as one JSON string. Separate values such as `bootstrapOidc.clientId` do not work: the app silently uses the device-code sign-in instead.

> [accordion] Child attributes (8)
>
> **clientId** `string` *required*
>
> OAuth client ID of the desktop app registration at your identity provider (public client, PKCE).
>
> **issuer** `string`
>
> HTTPS issuer with OIDC discovery. Set this, or set the authorization and token URLs instead.
>
> > [accordion] More detail
> >
> > Enter your identity provider's discovery URL without `/.well-known/openid-configuration`. End it with a slash if the `issuer` value in the discovery document ends with a slash.
>
> **authorizationUrl** `string`
>
> HTTPS authorization endpoint. Used with the token URL when no issuer is set.
>
> **tokenUrl** `string`
>
> HTTPS token endpoint. Used with the authorization URL when no issuer is set.
>
> **scopes** `string`
>
> Space-separated OAuth scopes. Don't leave this empty. The scopes must produce a token whose audience matches what your bootstrap server validates.
>
> **redirectPort** `integer`
>
> Fixed loopback port for the sign-in redirect. Leave unset to use a free port each time.
>
> > [accordion] More detail
> >
> > Leave unset for Entra ID, which accepts any loopback port. Set it for an identity provider that requires an exact port match, such as Okta. Register `http://127.0.0.1:<port>/callback` there, or `http://localhost:<port>/callback` if `redirectHost` is `localhost`.
>
> **redirectHost** `enum`
>
> Use localhost only if your IdP’s registered redirect URI specifies it.
>
> One of: `127.0.0.1`, `localhost`
>
> **additionalRedirectReferrerHosts** `string`
>
> Space-separated hostnames also accepted as the referrer of the sign-in callback, besides the authorization URL’s host.
>
> > [accordion] More detail
> >
> > If the app rejects the sign-in callback because of its referrer, the app log names the rejected host. Add that hostname here.
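
Because an MDM profile needs `bootstrapOidc` as one JSON string, you could generate the value with a short script like this sketch. The client ID and issuer are hypothetical placeholders, and the `CLIENT_ID/.default` scope form is the Entra ID form from [Troubleshooting](#troubleshooting). Other identity providers use their own scopes.

```javascript
// Hypothetical placeholders: use your own app registration and issuer.
const clientId = "00000000-0000-0000-0000-000000000000";
const bootstrapOidc = {
  clientId,
  issuer: "https://login.example.com/tenant/v2.0",
  scopes: `openid offline_access ${clientId}/.default`,
};

// The single string to paste as the bootstrapOidc value in the MDM profile.
const mdmValue = JSON.stringify(bootstrapOidc);
console.log(mdmValue);
```

For a provider that requires an exact port match, such as Okta, add `redirectPort` to the object and register the matching callback URL.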

***

### `bootstrapHeaders`

object: name → value

MDM only

Since 1.32885.1

**Bootstrap request headers.** HTTP headers sent on every bootstrap config fetch. Use this instead of embedding `user:pass@` in the URL.

> [accordion] More detail
>
> If `bootstrapOidc` is unset, the app treats these headers as sufficient authentication and requires no per-user sign-in for the bootstrap fetch.
>
> These headers, and those of `bootstrapHeadersHelper`, also go to a plugin marketplace on this server's own origin, if its `allowedPluginMarketplaces` entry sets `credentialKind: "inferenceCredential"`.
>
> Header values are masked in diagnostics and telemetry.
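
As a sketch of moving `user:pass@` out of the URL, the following code builds the equivalent HTTP Basic `Authorization` header. It assumes that your server accepts Basic authentication. The helper name and the credentials are hypothetical.

```javascript
// Hypothetical helper: HTTP Basic authentication is base64("user:password").
function basicAuthHeaders(user, password) {
  const encoded = Buffer.from(`${user}:${password}`, "utf8").toString("base64");
  return { Authorization: `Basic ${encoded}` };
}

// Placeholder credentials for illustration only.
const bootstrapHeaders = basicAuthHeaders("svc", "secret");
console.log(JSON.stringify(bootstrapHeaders));
```

Base64 is an encoding, not encryption, so treat the header value as a secret. Every device that gets the same profile sends the same header.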

***

### `bootstrapHeadersHelper`

string

MDM only

Since 1.32885.1

**Bootstrap headers helper script.** Absolute path to an executable that prints a JSON object of bootstrap request headers. Merged over the static headers; the helper wins.

> [accordion] More detail
>
> Example output: `{"Authorization": "Bearer …"}`. The app runs the helper script with no arguments and reuses its output for a few minutes.
>
> If `bootstrapOidc` is unset, the app treats these headers as sufficient authentication and requires no per-user sign-in for the bootstrap fetch. If a per-user sign-in also runs, its token takes priority for the `Authorization` header.
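
A minimal helper could look like this sketch, which prints the headers as one JSON object on standard output. It assumes that another tool keeps a current token in a file. The path is hypothetical, and printing `{}` when the file is missing is a choice made for this example.

```javascript
const fs = require("node:fs");

// Hypothetical path: assumes your own tooling keeps a current token here.
const TOKEN_PATH = "/etc/example-corp/bootstrap-token";

// Hypothetical helper: renders the headers object as JSON.
function renderHeaders(token) {
  return JSON.stringify(token ? { Authorization: `Bearer ${token}` } : {});
}

const token = fs.existsSync(TOKEN_PATH)
  ? fs.readFileSync(TOKEN_PATH, "utf8").trim()
  : "";

// Diagnostics go to standard error so that standard output stays valid JSON.
if (!token) console.error(`No token found at ${TOKEN_PATH}`);
process.stdout.write(renderHeaders(token));
```

On macOS or Linux, add an interpreter line at the top of the file and mark the file as executable. Because the app reuses the output for a few minutes, the token should stay valid for longer than that.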

***

### `trustBootstrapDelivery`

boolean

MDM only

Since 1.26832.0

**Trust bootstrap-delivered settings.** Skip the consent prompt for settings that the bootstrap server delivers. When the key is unset, the app skips the prompt only if machine-wide device management set `bootstrapUrl`.

> [accordion] More detail
>
> The prompt covers settings such as sign-in addresses, inference endpoints, helper scripts, and connectors.
>
> If a machine-wide device management profile sets `bootstrapUrl`, users are asked only if this key is `false`.
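
The three states of the key can be sketched as a small decision function. The function and parameter names are hypothetical, and the code restates the description above rather than the app's own logic.

```javascript
// Hypothetical helper: does the app ask the user for consent?
// trustBootstrapDelivery is true, false, or undefined (not set).
function asksForConsent(trustBootstrapDelivery, urlSetByMachineWideManagement) {
  if (trustBootstrapDelivery === true) return false; // Trust
  if (trustBootstrapDelivery === false) return true; // Ask each user
  // Not set: skip the prompt only for a machine-wide managed bootstrapUrl.
  return !urlSetByMachineWideManagement;
}

console.log(asksForConsent(undefined, true)); // false
console.log(asksForConsent(undefined, false)); // true
```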

***

When you use a bootstrap server, the MDM profile doesn't need `inferenceProvider`, because the response supplies it.

## Troubleshooting

| Symptom | Likely cause |
| - | - |
| Identity provider shows `AADSTS900144` (Entra) or `invalid_request: scope` | `bootstrapOidc.scopes` is empty. It is required. |
| Server logs `unexpected "iss"` or `unexpected "aud"` for a valid Entra token | The app registration's accepted-token-version is at its default. Set it to `2` in the Manifest, or accept both v1 (`sts.windows.net` / `api://CLIENT_ID`) and v2 forms in your server. |
| Sign-in succeeds in the browser but the app immediately re-prompts | Your server returned `401` or `403`. For `401`, check the `aud` match: the requested scope must produce a token whose audience your server validates. For `403`, the user authenticated but is not in the entitled group or role. |
| Entra returns `AADSTS500011` ("resource principal not found") | The app registration has no Application ID URI. Set one under **Expose an API**. |
| Silent refresh fails after about 1 hour with `AADSTS90009` | `scopes` uses the `api://CLIENT_ID/.default` form. Use the bare-GUID `CLIENT_ID/.default` form. |
| Some keys you returned are not applied | They failed schema validation, are structurally excluded, or were dropped by origin pinning. If the app instead shows an **Apply settings from your organization?** dialog, the whole response is waiting for [user consent](#keys-that-require-user-consent) and none of it has been applied yet. The desktop log (`~/Library/Logs/Claude-3p/main.log` on macOS, `%LOCALAPPDATA%\Claude-3p\logs\main.log` on Windows, `~/.config/Claude-3p/logs/main.log` on Linux) records which keys were dropped and why. |
| Browser opens your identity provider's device page instead of your server's page | In device-code mode, `verification_uri` must share the `bootstrapUrl` origin. Host your own page on that origin and federate to your identity provider behind it. |
| Changes on your server don't reach running apps, which show no restart prompt | A running app acts on a changed response once two [background re-checks](#how-it-works) in a row return the same values. A response that differs only in `expiresAt` counts as unchanged. If your server returns a different response to every request, for example a new credential each time, a running app applies none of the changes until it relaunches, and `main.log` records `served configuration changed again before it was confirmed`. |
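
If your server creates a new credential on every request, one possible fix is to reuse each user's credential for a fixed period, so that two re-checks in a row return the same values. In this sketch, `createCredentialStore`, the `mint` callback, and the 7-day period are hypothetical, and a random UUID stands in for a real credential.

```javascript
const { randomUUID } = require("node:crypto");

// Hypothetical helper: returns a lookup that reuses each user's credential
// until reuseMs has passed, and then mints a new one.
function createCredentialStore(mint, reuseMs) {
  const entries = new Map();
  return (userId, nowMs = Date.now()) => {
    const entry = entries.get(userId);
    if (entry && nowMs < entry.renewAtMs) return entry.credential;
    const credential = mint(userId);
    entries.set(userId, { credential, renewAtMs: nowMs + reuseMs });
    return credential;
  };
}

// Assumption: a UUID stands in for your gateway's credential issuance.
const SEVEN_DAYS_MS = 7 * 24 * 60 * 60 * 1000;
const credentialFor = createCredentialStore(() => randomUUID(), SEVEN_DAYS_MS);
console.log(credentialFor("user-1") === credentialFor("user-1")); // true
```

With several replicas behind a load balancer, keep the entries in a shared store instead of a `Map`, or each replica returns a different credential. When you mint a new credential, [keep the previous one valid](#rotate-an-inference-credential) until devices relaunch.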