# Built-in browser and Claude in Chrome
Source: https://claude.com/docs/third-party/claude-desktop/browser

Configuring Claude in Chrome and the built-in browser in the Claude and Code tabs for Claude Desktop 3P

In Claude Desktop on third-party (3P), Claude can work with web pages in [tasks](/docs/third-party/claude-desktop/unified-claude#what-users-see-with-unified-claude) and Code sessions through [Claude in Chrome](#claude-in-chrome) or through the [built-in browser](#built-in-browser). To learn how to use them, see [Use the built-in browser](https://support.claude.com/en/articles/16607400-use-the-built-in-browser-in-claude-cowork) and [Get started with Claude in Chrome](https://support.claude.com/en/articles/12012173-get-started-with-claude-in-chrome).

In Claude Desktop on 3P, Claude can [find sign-in codes](/docs/cowork/built-in-browser#sign-in-codes) only after you [turn that on](#let-claude-find-sign-in-codes). The [**Let Claude try** option for CAPTCHAs](/docs/cowork/built-in-browser#captchas-and-other-human-checks) isn't available.

## Claude in Chrome

[Claude in Chrome](https://claude.com/chrome) is Anthropic's browser extension. It lets Claude work in the user's own Google Chrome or Microsoft Edge, with the tabs and sign-ins the user already has there.

When Claude in Chrome is on, Claude can open and work in tabs in the user's browser during tasks and Code sessions. Model requests still go to your inference provider.

In Claude Desktop on 3P, Claude in Chrome is available only to organizations managed from the [Enterprise Admin Console](/docs/third-party/claude-desktop/admin-console), because it relies on the work-account sign-in to Claude Desktop that only those organizations use. When the configuration comes from MDM, a local file, or a bootstrap server, use the [built-in browser](#built-in-browser) instead.

### Turn on Claude in Chrome

1. In **Organization settings** on claude.ai, open the **Claude in Chrome** page and turn on the **Enable for your team** switch.
2. On the same page, choose whether Claude in Chrome works on every site except the ones you block, or only on the sites you allow. Then add sites with the **Add websites** button. These site permissions are the same ones the built-in browser uses for your organization.
3. If any device runs a version before Claude Desktop 20.24353.0, go to the **Connectors** page under **Desktop 3P** and keep the **Allow local MCP servers** switch on. While that switch is off, those versions don't connect to Claude in Chrome.

In Claude Desktop 20.24353.0 or later, **Allow local MCP servers** doesn't affect Claude in Chrome. If you rely on that switch to keep Claude in Chrome off, turn off **Enable for your team** before your devices update.
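
The two switches interact differently depending on the app version. This minimal sketch models that rule so you can check a device before it updates. The function names are hypothetical, and it assumes that version numbers compare numerically, part by part.

```python
def parse(version: str) -> tuple[int, ...]:
    # Assumption: versions compare numerically, so 20.3155.0 < 20.24353.0.
    return tuple(int(part) for part in version.split("."))


# Hypothetical helper, not part of Claude Desktop.
def switches_allow_chrome(version: str, enable_for_team: bool, allow_local_mcp: bool) -> bool:
    if not enable_for_team:
        return False  # "Enable for your team" is required in every version.
    if parse(version) >= (20, 24353, 0):
        return True  # "Allow local MCP servers" no longer matters.
    return allow_local_mcp  # Earlier versions also need this switch on.


print(switches_allow_chrome("20.12914.0", True, False))  # False
print(switches_allow_chrome("20.24353.0", True, False))  # True
```

The same settings give a different result after the update, which is why **Enable for your team** is the switch to turn off.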

### Set up Claude in Chrome on a device

Users install [Claude in Chrome](https://claude.com/chrome) from the Chrome Web Store in Google Chrome or Microsoft Edge on macOS or Windows, or you deploy the extension to them with Chrome's management policies, as described under [Permissions required to install Claude in Chrome](https://support.claude.com/en/articles/12012173-get-started-with-claude-in-chrome).

Each user signs in to the extension with the same work account they use in Claude Desktop. Claude Desktop then connects to the extension automatically, and Claude can use that browser in the user's tasks and Code sessions.

On Windows, Claude Desktop connects to the extension through a native messaging host that it registers for each user. If the browser policy `NativeMessagingUserLevelHosts` is disabled, as it is in Microsoft's security baseline for Edge, the browser ignores that host, and Claude can't use the browser. To allow the connection, enable the policy, which also lets the browser use other programs' per-user hosts.
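
As a sketch of what enabling the policy can look like on a test device, this script builds a `reg add` command without running it. It assumes the browsers' usual machine-wide policy keys in the registry, so confirm them in each browser's policy documentation. The function name is hypothetical.

```python
# Assumption: the usual machine-wide policy keys for each browser.
POLICY_KEYS = {
    "edge": r"HKLM\SOFTWARE\Policies\Microsoft\Edge",
    "chrome": r"HKLM\SOFTWARE\Policies\Google\Chrome",
}


# Hypothetical helper: returns the command as text and changes nothing.
def enable_command(browser: str) -> str:
    key = POLICY_KEYS[browser]
    # A DWORD value of 1 enables the policy; /f overwrites an existing value.
    return f'reg add "{key}" /v NativeMessagingUserLevelHosts /t REG_DWORD /d 1 /f'


print(enable_command("edge"))
```

If Group Policy or MDM manages the browser, change the policy there instead, because the management tool can overwrite a value set by hand.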

### Site approvals in Claude in Chrome

Outside **Auto mode** and bypass permissions mode, Claude asks the user to approve each site. In Claude Desktop 19.28495.1 or later, a task in **Auto mode** uses most sites without asking for approval, as a Code session does. In every mode, Claude asks before each action on a site that Anthropic rates as high-risk, and can't use a site that you block.

In Claude Desktop 20.24353.0 or later, in a task in [**Skip all approvals**](/docs/third-party/claude-desktop/configuration#tasks-that-skip-all-approvals), Claude uses most sites without asking the user. In Claude Desktop 20.10192.0 to 20.12914.0, Claude does so if both of these are true:

* [`autoModeEnabled`](/docs/third-party/claude-desktop/configuration#automodeenabled) is `true`
* The task's model [supports Auto mode](https://code.claude.com/docs/en/permission-modes#eliminate-prompts-with-auto-mode)

If either condition is false in those versions, Claude keeps asking in such a task until February 16, 2027, when Claude Code's built-in safety check [ends for all organizations](/docs/third-party/claude-desktop/gateway-auto-mode#keep-auto-mode-working-after-the-built-in-safety-check-ends). After that date, Claude uses most sites without asking. In Claude Desktop 20.3155, Claude asks unless the user turns on **Skip all approvals in Chrome**.
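
The version rules for a task in **Skip all approvals** can be sketched as one decision. This sketch covers only sites that aren't high-risk or blocked, uses hypothetical names, and assumes that the check counts as ended on February 16, 2027 itself.

```python
from datetime import date

# Assumption: the cut-off day itself counts as "ended".
SAFETY_CHECK_ENDS = date(2027, 2, 16)


# Hypothetical helper: True if Claude asks about an ordinary site.
def asks_in_skip_all(version: tuple[int, ...], today: date, auto_mode_enabled: bool = False,
                     model_supports_auto: bool = False, skip_in_chrome: bool = False) -> bool:
    if version >= (20, 24353, 0):
        return False
    if (20, 10192, 0) <= version <= (20, 12914, 0):
        if auto_mode_enabled and model_supports_auto:
            return False
        return today < SAFETY_CHECK_ENDS
    if version[:2] == (20, 3155):
        return not skip_in_chrome  # The user's own switch decides.
    raise ValueError("this page doesn't describe that version")


print(asks_in_skip_all((20, 12914, 0), date(2027, 1, 1)))  # True
print(asks_in_skip_all((20, 12914, 0), date(2027, 3, 1)))  # False
```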

To keep the question for every site, turn off **Allow Auto mode** and turn on **Disable bypass permissions mode** on the **Capabilities** page, and in any [permission policy](/docs/third-party/claude-desktop/admin-console#per-group-permission-policies) that sets them. The safety classifier then no longer reviews Claude's actions on a site.

## Built-in browser

When the built-in browser is on, tasks and Code sessions show a **Browser** pane where users can open and sign in to any site. Except in an [SSH remote session](/docs/third-party/claude-desktop/ssh-remote-sessions) or a Code session in Windows Subsystem for Linux (WSL), Claude can use the pane to open pages, read them, click, type, fill in forms, take screenshots, and run JavaScript on a page.

### Turn on the built-in browser

The built-in browser is off by default. If you manage the app from the Enterprise Admin Console, [turn the browser on from the console](#manage-the-built-in-browser-from-the-enterprise-admin-console) instead of with these steps.

**1. Set the key**

Set [`builtinBrowserEnabled`](/docs/third-party/claude-desktop/configuration#builtinbrowserenabled) to `true` in your managed configuration. In the [in-app configuration window](/docs/third-party/claude-desktop/in-app-configuration), the setting is under **Built-in browser** in the **Capabilities** section.

If your devices use a [bootstrap server](/docs/third-party/claude-desktop/bootstrap), set the key in the configuration the server returns, because a value set only on the device leaves the browser off.

**2. Allow the safety check host**

Allow `releases.claude.com` through your firewall for the [site safety check](#site-safety-check). If the app can't complete a check, users can keep browsing the site, but Claude can't read or act on it.

**3. Set limits, then restart the app**

Check [when Claude acts on a site without asking](#site-approvals-and-protections-in-the-built-in-browser), and [restrict sites](#restrict-which-sites-claude-can-open) if you need to. The browser turns on after Claude Desktop restarts.
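
The first two steps can be sketched as a configuration value and a rough connectivity test. `can_reach` is a hypothetical helper that only opens a direct TCP connection.

```python
import json
import socket

# Step 1: the key that turns on the built-in browser.
config = {"builtinBrowserEnabled": True}
print(json.dumps(config))  # {"builtinBrowserEnabled": true}


# Step 2: hypothetical helper.
def can_reach(host: str, port: int = 443, timeout: float = 5.0) -> bool:
    try:
        with socket.create_connection((host, port), timeout=timeout):
            return True
    except OSError:  # Covers DNS failures, refused connections, and timeouts.
        return False
```

Call `can_reach("releases.claude.com")` on a managed device. If your devices reach the internet only through a proxy, this direct test can fail even when the app's own connection works.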

### Site approvals and protections in the built-in browser

The session's permission mode decides whether Claude Desktop asks before Claude acts on a site:

* **Auto mode or bypass permissions mode, in a task or a Code session on the device**: Claude opens, reads, and acts on a site without asking, including pages behind the user's sign-in. [Turn Auto mode on or off](/docs/third-party/claude-desktop/auto-mode#turn-auto-mode-on-or-off) explains when a new Code session starts in **Auto mode**. In versions before 19.28495.1, Claude Desktop asks in these two modes too.
* **Any other mode**: Claude Desktop asks the user to approve the site. After a user approves a site, Claude can read and interact with its pages as the user sees them, including pages behind the user's sign-in on that site.
  * **Allow once** covers that page
  * **Always allow** saves the site on the device until the user revokes it in **Settings**
  * **Allow for this session** covers the site in that session for up to 24 hours. In Claude Desktop 19.28495.1 or later, in a Code session on the device, the question about most sites offers this choice in place of **Allow once**. Where [`mcpPersistentAlwaysAllowEnabled`](/docs/third-party/claude-desktop/configuration#mcppersistentalwaysallowenabled) is `false`, the question offers **Allow once** instead.

In **Auto mode** and bypass permissions mode, Claude Desktop still asks about these sites:

* **Financial sites**: a site on Anthropic's list of financial sites
* **Flagged sites**: a site that the [site safety check](#site-safety-check) flags for confirmation, unless you list the site in `builtinBrowserAllowedDomains` under the `block` policy
* **Private network**: a site on your private network, with [some exceptions](#flagged-sites-and-private-networks)

To limit the sites that Claude opens without a question, [restrict which sites Claude can open](#restrict-which-sites-claude-can-open). To keep the question for every site, set [`autoModeEnabled`](/docs/third-party/claude-desktop/configuration#automodeenabled) to `false` and [`disableBypassPermissionsMode`](/docs/third-party/claude-desktop/configuration#disablebypasspermissionsmode) to `true`. With `autoModeEnabled` at `false`, the safety classifier no longer reviews Claude's actions on a site.
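
This minimal sketch combines the mode rules and the three kinds of sites that still get a question. It assumes Claude Desktop 19.28495.1 or later and a site that the user hasn't approved yet, and it leaves out the private network exceptions. The function name and mode labels are hypothetical.

```python
import json

# Hypothetical labels for Auto mode and bypass permissions mode.
NO_QUESTION_MODES = {"auto", "bypass"}


# Assumptions: 19.28495.1 or later, no earlier approval, no private network exceptions.
def asks_first(mode: str, financial: bool = False, flagged: bool = False,
               private: bool = False, policy: str = "allow", listed: bool = False) -> bool:
    if mode not in NO_QUESTION_MODES:
        return True
    # A flagged site skips the question only when listed under the block policy.
    if flagged and not (policy == "block" and listed):
        return True
    return financial or private


print(asks_first("auto"))                # False
print(asks_first("auto", flagged=True))  # True

# Removing both modes keeps the question for every site.
ask_everywhere = {
    "builtinBrowserEnabled": True,
    "autoModeEnabled": False,
    "disableBypassPermissionsMode": True,
}
print(json.dumps(ask_everywhere, indent=2))
```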

In tasks and Code sessions, Claude Desktop keeps the password, one-time code, card, and Social Security number fields that it recognizes out of Claude's screenshots and page reads. This protection requires Claude Desktop 6.28899.2 or later in tasks, and Claude Desktop 18.35363.0 or later in Code sessions. In a Code session, Claude still sees these fields on a `localhost` page and in a local file. A script that Claude runs on a page can still read such a field.

Where [**Auto mode**](/docs/third-party/claude-desktop/configuration#automodeenabled) is available, its safety classifier reviews actions such as clicks, drags, and typing on a site, and can block them. The permission mode changes this review:

* **In bypass permissions mode**: in Claude Desktop 20.24353.0 or later, Claude's actions on a site run without a review. Claude Desktop doesn't ask for the user's approval in place of the review, even where Auto mode is turned off. To remove bypass permissions mode, set [`disableBypassPermissionsMode`](/docs/third-party/claude-desktop/configuration#disablebypasspermissionsmode) to `true`. Earlier versions stop reviewing these actions when Claude Code's built-in safety check [ends](/docs/third-party/claude-desktop/gateway-auto-mode#keep-auto-mode-working-after-the-built-in-safety-check-ends).
* **In Manual, Accept edits, and Auto mode**: after the built-in safety check ends, where Auto mode is available, [your model provider does the review](/docs/third-party/claude-desktop/gateway-auto-mode). An action that doesn't get a review waits for the user's approval or doesn't run.

  If [`builtinBrowserDefaultDomainPolicy`](/docs/third-party/claude-desktop/configuration#builtinbrowserdefaultdomainpolicy) is `block`, some actions in **Manual** and **Accept edits** mode can run without a review on the sites listed in [`builtinBrowserAllowedDomains`](/docs/third-party/claude-desktop/configuration#builtinbrowseralloweddomains).
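
These review rules can be sketched as a lookup of who reviews an action. The sketch leaves out the exception for allowed sites under `block`. The function name and mode labels are hypothetical.

```python
from typing import Optional


# Hypothetical helper: who reviews Claude's clicks, drags, and typing, or None.
def reviewer(mode: str, version: tuple[int, ...], auto_available: bool,
             check_ended: bool) -> Optional[str]:
    if not auto_available:
        return None  # The classifier comes with Auto mode.
    if mode == "bypass":
        if version >= (20, 24353, 0) or check_ended:
            return None
        return "safety classifier"
    # Manual, Accept edits, and Auto mode.
    return "model provider" if check_ended else "safety classifier"


print(reviewer("bypass", (20, 24353, 0), True, False))  # None
print(reviewer("manual", (20, 24353, 0), True, True))   # model provider
```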

Pages load directly from the user's device, so your network's proxy, firewall, and DNS filtering apply to them. Sign-ins and cookies from the pane stay in the app's own browser storage on the device, separate from the user's other browsers. Tasks keep them until the user clicks **Clear browsing data** in the pane's menu.

In Claude Desktop 20.10192.0 or later, **Keep cookies** in the pane's menu is **Shared** by default for Code sessions. Code sessions then use the same saved sign-ins and cookies as tasks, and keep them after the app quits. A user who signed in to a website in a task is also signed in to that website in Code, and the other way round. Users can select another value:

* **Per session**: each Code session keeps its own sign-ins and cookies
* **Until quit**: the app clears the sign-ins and cookies of Code sessions when it quits. This value is the default in a [HIPAA-ready](https://support.claude.com/en/articles/13296973-hipaa-ready-enterprise-plans) organization on the [Enterprise Admin Console](/docs/third-party/claude-desktop/admin-console). Before Claude Desktop 20.10192.0, it is the default for every user.

In Claude Desktop 20.3155.0 or later, the app also keeps the following on the device, encrypted, except in a [HIPAA-ready](https://support.claude.com/en/articles/13296973-hipaa-ready-enterprise-plans) organization on the [Enterprise Admin Console](/docs/third-party/claude-desktop/admin-console):

* **Open tabs of a Code session**: the tabs come back when the user opens the session's pane again within 7 days. The app keeps them under the default **Keep cookies** setting, but not after the user selects **Until quit**.
* **Visited addresses**: while **Keep cookies** is **Shared**, the address box in **Code** suggests pages that the user visited in the last 30 days. If [`codeSessionRetentionDays`](/docs/third-party/claude-desktop/configuration#codesessionretentiondays) is shorter, the app deletes the addresses after that period.

The app deletes the saved tabs and addresses after you turn off the built-in browser. Some sign-in methods, such as AWS SSO or an API key, don't tell the app who the user is. When a user of such a method signs out of Claude Desktop, the app deletes the saved tabs and addresses, along with the pane's sign-ins and cookies.
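
How long visited addresses stay on the device depends on the version, the organization type, the **Keep cookies** value, and `codeSessionRetentionDays`. This sketch works through that calculation with hypothetical function names, and it assumes that a result of 0 means the app keeps no addresses.

```python
from typing import Optional


# Hypothetical helper: the user's choice wins over the default.
def keep_cookies(version: tuple[int, ...], hipaa: bool, choice: Optional[str] = None) -> str:
    if choice is not None:
        return choice
    return "Until quit" if hipaa or version < (20, 10192, 0) else "Shared"


# Hypothetical helper. Assumption: 0 means no addresses are kept.
def address_days(version: tuple[int, ...], hipaa: bool, choice: Optional[str] = None,
                 session_retention_days: Optional[int] = None) -> int:
    if hipaa or version < (20, 3155, 0):
        return 0
    if keep_cookies(version, hipaa, choice) != "Shared":
        return 0
    if session_retention_days is None:
        return 30
    return min(30, session_retention_days)  # The shorter period applies.


print(address_days((20, 24353, 0), False))                             # 30
print(address_days((20, 24353, 0), False, session_retention_days=14))  # 14
```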

### Secure sign-in form and CAPTCHA card

In Claude Desktop 20.3155.0 or later, Claude can show these in a task when a site needs the user:

* **[Secure sign-in form](/docs/cowork/built-in-browser#secure-sign-in-form)**: the user types a password or a one-time code for the site in the form, and Claude Desktop enters it on the site. The form is designed to keep what the user types out of the conversation with Claude, but it doesn't remove every risk: if a site shows what the user entered, Claude may be able to read it. Claude Desktop holds what the user types only in memory, and doesn't send it to Anthropic.
* **CAPTCHA card**: the card names the site that asks whether the user is human. The user selects **Go to the page** to complete the check, or **Dismiss** to have Claude leave the check alone.

The secure sign-in form needs Claude Desktop on macOS or Windows, and doesn't appear on every site. Where [`projectCoordinatorEnabled`](/docs/third-party/claude-desktop/configuration#projectcoordinatorenabled) is `true`, the form also doesn't appear in tasks that belong to a project. When the form doesn't appear, users sign in on the site in the **Browser** pane.

Neither the form nor the card has a setting of its own. Both come with the built-in browser. If Claude in Chrome is on too, Claude can also show the secure sign-in form for a site in the user's own browser, once the user's extension is a version that supports the form.

### Let Claude find sign-in codes

In Claude Desktop 20.10192.0 or later, you can let Claude look for a one-time sign-in code in the user's connected apps, such as email, and offer the code on the [secure sign-in form](#secure-sign-in-form-and-captcha-card). To turn this on, set [`builtinBrowserSignInCodesEnabled`](/docs/third-party/claude-desktop/configuration#builtinbrowsersignincodesenabled) to `true` alongside `builtinBrowserEnabled`. Update your devices first, because an [earlier version doesn't recognize the key](/docs/third-party/claude-desktop/mdm#keys-that-an-earlier-version-does-not-recognize).

If you use the Enterprise Admin Console, don't set the key. Instead, [turn on the built-in browser](#manage-the-built-in-browser-from-the-enterprise-admin-console), and then turn on the **One-time sign-in codes** switch in the same section.

* **What the user does**: the form names where Claude found the code. The user selects **Fill in** to use the code, or **Type it instead**.
* **Where the code goes**: a code that Claude finds is part of the conversation, so the code goes to your inference provider and stays in the conversation's history on the device.
* **Where Claude offers no code**: on the sites of banks and payment services that Claude Desktop recognizes, on the sign-in pages of Google, Apple, Microsoft, Okta, Auth0, and GitHub, and in scheduled runs
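
One way to avoid sending the key to devices that don't recognize it is to add it only after the oldest device has updated. This is a minimal sketch for a JSON configuration; the function name and the list of device versions are hypothetical.

```python
import json


# Hypothetical helper: adds the key only when every device recognizes it.
def sign_in_code_config(versions: list[tuple[int, ...]]) -> dict:
    config = {"builtinBrowserEnabled": True}
    if min(versions) >= (20, 10192, 0):
        config["builtinBrowserSignInCodesEnabled"] = True
    return config


# Hypothetical device versions; the second one is too old for the key.
devices = [(20, 12914, 0), (20, 3155, 0)]
print(json.dumps(sign_in_code_config(devices)))  # {"builtinBrowserEnabled": true}
```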

### Let users import cookies from another browser

In Claude Desktop 20.12914.0 or later, you can let users copy cookies from Chrome, Edge, Brave, or Firefox into the built-in browser, so that websites open already signed in. To turn this on, set [`builtinBrowserDataImportEnabled`](/docs/third-party/claude-desktop/configuration#builtinbrowserdataimportenabled) to `true` alongside `builtinBrowserEnabled`. The key is off until you set it, and isn't available in organizations managed from the [Enterprise Admin Console](/docs/third-party/claude-desktop/admin-console).

* **What the user does**: the user selects **Import cookies…** in the pane's menu, and chooses the browser and the websites. Every website is selected at first, including banking and email sites. From Chrome, Edge, and Brave, the websites' local storage is copied too, because some sites keep sign-ins there. On Windows, only Firefox's cookies can be imported.
* **What Claude can then do**: use those websites as the signed-in user, under your [site policy](#restrict-which-sites-claude-can-open) and the site safety check. The import can include the user's single sign-on session, which can open your other websites too. Sign-ins that would end when the other browser closes last 30 days in the built-in browser.
* **If you turn the key off later**: cookies that users imported stay until they expire or the user clicks **Clear browsing data**.
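
This sketch shows the two keys together and summarizes what an import copies for each browser and operating system. The function name and the lowercase labels are hypothetical.

```python
import json

config = {
    "builtinBrowserEnabled": True,
    "builtinBrowserDataImportEnabled": True,
}
print(json.dumps(config, indent=2))


# Hypothetical helper; browser is "chrome", "edge", "brave", or "firefox".
def importable(browser: str, os_name: str) -> list[str]:
    if browser == "firefox":
        return ["cookies"]
    if os_name == "windows":
        return []  # Only Firefox's cookies can be imported on Windows.
    return ["cookies", "local storage"]


print(importable("chrome", "macos"))    # ['cookies', 'local storage']
print(importable("chrome", "windows"))  # []
```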

### Restrict which sites Claude can open

[`builtinBrowserDefaultDomainPolicy`](/docs/third-party/claude-desktop/configuration#builtinbrowserdefaultdomainpolicy) decides whether Claude can open every site except the ones you block, or only the sites you allow. Under either value, a site that Anthropic's [site safety check](#site-safety-check) blocks stays blocked to Claude, even when `builtinBrowserAllowedDomains` lists it. The site policy and its lists don't apply to `localhost` or other loopback addresses.

| Value | Behavior |
| - | - |
| Unset or `allow` | Claude can open every site except the entries in [`builtinBrowserBlockedDomains`](/docs/third-party/claude-desktop/configuration#builtinbrowserblockeddomains) |
| `block` | Claude can open only the entries in [`builtinBrowserAllowedDomains`](/docs/third-party/claude-desktop/configuration#builtinbrowseralloweddomains), except the sites that `builtinBrowserBlockedDomains` lists |

This configuration lets Claude open only a documentation site and a wiki:

```json
{
  "builtinBrowserEnabled": true,
  "builtinBrowserDefaultDomainPolicy": "block",
  "builtinBrowserAllowedDomains": ["docs.example.com", "wiki.example.com", "*.wiki.example.com"]
}
```

A [bootstrap server](/docs/third-party/claude-desktop/bootstrap) and the Linux managed file use this JSON. For a macOS profile or the Windows registry, see [Value types](/docs/third-party/claude-desktop/configuration-format#value-types).

To keep the default `allow` policy and block specific sites instead, list them in `builtinBrowserBlockedDomains`, for example `["example.com", "*.example.org"]`.
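
As a minimal sketch, this script prints a full JSON configuration for that case. The domains are placeholders, and the policy is written out only for readability, because leaving it unset has the same effect.

```python
import json

config = {
    "builtinBrowserEnabled": True,
    "builtinBrowserDefaultDomainPolicy": "allow",  # Same as leaving it unset.
    # Placeholder domains; replace them with the sites you want to block.
    "builtinBrowserBlockedDomains": ["example.com", "*.example.org"],
}
print(json.dumps(config, indent=2))
```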

Write the lists by these rules:

* **Embedded pages**: if you use `block`, also list the sites that your allowed sites embed in a frame, such as a video player or a sign-in form, because a frame loads only from a site the policy allows
* **Images, styles, scripts, and data**: in Claude Desktop 20.3155.0 or later, a page in the pane loads these from any site that `builtinBrowserBlockedDomains` doesn't list, and the page's scripts can also send data to any such site. To limit both loading and sending to hosts that you name, list the hosts in [`allowedEgressHosts`](/docs/third-party/claude-desktop/configuration#allowedegresshosts).
  * Under `block` in Claude Desktop 20.12914.0 or later, pages can also still load from and send to the sites that you allow.
  * Under the `allow` policy, and under `block` in earlier versions, `allowedEgressHosts` also limits the sites that Claude can open.
  * In every case, `allowedEgressHosts` opens each listed host to Claude's shell commands and Web Fetch.
  * Before Claude Desktop 20.3155.0, `block` loads images, styles, scripts, and data only from sites the policy allows, so also list the hosts that serve them in `builtinBrowserAllowedDomains` until your devices update.
* **A site on both lists**: in Claude Desktop 19.9903.0 or later, a site in `builtinBrowserBlockedDomains` stays blocked under `block` too, even when an entry in `builtinBrowserAllowedDomains` covers it
* **Subdomains**: a hostname entry also covers its `www.` form but no other subdomain, and a `*.` wildcard covers every subdomain but not the bare domain
* **Public suffixes**: in `builtinBrowserAllowedDomains`, the app ignores a wildcard on a public suffix, such as `*.co.uk` or `*.github.io`, so list each site by its own hostname. The [configuration reference](/docs/third-party/claude-desktop/configuration#builtinbrowseralloweddomains) lists the full entry format.
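
The subdomain and precedence rules can be sketched as a small matcher for testing your lists. It assumes Claude Desktop 19.9903.0 or later and lowercase hostnames, and it leaves out public suffixes, loopback addresses, the site safety check, and `allowedEgressHosts`. The function names are hypothetical.

```python
# Hypothetical helpers. Assumptions: 19.9903.0 or later, lowercase hostnames.
def covers(entry: str, host: str) -> bool:
    if entry.startswith("*."):
        # "*.example.org" matches names ending in ".example.org", not the bare domain.
        return host.endswith(entry[1:])
    return host in (entry, "www." + entry)  # The hostname and its www. form.


def can_open(host: str, policy: str, allowed: list[str], blocked: list[str]) -> bool:
    if any(covers(entry, host) for entry in blocked):
        return False  # The blocked list wins under either policy.
    if policy == "block":
        return any(covers(entry, host) for entry in allowed)
    return True


allowed = ["docs.example.com", "wiki.example.com", "*.wiki.example.com"]
print(can_open("team.wiki.example.com", "block", allowed, []))  # True
print(can_open("api.docs.example.com", "block", allowed, []))   # False
```

This is why the earlier configuration lists both `wiki.example.com` and `*.wiki.example.com`: each entry covers names that the other doesn't.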

The site policy restricts Claude, not the user. A user can still type a blocked site's address and open the page. The pane then shows the banner "This site is blocked by your organization's policy" and Claude's tools stay off on that page. Under `block`, frames on that page load only from the page's own site and from sites the policy allows, so parts of the page can be missing.

If [`allowedEgressHosts`](/docs/third-party/claude-desktop/configuration#allowedegresshosts) lists specific hosts, it also limits the built-in browser. Under the default `allow` policy, Claude can open only sites on that list. Under `block`, in Claude Desktop 20.12914.0 or later, Claude can open every site in `builtinBrowserAllowedDomains`, even one that `allowedEgressHosts` leaves out. In earlier versions, a site must be on both lists. Before your devices update, remove each site that Claude must not open from `builtinBrowserAllowedDomains`, or add it to `builtinBrowserBlockedDomains`.

`allowedEgressHosts` also limits what pages load and send, as the rule on images, styles, scripts, and data above says. A link, button, form, or script on an allowed page can still reach a site you've blocked, including a site that `allowedEgressHosts` leaves out. Claude Desktop doesn't check some connections that a page's scripts open, so enforce the limit at your firewall or proxy too.

Entries that are [objects](/docs/third-party/claude-desktop/web-tools#open-public-pages-or-package-sites) don't count here: if every entry is an object, the list doesn't limit the built-in browser. To make such a list allow no site, also add the entry `"none.invalid"`. Under `block` in Claude Desktop 20.12914.0 or later, that entry doesn't close the sites in `builtinBrowserAllowedDomains`, so also empty that list.

On a [Claude apps gateway](https://code.claude.com/docs/en/claude-apps-gateway), and before Claude Desktop 19.28495.0, use the key's [earlier name](/docs/third-party/claude-desktop/configuration#earlier-names-of-six-keys), `coworkEgressAllowedHosts`, because an earlier version of Claude Desktop ignores the newer name and then doesn't limit the browser to your hosts.
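
Before an update to Claude Desktop 20.12914.0, a sketch like this one can list the allowed sites that `allowedEgressHosts` keeps closed today under `block`. It compares entries as exact strings, so review wildcards by hand. An earlier version that ignores object entries reads a list of only objects as empty, so pass an empty list for those devices. The function name and domains are hypothetical, and the empty object stands in for any object entry.

```python
# Hypothetical helper. Assumption: exact string comparison, no wildcard matching.
def opens_after_update(allowed: list[str], egress: list, blocked: list[str]) -> list[str]:
    hosts = {entry for entry in egress if isinstance(entry, str)}  # Skip object entries.
    if egress and not hosts:
        return []  # Every entry is an object, so the list doesn't limit the browser.
    return sorted(set(allowed) - hosts - set(blocked))


allowed = ["docs.example.com", "wiki.example.com"]
egress = ["docs.example.com", {}]  # {} is a placeholder for an object entry.
print(opens_after_update(allowed, egress, []))  # ['wiki.example.com']
```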

#### Flagged sites and private networks

The site policy also governs sites that the site safety check flags for confirmation rather than blocks. Under the default `allow` policy, Claude asks the user before each of its actions on such a site. Under `block`, listing the site in `builtinBrowserAllowedDomains` lets Claude work with it without asking before each action.

For a site on your private network, Claude Desktop still asks before each action, with these exceptions:

* **Allowed sites**: the user can stop these questions for a site by adding it under **Allowed sites** in **Settings > Desktop app** or **Settings > Code**. This works in Code sessions and in tasks that aren't threads of a project with a project chat, unless [`mcpPersistentAlwaysAllowEnabled`](/docs/third-party/claude-desktop/configuration#mcppersistentalwaysallowenabled) is `false`.
* **Threads of a project with a [project chat](/docs/third-party/claude-desktop/data-storage#project-chats)**: in Claude Desktop 20.12914.0 or later, the user can choose **Allow for this session** for a site with a private IPv4 address, a single-label name, or a name that ends in `.local`, `.lan`, `.intranet`, or `.home.arpa`. Claude then uses that site in that thread without asking for up to 24 hours or until the app quits, even while the user is away. Claude still asks before it runs a script of its own on the site, and on a page that embeds another site. This choice isn't offered where `mcpPersistentAlwaysAllowEnabled` is `false`.
* **Code sessions**: in Claude Desktop 19.28495.1 or later, a Code session on the device also stops asking about a site on your private network in two cases: after the user selects **Allow for this session**, and in bypass permissions mode. In both cases, the address must be a private IPv4 address, a single-label name such as `wiki`, or a name with an ending for local networks, such as `.local`, `.internal`, `.lan`, or `.intranet`. Neither case applies where `mcpPersistentAlwaysAllowEnabled` is `false`.
* **Always allow on the question**: in Claude Desktop 20.12914.0 or later, the question in a Code session on the device also offers **Always allow** for a site that has a public-looking name but leads only to private addresses, such as `staging.example.com`. After the user confirms the choice in a second window, Claude reads, clicks, and types on that site in Code sessions without asking, and in **Auto mode** also runs scripts there. The choice isn't offered, and an earlier choice doesn't apply, where `mcpPersistentAlwaysAllowEnabled` or `autoModeEnabled` is `false`. It might not be available in organizations managed from the [Enterprise Admin Console](/docs/third-party/claude-desktop/admin-console).

In a scheduled task's run, only the exception for a Code session in bypass permissions mode applies, and only after the user starts the run with **Run now**, sends it a message, or answers any of its prompts.
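
The address test for the **Code sessions** exception can be sketched as follows. The sketch assumes that "private IPv4 address" means the RFC 1918 ranges and uses only the four endings named above, although the app may accept others. The function name is hypothetical.

```python
import ipaddress

# Assumption: only the endings this page names; the app may accept others.
LOCAL_ENDINGS = (".local", ".internal", ".lan", ".intranet")
# Assumption: "private IPv4 address" means the RFC 1918 ranges.
PRIVATE_NETS = [ipaddress.ip_network(net)
                for net in ("10.0.0.0/8", "172.16.0.0/12", "192.168.0.0/16")]


# Hypothetical helper: True if the address fits the Code session exception.
def fits_code_exception(host: str) -> bool:
    try:
        ip = ipaddress.IPv4Address(host)
    except ValueError:  # Not an IPv4 address, so treat it as a name.
        single_label = "." not in host and ":" not in host
        return single_label or host.endswith(LOCAL_ENDINGS)
    return any(ip in net for net in PRIVATE_NETS)


print(fits_code_exception("wiki"))                 # True
print(fits_code_exception("staging.example.com"))  # False
```

A public-looking name such as `staging.example.com` fails this test even when it leads only to private addresses. That case falls under **Always allow on the question** instead.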

### Manage the built-in browser from the Enterprise Admin Console

If you manage the app from the [Enterprise Admin Console](/docs/third-party/claude-desktop/admin-console), you control the built-in browser from the console instead of with configuration keys:

1. In **Organization settings** on claude.ai, open the **Capabilities** page in the **Desktop 3P** section.
2. Under **Built-in browser**, turn on the **Allow the built-in browser** switch. The change takes effect when users restart Claude Desktop.
3. Allow `releases.claude.com` through your firewall for the [site safety check](#site-safety-check).
4. Under **Browser site permissions**, click **Manage site permissions** to choose whether Claude can act on every site except the ones you block, or only on the sites you allow, and add those sites in the same dialog. These are the same site permissions [Claude in Chrome](#claude-in-chrome) uses, and changes to them apply without a restart.

If Claude can act only on the sites you allow, review those sites before your devices update to Claude Desktop 20.12914.0 or later. From that version on, Claude can open them in the built-in browser even if your allowed egress hosts leave them out.

### File uploads from Code sessions

In Claude Desktop 19.39161.0 or later, Claude can upload a file from the device to a page in the built-in browser during a local Code session. If you use the Enterprise Admin Console, uploads might not be available to your users.

> [!WARNING]
>
> In **Auto mode** and bypass permissions mode, most uploads from the session's folders go ahead without the user's approval. In these modes, an upload from outside those folders needs the user's approval unless the safety classifier reviewed and allowed it.
>
> In every permission mode, most uploads from the session's folders to a `localhost` page go ahead without the user's approval.

You can limit uploads in these ways:

* **Which files**: set [`allowedWorkspaceFolders`](/docs/third-party/claude-desktop/configuration#allowedworkspacefolders). In every permission mode, Claude Desktop then refuses a file that is outside both the listed folders and the session's own folder.
* **Which sites**: [restrict which sites Claude can open](#restrict-which-sites-claude-can-open). The site lists don't limit uploads to `localhost`.
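
The folder rule can be sketched as a path check. Check the configuration reference for the exact format of `allowedWorkspaceFolders`. The function name and paths are hypothetical.

```python
from pathlib import Path


# Hypothetical helper.
def upload_refused(file: str, allowed_folders: list[str], session_folder: str) -> bool:
    path = Path(file).resolve()  # Collapses ".." and follows symlinks.
    roots = [Path(folder).resolve() for folder in [*allowed_folders, session_folder]]
    return not any(path.is_relative_to(root) for root in roots)


# Hypothetical paths.
folders = ["/srv/shared"]
session = "/srv/projects/site"
print(upload_refused("/srv/projects/site/logo.png", folders, session))  # False
print(upload_refused("/srv/private/keys.txt", folders, session))        # True
```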

## Site safety check

Claude in Chrome checks website addresses against Anthropic's site safety list, and the built-in browser checks public website addresses against that list. Anthropic retains basic Claude in Chrome safety check logs, which contain the user's account ID, IP address, and OS/Chrome version, and the timestamp of the request. These logs contain no URL, page content, or prompt content. For the built-in browser, the account ID is empty unless your organization uses the Enterprise Admin Console, because only a console-managed app sends the check as a signed-in user.

In Claude Desktop 20.24353.0 or later, the built-in browser doesn't send a site's address for the check if the site's name has no public domain, such as `wiki.acme.corp`, or if the device finds the site only at private IP addresses. The built-in browser does send the address of an internal site under a public domain, such as `wiki.example.com`, if the name has a public IP address or if the device can't look the name up, for example because the VPN is off or only your proxy knows the name.
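
This rule can be sketched as a decision on two inputs: whether the name has a public domain, and which addresses the device finds for it. The sketch takes both as arguments instead of looking them up, and it uses Python's `is_private` to test each address. The function name and IP addresses are hypothetical.

```python
import ipaddress


# Hypothetical helper for Claude Desktop 20.24353.0 or later.
def sends_address(has_public_domain: bool, resolved_ips: list[str]) -> bool:
    if not has_public_domain:
        return False  # For example, wiki.acme.corp.
    if not resolved_ips:
        return True  # The lookup failed, for example because the VPN is off.
    return not all(ipaddress.ip_address(ip).is_private for ip in resolved_ips)


# wiki.example.com with the VPN on, then off (hypothetical address).
print(sends_address(True, ["10.0.0.5"]))  # False
print(sends_address(True, []))            # True
```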

When a checked site is on Anthropic's site safety list, Anthropic also records the site's host name, its category on the list, whether the check was sent as a signed-in user, and the time. That record contains no account ID, organization ID, or IP address.