# Built-in connectors
Source: https://claude.com/docs/third-party/claude-desktop/built-in-connectors

MCP servers bundled inside Claude Desktop on 3P: which servers ship in the app, how built-in entries work, and where each one is documented

Claude Desktop ships copies of some MCP servers inside the app itself. A built-in server runs as a local process on the user's device and calls the data provider from the device, so no data or tokens pass through Anthropic's infrastructure. There is nothing to install or host on your side: a [`managedMcpServers`](/docs/third-party/claude-desktop/configuration#managedmcpservers) entry activates the server, and the app runs it.

What Claude reads becomes part of the conversation, which goes to your inference provider. See [Data handling by provider](/docs/third-party/claude-desktop/overview#data-handling-by-provider).

A built-in entry names the bundled server in a `server` field, in place of the `url`, `transport`, or `command` fields that remote and stdio entries use. An entry that mixes `server` with any remote or stdio field is rejected.
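
A minimal sketch of that rule, useful as a check before you deploy a configuration. The `check_entry` helper is hypothetical, not part of Claude Desktop. It tests only the three remote and stdio fields named above, and the app may reject others too.

```python
# Assumption: only the three fields named on this page. The app's list may be longer.
REMOTE_OR_STDIO_FIELDS = {"url", "transport", "command"}


def check_entry(entry: dict) -> str:
    """Hypothetical helper: classify an entry, or reject one that mixes field types."""
    if "server" not in entry:
        return "remote or stdio"
    # A built-in entry must not carry any remote or stdio field.
    conflicts = sorted(REMOTE_OR_STDIO_FIELDS.intersection(entry))
    if conflicts:
        raise ValueError(f"'server' cannot be combined with: {', '.join(conflicts)}")
    return "built-in"


print(check_entry({"server": "github"}))  # built-in
```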

## Available servers

| Server | `server` value | What Claude can reach | Setup guide |
| - | - | - | - |
| Microsoft 365 | `microsoft365` | Outlook mail and calendar, OneDrive, SharePoint, and Teams, through Microsoft Graph | [Connect to Microsoft 365, local connector](/docs/third-party/claude-desktop/connectors-m365-local) |
| Web search | `websearch` | Web search through Brave, Tavily, Exa, or a search endpoint you host | [Built-in web search](/docs/third-party/claude-desktop/web-tools#built-in-web-search) |
| GitHub | `github` | Repositories, issues, pull requests, and other GitHub data, on github.com or GitHub Enterprise Server | [Connect to GitHub, local connector](/docs/third-party/claude-desktop/connectors-github#local-connector) |
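
A sketch of how the `server` values in the table could be turned into entries. The `build_entries` helper is hypothetical. Each built-in server has its own fields, which its setup guide describes. The Microsoft 365 entry requires `tenantId` and `clientId`.

```python
import json

# The `server` values from the table above.
BUILT_IN_SERVERS = ("microsoft365", "websearch", "github")


def build_entries(servers: dict) -> list:
    """Hypothetical helper: build one entry per built-in server."""
    unknown = [s for s in servers if s not in BUILT_IN_SERVERS]
    if unknown:
        raise ValueError(f"not a built-in server: {', '.join(unknown)}")
    # Each entry holds the `server` value plus that server's own fields.
    return [{"server": s, **fields} for s, fields in servers.items()]


# Entries to add to `managedMcpServers`.
entries = build_entries({
    "microsoft365": {
        "name": "Microsoft 365",
        "tenantId": "DIRECTORY_TENANT_ID",
        "clientId": "APPLICATION_CLIENT_ID",
    },
})
print(json.dumps(entries, indent=2))
```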

> [!NOTE]
>
> In the in-app configuration window, the **Add server** menu lists built-in servers separately from remote templates. A remote template (Box, or the Microsoft 365 remote connector) only pre-fills the form for a server that runs outside the app.

## How built-in servers behave

All built-in servers work the same way:

* **Managed configuration only.** A built-in server activates only from a `managedMcpServers` entry. Users cannot add one themselves and cannot remove one you deploy.
* **Sign-in on the device.** Where the server needs user credentials (Microsoft 365 and GitHub), the user signs in from the app, and tokens are stored encrypted on the device. If users sign in to GitHub with [GitHub CLI](/docs/third-party/claude-desktop/connectors-github#sign-in-with-github-cli), GitHub CLI keeps the token instead. **Disconnect** in connector settings signs the user out of the connector, but not out of GitHub CLI. The web search server has no user sign-in, so you [supply the search key with a helper script](/docs/third-party/claude-desktop/web-tools#built-in-web-search).
* **Versioned with the app.** Each built-in server requires a Claude Desktop version that includes it. On older versions, the server is missing from the **Add server** menu, **Test this connection** reports that it is not included, and a deployed entry is dropped. The fix is to upgrade Claude Desktop.
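
The versioning rule can be sketched as a filter over deployed entries. The `split_entries` helper and the sample set of bundled servers are hypothetical, since this page doesn't list which version adds which server.

```python
def split_entries(entries: list, bundled: set) -> tuple:
    """Hypothetical helper: separate entries an app version keeps from those it drops."""
    kept, dropped = [], []
    for entry in entries:
        server = entry.get("server")
        # Only built-in entries depend on what the installed version bundles.
        if server is not None and server not in bundled:
            dropped.append(entry)
        else:
            kept.append(entry)
    return kept, dropped


# Hypothetical older version that doesn't include the GitHub server.
kept, dropped = split_entries(
    [{"server": "websearch"}, {"server": "github"}],
    bundled={"microsoft365", "websearch"},
)
print(dropped)  # [{'server': 'github'}]
```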

### Approvals for built-in tools

Each entry accepts the same per-tool [`toolPolicy`](/docs/third-party/claude-desktop/configuration#managedmcpservers) as any managed server:

* **No policy**: Claude asks the user before each call to a built-in write tool, with two exceptions: [a task in Auto mode](#write-tools-in-auto-mode), and, for most Microsoft 365 write tools in Claude Desktop 20.12914.0 or later, a Code session in Auto mode or bypass permissions mode. Other details depend on the version:
  * In Claude Desktop 19.28495.1 or later, the prompt in a task or a chat can also offer **Allow for this task**, which covers that tool until the user archives or deletes the task or quits Claude Desktop. In Claude Desktop 20.24353.0 or later, that approval can still apply after the user quits and reopens the app, for up to four hours after the user gave it, unless [`mcpPersistentAlwaysAllowEnabled`](/docs/third-party/claude-desktop/configuration#mcppersistentalwaysallowenabled) is `false`.
  * In Claude Desktop 20.3155.0 or later, Claude uses the Microsoft 365 connector's read-only tools [without asking the user](/docs/third-party/claude-desktop/configuration#read-only-tools-that-run-without-a-prompt) in the Claude tab.
  * In Claude Desktop 20.12914.0 or later, [approvals for most Microsoft 365 write tools can last longer](/docs/third-party/claude-desktop/connectors-m365-local-permissions#approvals-that-last-for-write-tools).
* **`"ask"`**: Claude asks before every call to the tool.
* **`"allow"` for `"*"` or a wildcard**: a wildcard such as `outlook_*` doesn't cover any write tool that asks by default. `"*"` does cover those tools, with two exceptions: a small set of irreversible GitHub actions, such as merging a pull request, and the Microsoft 365 tools that send mail, post in Teams, or create or change an event. To have Claude use one of those excepted tools without asking, set `"allow"` under the tool's exact name, as the [GitHub](/docs/third-party/claude-desktop/connectors-github#approvals-for-github-write-tools) and [Microsoft 365](/docs/third-party/claude-desktop/connectors-m365-local-permissions#approvals-for-send-tools) pages describe.
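
A minimal sketch of when an `"allow"` key covers a tool, following the rules above. The `allow_covers` helper, its flags, and the tool name are hypothetical, and glob-style matching for wildcards is an assumption.

```python
from fnmatch import fnmatchcase


def allow_covers(key: str, tool: str, asks_by_default: bool, exact_name_only: bool) -> bool:
    """Hypothetical helper: does an "allow" entry under `key` apply to `tool`?

    exact_name_only marks the irreversible GitHub actions and the Microsoft 365
    tools that send mail, post in Teams, or create or change an event.
    """
    if key == tool:
        return True  # An exact name covers the tool.
    if key == "*":
        return not exact_name_only  # "*" skips the excepted tools.
    if asks_by_default:
        return False  # Narrower wildcards skip write tools that ask by default.
    return fnmatchcase(tool, key)  # Assumption: glob-style matching.


# "outlook_example_send" is a hypothetical tool name.
for key in ("outlook_*", "*", "outlook_example_send"):
    print(key, allow_covers(key, "outlook_example_send", True, True))
# outlook_* False
# * False
# outlook_example_send True
```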

### Write tools in Auto mode

In Claude Desktop 19.39161.1 or later, when a task runs in [Auto mode](/docs/third-party/claude-desktop/configuration#automodeenabled), the safety classifier decides whether each call to a built-in write tool goes ahead, and the user sees no prompt. In Claude Desktop 20.12914.0 or later, this also applies to most Microsoft 365 write tools in a Code session in Auto mode, which is the mode that new Code sessions start in by default. The classifier also decides in a scheduled task's run in the Claude tab, on calls that the task's subagents make, and on the irreversible GitHub actions, such as merging a pull request. Versions before 19.39161.0 ask the user before each call in Auto mode too.
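
If you check devices against these thresholds, a sketch like the following may help. It assumes that versions are three dot-separated integers ordered part by part. The `at_least` helper is hypothetical.

```python
def at_least(installed: str, minimum: str) -> bool:
    """Hypothetical helper: compare versions numerically, part by part."""
    # Assumption: every version part is a plain integer.
    def parse(version: str) -> tuple:
        return tuple(int(part) for part in version.split("."))

    return parse(installed) >= parse(minimum)


installed = "20.3155.0"
print(at_least(installed, "19.39161.1"))  # True: the classifier decides in tasks
print(at_least(installed, "20.12914.0"))  # False: below the Code session threshold
print(installed >= "20.12914.0")          # True: string comparison gives the wrong order
```

The last line shows why the helper parses integers: as text, `3155` sorts after `12914`.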

To have Claude ask the user before every call to a tool in Auto mode, set that tool to `"ask"` in `toolPolicy` before devices update to a version where the classifier decides. If `toolPolicy` has no entry that covers the tool, Claude still asks the user in Auto mode in these cases:

* The call is to a GitHub tool in a Code session, including a scheduled task's run in the Code tab. Before Claude Desktop 20.12914.0, Claude also asks before calls to Microsoft 365 write tools in a Code session.
* In Claude Desktop 20.12914.0 or later, the user set the tool to [**Always ask**](/docs/third-party/claude-desktop/configuration#tools-with-no-policy-entry).
* The tool is one of the eleven [Microsoft 365 tools that ask in Auto mode](/docs/third-party/claude-desktop/connectors-m365-local-permissions#grant-write-scopes).

Claude Desktop [refuses a mod's own calls](/docs/third-party/claude-desktop/code-mods#tool-calls-that-a-mod-makes) to built-in write tools in Auto mode too, unless `toolPolicy` allows the tool.
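
The Auto mode rules for a built-in write tool can be sketched as one decision, for Claude Desktop 20.12914.0 or later. The `auto_mode_outcome` helper, its parameters, and its return labels are hypothetical. The sketch leaves out GitHub's `pull_request_review_write`, which asks before every call whatever `toolPolicy` says.

```python
from typing import Optional


def auto_mode_outcome(
    server: str,
    policy: Optional[str] = None,     # "allow" or "ask" if a toolPolicy entry covers the tool.
    in_code_session: bool = False,
    user_always_ask: bool = False,    # The user set the tool to Always ask.
    asks_in_auto_mode: bool = False,  # One of the eleven Microsoft 365 tools.
    from_mod: bool = False,
) -> str:
    """Hypothetical helper: who decides a write-tool call in Auto mode."""
    if policy == "allow":
        return "allowed by policy"
    if from_mod:
        return "refused"  # A mod's own call needs toolPolicy to allow the tool.
    if policy == "ask":
        return "ask user"
    # No policy entry covers the tool: check the cases that still prompt.
    if (server == "github" and in_code_session) or user_always_ask or asks_in_auto_mode:
        return "ask user"
    return "classifier decides"


print(auto_mode_outcome("github"))                        # classifier decides
print(auto_mode_outcome("github", in_code_session=True))  # ask user
print(auto_mode_outcome("microsoft365", from_mod=True))   # refused
```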