# Chat in Claude Desktop on 3P
Source: https://claude.com/docs/third-party/claude-desktop/chat

What Chat can and cannot do in Claude Desktop on 3P, and how to configure it

> [!NOTE]
>
> [Unified Claude](/docs/third-party/claude-desktop/unified-claude) is [on by default](/docs/third-party/claude-desktop/unified-claude#enabling-unified-claude) in current versions of Claude Desktop, and tasks are on with it, even where `coworkTabEnabled` is `false`. With Unified Claude on, a message sent from the home screen starts a task. On [some devices with an earlier version](/docs/third-party/claude-desktop/unified-claude#what-users-see-with-unified-claude) of Claude Desktop, the message starts a Chat conversation instead.

Chat in Claude Desktop on third-party (3P) is a conversational surface for quick questions and drafting. Unlike [tasks](/docs/cowork/overview) and [Code](/docs/third-party/claude-desktop/code) sessions, which have access to folders you grant and a code-execution environment, a Chat conversation gives Claude a deliberately small set of tools. Claude can use the capabilities listed under [What a Chat conversation can reach](#what-a-chat-conversation-can-reach), and nothing else on the machine.

Chat conversations run against your configured inference provider, and their history is stored on the user's device. What Claude reads becomes part of the conversation, which goes to your inference provider. See [Data handling by provider](/docs/third-party/claude-desktop/overview#data-handling-by-provider). Nothing is synced to a server, and there is no server-side index of past conversations. See [User identity and local data](/docs/third-party/claude-desktop/data-storage#chat-conversations) for exactly what is written where and what can leave the device.

## What a Chat conversation can reach

| Capability | Scope |
| - | - |
| Web search | Same options as tasks and Code sessions, and the same approval rules as tasks; depends on your provider or a configured search server. See [Web search](/docs/third-party/claude-desktop/web-tools#web-search). |
| Web fetch | Runs in the app on the device, never inside a sandbox. Every fetch is checked against `allowedEgressHosts`; with no allowlist configured, fetch is disabled. If you [route Web Fetch through your own MCP server](/docs/third-party/claude-desktop/web-tools#route-web-fetch-through-your-own-mcp-server), that server fetches instead and the allowlist doesn't apply. See [Web fetch](/docs/third-party/claude-desktop/web-tools#web-fetch). |
| Attached files | Read-only access to files the user attaches to the conversation. |
| Memory | For a conversation inside a project, that project's [memory](/docs/third-party/claude-desktop/data-storage#memory): Claude can read, add to, and update the notes that chats and tasks in that project share. In Claude Desktop 20.3155.0 or later, Claude can also read, add to, and update the user's memory in a conversation outside a project, and tasks outside a project share those notes. In Claude Desktop 20.10192.0 or later, projects [share memory](/docs/third-party/claude-desktop/data-storage#project-memory) by default: Claude can also read, but not change, the user's memory in a conversation inside a project, and the projects' memory in a conversation outside a project. In Claude Desktop 20.12914.0 or later, Claude can also delete a note that it can update, when the user asks it to [forget something](/docs/third-party/claude-desktop/data-storage#memory-controls-for-users). Not used while memory is paused, though a conversation that is already open [doesn't always stop at once](/docs/third-party/claude-desktop/data-storage#memory-controls-for-users). In Claude Desktop 20.24353.0 or later, a conversation that begins during a pause uses memory once the user turns memory back on. Not used for conversations outside a project before Claude Desktop 20.3155.0 or in Claude for Government. |
| Project folders | For a conversation inside a project, read-only access to folders added to the project in Claude Desktop. Claude can list and read files in them. See [Project folders in Chat](#project-folders-in-chat). |
| Earlier chats and tasks | In Claude Desktop 19.56994.0 or later, Claude can search and read the user's other chats and tasks on the device without asking first. See [Access between chats and tasks](/docs/third-party/claude-desktop/data-storage#access-between-tasks), which also says how to turn this off. |
| Live artifacts, designs, and slide decks | Claude can make live artifacts (interactive pages) and, where you [turn on Design and Slides](/docs/third-party/claude-desktop/design-and-slides#turn-on-design-and-slides), designs and slide decks. In Claude Desktop 20.3155.0 or later, Claude can also list, read, and change those that other chats and tasks made on the device. See [Access between chats and tasks](/docs/third-party/claude-desktop/data-storage#access-between-tasks). |
| Scratch directory | A per-conversation working directory where Claude can create and edit files (documents, data files, HTML artifacts) and offer them to the user for download or preview. |
| Managed MCP servers | The servers you provision via [`managedMcpServers`](/docs/third-party/claude-desktop/configuration#managedmcpservers) are available in Chat with the same [tool permissions and approvals](/docs/third-party/claude-desktop/configuration#tool-permissions-for-managed-mcp-servers) as tasks. A plugin's [mod](/docs/third-party/claude-desktop/code-mods#what-a-mod-can-do-without-approval) can skip the prompt when it calls a tool that has no policy. The [built-in web search](/docs/third-party/claude-desktop/web-tools#built-in-web-search) runs without a prompt. In Claude Desktop 20.3155.0 or later, [some read-only tools](/docs/third-party/claude-desktop/configuration#read-only-tools-that-run-without-a-prompt) also run without a prompt. |
| Remote MCP servers in plugins | In a conversation that loads the plugin, Claude can use a remote MCP server that a marketplace plugin or a user-added plugin bundles. If the server requires OAuth sign-in, the user signs in first. See [Remote MCP servers in plugins](/docs/third-party/claude-desktop/plugin-mcp-servers). |
| Clarifying questions | Claude can present multiple-choice questions to the user (the `AskUserQuestion` tool). |
| Charts, diagrams, and question forms | Claude can draw them in the conversation. A drawing's frame can reach at most a few public library sites, each only if [`allowedEgressHosts`](/docs/third-party/claude-desktop/configuration#allowedegresshosts) allows the site. A click in a drawing can open a web link. See [Drawings and charts in conversations](/docs/third-party/claude-desktop/telemetry#drawings-and-charts-in-conversations). |
| Skills and plugin hooks | [User-created skills](/docs/third-party/claude-desktop/extensions#controlling-user-extensions) and skills from [organization plugins](/docs/third-party/claude-desktop/organization-plugins), [plugin marketplaces](/docs/third-party/claude-desktop/plugin-marketplaces), and [user-added plugins](/docs/third-party/claude-desktop/extensions#user-extensions) are available in Chat, including as slash commands. Hooks from those plugins also run in chats as they do in tasks, as described under [Plugin hooks](/docs/third-party/claude-desktop/hooks#plugin-hooks). Plugin sub-agents do not run in Chat, and a skill that runs scripts needs [advanced file analysis](#advanced-file-analysis). In Chat, skills require Claude Desktop 1.44121.4 or later, and plugin hooks require 1.52386.0 or later. |
| Code execution | When [advanced file analysis](#advanced-file-analysis) is on, Claude can additionally run code in a local sandbox against attached files and, inside a project, files in the project's folders. See [Sandbox network access](#sandbox-network-access). |
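
The Memory row combines several version thresholds. This minimal sketch restates them as one function, so you can look up what a given version allows. It models the table and is not the app's code. The function, parameter, and store names are hypothetical. It leaves out Claude for Government, and it treats a pause as taking effect immediately.

```python
def parse_version(text):
    """Turn "20.3155.0" into (20, 3155, 0) so versions compare numerically."""
    return tuple(int(part) for part in text.split("."))


def memory_access(version, in_project, paused=False, sharing=True):
    """Hypothetical model: map each memory store to the actions Claude has on it."""
    v = parse_version(version)
    if paused:
        # Simplification: an open conversation doesn't always stop at once.
        return {}
    if not in_project and v < (20, 3155, 0):
        return {}

    own, other = ("project", "user") if in_project else ("user", "projects")
    access = {own: {"read", "add", "update"}}
    if v >= (20, 12914, 0):
        access[own].add("delete")  # only when the user asks Claude to forget
    if sharing and v >= (20, 10192, 0):
        access[other] = {"read"}  # shared memory is read-only
    return access


print(sorted(memory_access("20.10192.0", in_project=True)))  # ['project', 'user']
```

The versions are compared as tuples of integers because a string comparison would sort `20.3155.0` after `20.10192.0`.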

`disabledBuiltinTools` and `builtinToolPolicy` apply in Chat the same way they do in tasks and Code sessions, except that an entry for a web tool can [leave Code out, or cover Code alone](/docs/third-party/claude-desktop/web-tools#disabling-web-tools). For example, adding `"WebFetch"` to `disabledBuiltinTools` removes web fetch from Chat conversations too, unless you [route Web Fetch through your own MCP server](/docs/third-party/claude-desktop/web-tools#route-web-fetch-through-your-own-mcp-server).
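
As a rough sketch, the settings that affect web fetch in Chat combine in the following order. The function name, the return labels, and the example hosts are hypothetical. The sketch covers allowlist entries that are host names, `*.` wildcards, or `"*"`.

```python
def host_allowed(host, entries):
    """True if an allowedEgressHosts entry matches the host."""
    for entry in entries:
        if entry == "*" or entry == host:
            return True
        # *.example.com matches a.example.com and a.b.example.com, but not example.com.
        if entry.startswith("*.") and host.endswith(entry[1:]):
            return True
    return False


def web_fetch_outcome(config, host, routed_through_mcp=False):
    """Hypothetical model of what happens to one web fetch in Chat."""
    if routed_through_mcp:
        # Your MCP server fetches instead, and the allowlist doesn't apply.
        return "mcp-server"
    if "WebFetch" in config.get("disabledBuiltinTools", []):
        return "disabled"
    allowed = config.get("allowedEgressHosts")
    if allowed is None:
        # With no allowlist configured, fetch is disabled.
        return "disabled"
    return "fetched-by-app" if host_allowed(host, allowed) else "blocked"


# docs.example.com is a hypothetical host.
config = {"allowedEgressHosts": ["docs.example.com"]}
print(web_fetch_outcome(config, "docs.example.com"))   # fetched-by-app
print(web_fetch_outcome(config, "other.example.com"))  # blocked
```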

### Project folders in Chat

For a conversation inside a project, Claude can list and read files in folders added to the project in Claude Desktop, but can't change them.

* **Folders the user adds.** To have Claude read a folder, the user adds it to the project in Claude Desktop and starts a new conversation. For a folder that an [import](/docs/third-party/claude-desktop/import) put on the project, or that was on the project before Chat could read folders, the user adds it to the project again. For the steps, see [Make an imported project folder readable in Chat](/docs/third-party/claude-desktop/import#make-an-imported-project-folder-readable-in-chat).
* **Folders you allow.** If you set [`allowedWorkspaceFolders`](/docs/third-party/claude-desktop/configuration#allowedworkspacefolders), the list also limits which of a project's folders Claude reads.
* **Files the user adds.** In Claude Desktop 20.3155.0 or later, users can add files to a project on its page. The app keeps these files in a folder that it creates under `~/Claude/Projects/` and adds to the project. If you set `allowedWorkspaceFolders` and the list doesn't allow that folder, Claude Desktop 20.24353.0 or later keeps the files [in a folder on the list](/docs/third-party/claude-desktop/local-access#workspace-folder-allowlist).
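
The first two rules act as successive filters on a project's folders. This minimal sketch shows one way to read them. The function name, the `added_in_desktop` flag, and the paths are hypothetical. `allowedWorkspaceFolders` is a list of objects, each with a `path`, and each entry also allows its subfolders.

```python
from pathlib import PurePosixPath


def readable_folders(project_folders, allowed_workspace_folders=None):
    """Hypothetical model. project_folders maps a path to added_in_desktop (bool)."""
    readable = []
    for folder, added_in_desktop in project_folders.items():
        if not added_in_desktop:
            continue  # for example, an imported folder the user hasn't added again
        if allowed_workspace_folders is not None:
            path = PurePosixPath(folder)
            roots = [PurePosixPath(entry["path"]) for entry in allowed_workspace_folders]
            # An entry allows its folder, and subfolders are included.
            if not any(path == root or root in path.parents for root in roots):
                continue
        readable.append(folder)
    return readable


# Hypothetical paths.
project = {
    "/Users/sam/work/reports": True,
    "/Users/sam/work/imported": False,
    "/Users/sam/personal": True,
}
print(readable_folders(project, [{"path": "/Users/sam/work"}]))  # ['/Users/sam/work/reports']
```

Comparing path components rather than string prefixes keeps an entry such as `/Users/sam/work` from matching `/Users/sam/work-old`.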

## What a Chat conversation cannot do

In a Chat conversation, Claude can read [the folders added to a project](#project-folders-in-chat) and, in Claude Desktop 19.56994.0 or later, [the user's earlier chats and tasks](/docs/third-party/claude-desktop/data-storage#access-between-tasks). Apart from that access, Claude cannot:

* **Read or write the filesystem** beyond the conversation's own uploads and scratch directories, its own transcript and saved tool results (read-only), the [memory](/docs/third-party/claude-desktop/data-storage#memory) that the conversation uses, and [live artifacts, designs, and slide decks](/docs/third-party/claude-desktop/data-storage#access-between-tasks), which Claude can change only with its artifact tools. The tool for requesting folder access is removed, and the app refuses folder grants to a Chat conversation even when requested through internal interfaces.
* **Run code on the host.** There is no shell access. With advanced file analysis off, the sandbox VM is never started for Chat; with it on, code runs only inside the sandbox described under [Advanced file analysis](#advanced-file-analysis), never on the host itself.
* **Run in auto mode.** Chat conversations always run in the default permission mode. Auto mode and other reduced-supervision modes are rejected for Chat regardless of `autoModeEnabled`.
* **Create, run, or list scheduled tasks** before Claude Desktop 20.24353.0. In Claude Desktop 20.24353.0 or later, Claude can list them and, if the user approves each step, create, change, run, and delete them.
* **Escalate into an agentic session.** The tools that launch Code sessions or dispatch background agent tasks are removed. When a request needs capabilities Chat doesn't have, Claude says so and suggests starting a task instead.
* **Read Code sessions.** Claude can search and read the user's [earlier chats and tasks](/docs/third-party/claude-desktop/data-storage#access-between-tasks), but not Code sessions. Before Claude Desktop 19.56994.0, Claude can't read other chats and tasks either.

The app enforces these restrictions on Claude, not only in the UI. Some of them don't apply to a plugin that the conversation loads: its [hooks and mods](/docs/third-party/claude-desktop/data-storage#chat-conversations) run on the device as the user.
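
Some of these restrictions hold in every version, and others depend on the version. This sketch separates the two groups. The action names and the function are hypothetical labels, not tool names from the app, and it assumes that no admin setting has turned off access to earlier chats and tasks.

```python
# Hypothetical labels for actions that Chat refuses in every version.
ALWAYS_DENIED = {
    "request_folder_access",
    "run_code_on_host",
    "auto_mode",
    "launch_code_session",
    "dispatch_background_agent",
    "read_code_sessions",
}

# First version in which each version-gated action is available.
MIN_VERSION = {
    "read_other_chats_and_tasks": (19, 56994, 0),  # assumes it isn't turned off
    "list_scheduled_tasks": (20, 24353, 0),
    "change_scheduled_tasks": (20, 24353, 0),  # create, change, run, delete
}

NEEDS_APPROVAL = {"change_scheduled_tasks"}


def chat_decision(action, version):
    """Return "denied", "ask", or "allowed" for one of the actions above."""
    if action in ALWAYS_DENIED or version < MIN_VERSION[action]:
        return "denied"
    return "ask" if action in NEEDS_APPROVAL else "allowed"


print(chat_decision("change_scheduled_tasks", (20, 24353, 0)))  # ask
```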

## Advanced file analysis

Without advanced file analysis, Chat can read attached files only in the formats Claude understands natively. With it, Claude can also run code against attachments and, inside a project, against files in [the project's folders](#project-folders-in-chat). This is useful for spreadsheets, PowerPoint files, and other formats that need parsing, and for inline analysis of attached data.

On a device that can run Claude's virtual machine, [Unified Claude](/docs/third-party/claude-desktop/unified-claude) turns on advanced file analysis, even where [`chatAdvancedFileAnalysisEnabled`](#configuration) is `false`. Advanced file analysis uses the same shell tool as a task's sandbox, so adding `"Bash"` to `disabledBuiltinTools` disables it. Running it requires the sandbox VM bundle, which the app downloads from Anthropic unless you deployed the offline installer (see [Always required hosts](/docs/third-party/claude-desktop/firewall#always-required-hosts)).
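
These conditions, together with the keys under [Configuration](#configuration), can be sketched as a single check. The function and its boolean parameters are hypothetical.

```python
def can_run_file_analysis(config, unified_claude_on, device_runs_vm, vm_bundle_present):
    """Hypothetical model of whether advanced file analysis can run in Chat."""
    if "Bash" in config.get("disabledBuiltinTools", []):
        return False  # analysis uses the same shell tool as a task's sandbox
    if not (device_runs_vm and vm_bundle_present):
        return False
    if unified_claude_on:
        return True  # chatAdvancedFileAnalysisEnabled is ignored
    if config.get("desktopHome") == "off":
        return False  # users don't have the Claude tab
    # Otherwise both keys must be on; each defaults to off.
    return (
        config.get("chatTabEnabled") is True
        and config.get("chatAdvancedFileAnalysisEnabled") is True
    )


config = {"chatAdvancedFileAnalysisEnabled": False}
print(can_run_file_analysis(config, True, True, True))  # True
```

With Unified Claude on, setting `chatAdvancedFileAnalysisEnabled` to `false` doesn't turn analysis off, but a `"Bash"` entry in `disabledBuiltinTools` does.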

The execution environment is intentionally narrower than a task's sandbox:

* Code runs in the same isolated local VM that tasks use, and each command runs independently. For Chat, the VM starts only on the first analysis call, or at the start of a turn with files attached.
* Besides read-only reference material bundled by the app, the only conversation data the sandbox sees is:
  * The conversation's attached files (read-only)
  * Its scratch directory (writable)
  * Its own transcript and saved tool results, such as connector results (read-only)
  * The memory that the conversation uses (read-only)
* The sandbox sees no user folders except, for a conversation inside a project, [the project's folders](#project-folders-in-chat) (read-only), and no other sessions' working directories or transcripts. The conversation's own transcript and saved tool results can include text that Claude read from the user's [other chats and tasks](/docs/third-party/claude-desktop/data-storage#access-between-tasks).
* The sandbox doesn't see project folders in a conversation that starts while a rule for `"Read"`, `"Grep"`, or `"Glob"` is set in `disabledBuiltinTools`, in `builtinToolPolicy` with a value other than `"allow"`, or as a deny or ask rule in Claude Code's own managed settings on the device.
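
A minimal sketch of what the sandbox sees, including the three kinds of rule that hide project folders. The function names and data labels are hypothetical. `builtinToolPolicy` maps a tool name or rule to a value such as `"allow"` or `"ask"`. The sketch checks only entries that are plain tool names, not scoped rules such as `Bash(curl *)`, and it assumes that the conversation uses memory. The arguments stand for the settings in effect when the conversation starts.

```python
FILE_TOOLS = {"Read", "Grep", "Glob"}


def project_folders_hidden(config, managed_deny_or_ask_tools=()):
    """True if any rule for a file tool hides project folders from the sandbox."""
    if FILE_TOOLS & set(config.get("disabledBuiltinTools", [])):
        return True
    # builtinToolPolicy maps a tool name or rule to a value.
    policy = config.get("builtinToolPolicy", {})
    if any(policy.get(tool, "allow") != "allow" for tool in FILE_TOOLS):
        return True
    # Deny or ask rules in Claude Code's managed settings on the device.
    return bool(FILE_TOOLS & set(managed_deny_or_ask_tools))


def sandbox_view(in_project, config, managed_deny_or_ask_tools=()):
    """Map each hypothetical data label to its access mode in the sandbox."""
    view = {
        "attachments": "read-only",
        "scratch": "writable",
        "transcript_and_tool_results": "read-only",
        "memory": "read-only",  # assumes the conversation uses memory
        "bundled_reference": "read-only",
    }
    if in_project and not project_folders_hidden(config, managed_deny_or_ask_tools):
        view["project_folders"] = "read-only"
    return view


config = {"builtinToolPolicy": {"Read": "ask"}}
print("project_folders" in sandbox_view(True, config))  # False
```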

File content leaves the device by the same routes as the rest of the conversation, listed under [Chat conversations](/docs/third-party/claude-desktop/data-storage#chat-conversations).

### Sandbox network access

Commands that Claude runs in the advanced file analysis sandbox can reach the hosts in [`allowedEgressHosts`](/docs/third-party/claude-desktop/configuration#allowedegresshosts). A command-line tool that a [plugin](/docs/third-party/claude-desktop/extensions#controlling-user-extensions) adds to the sandbox can also reach the hosts that its plugin declares, which don't need to be in `allowedEgressHosts`. If the list is unset or empty, commands other than these plugin tools can't reach any host.

* **Other hosts.** A web request to any other host gets a `403 Forbidden` response with the header `X-Proxy-Error: blocked-by-allowlist`. `pip install` reports this as `Tunnel connection failed: 403 Forbidden`.
* **Package installs.** Package managers contact their default index, so list its hosts. For pip, list `pypi.org` and `files.pythonhosted.org`. To open the sites of common package managers with one entry, see [Open public pages or package sites](/docs/third-party/claude-desktop/web-tools#open-public-pages-or-package-sites). To install from a private mirror, list its host. The command must name the mirror, for example with pip's `--index-url`.
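
This sketch works out which hosts a pip install needs, checks them against the list, and recognizes the blocked response. The function names and the mirror URL are hypothetical. It covers list entries that are host names, `*.` wildcards, or `"*"`, and it assumes a mirror that serves both the index and the package files from one host.

```python
from urllib.parse import urlsplit

PIP_DEFAULT_HOSTS = ["pypi.org", "files.pythonhosted.org"]


def pip_install_plan(package, mirror_url=None):
    """Return the pip command and the hosts that it needs to reach."""
    if mirror_url is None:
        return ["pip", "install", package], list(PIP_DEFAULT_HOSTS)
    # Assumption: the mirror serves the index and the files from one host.
    command = ["pip", "install", "--index-url", mirror_url, package]
    return command, [urlsplit(mirror_url).hostname]


def host_allowed(host, entries):
    """True if an allowedEgressHosts entry matches the host."""
    for entry in entries:
        if entry == "*" or entry == host:
            return True
        # *.example.com matches a.example.com and a.b.example.com, but not example.com.
        if entry.startswith("*.") and host.endswith(entry[1:]):
            return True
    return False


def missing_hosts(needed, allowed_egress_hosts):
    """Return the needed hosts that no entry in the list matches."""
    allowed = allowed_egress_hosts or []
    return [host for host in needed if not host_allowed(host, allowed)]


def blocked_by_allowlist(status, headers):
    """Tell an allowlist block apart from a 403 that the site itself returns."""
    lowered = {name.lower(): value for name, value in headers.items()}
    return status == 403 and lowered.get("x-proxy-error") == "blocked-by-allowlist"


_, hosts = pip_install_plan("openpyxl")
print(missing_hosts(hosts, ["pypi.org"]))  # ['files.pythonhosted.org']

# pypi.internal.example.com is a hypothetical private mirror.
command, hosts = pip_install_plan("openpyxl", "https://pypi.internal.example.com/simple")
print(hosts)  # ['pypi.internal.example.com']
```

Listing only `pypi.org` isn't enough for a default install, because pip downloads the package files from `files.pythonhosted.org`.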

> [!WARNING]
>
> By default, commands in the sandbox run without an approval prompt. A command can upload anything the sandbox can read to a listed host, and can run what it downloads from one. [Web fetch](/docs/third-party/claude-desktop/web-tools#web-fetch) in Chat uses the same list, so a host you list for web fetch is also open to sandbox commands, unless its entry [opens the host to web fetch alone](/docs/third-party/claude-desktop/web-tools#open-public-pages-or-package-sites). With `"*"` in the list, network filtering in the sandbox is off, so commands can reach any host.
>
> * **To have Claude ask before each command**, set `"Bash"` to `"ask"` in [`builtinToolPolicy`](/docs/third-party/claude-desktop/configuration#builtintoolpolicy). That policy also applies to tasks and Code sessions.
> * **To keep web fetch but turn off sandbox commands**, add `"Bash"` to [`disabledBuiltinTools`](/docs/third-party/claude-desktop/configuration#disabledbuiltintools). With that entry, Claude also can't run commands with its shell tool in tasks or Code sessions, including the tasks that users start from the [home screen](/docs/third-party/claude-desktop/unified-claude#what-users-see-with-unified-claude).
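
The two options in the warning might look like the following settings. The value shapes are assumptions: a list of strings for `allowedEgressHosts` and `disabledBuiltinTools`, and a tool-to-policy mapping for `builtinToolPolicy`. Check the configuration reference for the format that your deployment expects. The `shell_behavior` helper is hypothetical.

```python
import json

# Assumed shapes: lists of strings, and a mapping from tool name to policy.
base = {"allowedEgressHosts": ["pypi.org", "files.pythonhosted.org"]}
ask_first = {**base, "builtinToolPolicy": {"Bash": "ask"}}
no_shell = {**base, "disabledBuiltinTools": ["Bash"]}


def shell_behavior(config):
    """Hypothetical summary of how sandbox commands run under these two keys."""
    if "Bash" in config.get("disabledBuiltinTools", []):
        return "off"
    if config.get("builtinToolPolicy", {}).get("Bash") == "ask":
        return "prompt before each command"
    return "runs without a prompt"


for name, config in [("base", base), ("ask_first", ask_first), ("no_shell", no_shell)]:
    print(name, json.dumps(config), "->", shell_behavior(config))
```

Both options keep `allowedEgressHosts` unchanged, so web fetch can still reach the listed hosts.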

Sandbox network access requires Claude Desktop 2.42304.0 or later. After a device updates from an earlier version, commands can reach the listed hosts with no change to your configuration, in existing conversations too. If Claude says in an existing conversation that the sandbox has no network access, ask the user to start a new conversation.

## Configuration

[Unified Claude](/docs/third-party/claude-desktop/unified-claude) decides whether users have Chat:

* **Unified Claude is on** ([the default](/docs/third-party/claude-desktop/unified-claude#enabling-unified-claude)): chats and tasks are combined into one experience.
* **Unified Claude is off** ([`desktopHome`](/docs/third-party/claude-desktop/configuration#desktophome) is set to `off`): users don't have the Claude tab.

In both cases, Claude Desktop [ignores](/docs/third-party/claude-desktop/unified-claude#how-unified-claude-interacts-with-other-settings) `chatTabEnabled`, `chatAdvancedFileAnalysisEnabled`, and `coworkTabEnabled`.

Where `desktopHome` is unset and Unified Claude is off, for example in some earlier versions of Claude Desktop, these keys control Chat:

| Key | Default | Effect |
| - | - | - |
| [`chatTabEnabled`](/docs/third-party/claude-desktop/configuration#chattabenabled) | off | Makes Chat available. |
| `chatAdvancedFileAnalysisEnabled` | off | Allows code execution in the sandbox described under [Advanced file analysis](#advanced-file-analysis), on attached files and, inside a project, on files in the project's folders. Has no effect unless Chat is enabled. |

While `desktopHome` is unset and Unified Claude is off:

* The app refuses to start or continue a Chat conversation unless `chatTabEnabled` is `true`. This includes conversations created before an admin turned the key off.
* If a configuration leaves `chatTabEnabled`, `coworkTabEnabled`, and `isClaudeCodeForDesktopEnabled` all off, Claude Desktop ignores the `false` in `coworkTabEnabled` and shows a validation warning.
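
The precedence described in this section can be sketched as follows. The function, its return labels, and the `unified_claude_on` parameter are hypothetical. This page doesn't give defaults for `coworkTabEnabled` or `isClaudeCodeForDesktopEnabled`, so the sketch assumes that they count as off only when explicitly `false`.

```python
def resolve_chat(config, unified_claude_on):
    """Hypothetical model. Return (what users get, validation warning shown)."""
    if unified_claude_on:
        return "chats and tasks combined", False  # the tab keys are ignored
    if config.get("desktopHome") == "off":
        return "no Claude tab", False  # the tab keys are ignored
    if "desktopHome" in config:
        raise ValueError("this combination isn't described on this page")

    chat_on = config.get("chatTabEnabled") is True  # defaults to off
    # Assumption: these two keys count as off only when explicitly false.
    all_off = (
        not chat_on
        and config.get("coworkTabEnabled") is False
        and config.get("isClaudeCodeForDesktopEnabled") is False
    )
    # When all three are off, the false in coworkTabEnabled is ignored.
    return ("chat available" if chat_on else "chat refused"), all_off


print(resolve_chat({"chatTabEnabled": True}, unified_claude_on=False))
# ('chat available', False)
```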