# Deploy Claude Desktop on 3P with the Claude API
Source: https://claude.com/docs/third-party/claude-desktop/claude-api

Configure Claude Desktop on 3P to send inference directly to Anthropic's Claude API instead of a Claude deployment that a cloud provider hosts.

To use Anthropic's Claude API directly as the inference provider, set [`inferenceProvider`](/docs/third-party/claude-desktop/configuration#inferenceprovider) to `anthropic` and choose how users authenticate.

> [!NOTE]
>
> When `inferenceProvider` is `anthropic`, inference traffic goes to Anthropic's API endpoints rather than staying within your cloud provider. The data-residency and compliance statements on these pages do not apply to this option.

## Choose an authentication approach

Use one of these credentials:

* **Claude Console sign-in**: with neither a static key nor a credential helper configured, each user sees **Sign in with Claude Console** on first launch
* **Static API key**: set `inferenceAnthropicApiKey` in the managed configuration
* **[Credential helper](/docs/third-party/claude-desktop/credential-helper)**: where static keys aren't permitted, set [`inferenceCredentialHelper`](/docs/third-party/claude-desktop/configuration#inferencecredentialhelper) to an executable that fetches a short-lived credential at runtime

> [!WARNING]
>
> A static key is stored on every device that receives the configuration, and any API key in a Console workspace can [access the files uploaded to that workspace](https://platform.claude.com/docs/en/build-with-claude/files). Create the key in a workspace that you use for nothing else.
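
The three approaches differ in which credential key, if any, you set beside `inferenceProvider`. Here is a minimal sketch of that mapping. The function name and the helper path are hypothetical.

```python
import json


def claude_api_settings(api_key=None, helper_path=None):
    """Hypothetical helper: return the keys for one authentication approach."""
    if api_key and helper_path:
        # This sketch's own rule: use one credential, not both.
        raise ValueError("choose a static key or a credential helper")

    settings = {"inferenceProvider": "anthropic"}
    if api_key:
        settings["inferenceAnthropicApiKey"] = api_key
    elif helper_path:
        settings["inferenceCredentialHelper"] = helper_path
    # With neither key set, users see "Sign in with Claude Console".
    return settings


print(json.dumps(claude_api_settings()))
# The path below is a placeholder for your own executable.
print(json.dumps(claude_api_settings(helper_path="/usr/local/bin/example-helper")))
```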

[Code](/docs/third-party/claude-desktop/code) sessions also ask Anthropic for the Claude Code [server-managed settings](https://code.claude.com/docs/en/server-managed-settings) of the organization that owns the credential. See [Interaction with Claude Code's own managed settings](/docs/third-party/claude-desktop/code#interaction-with-claude-code%E2%80%99s-own-managed-settings) for how they combine with your Claude Desktop configuration.

In Claude Desktop 20.24353.0 or later, the app can also request the server-managed settings from Anthropic when a user starts a task or chat in the Claude tab. The permission rules and hooks in those settings don't apply to tasks and chats. Once the app has the settings, new tasks and chats apply some of the `env` variables that reduce the telemetry Claude Code sends to Anthropic. For example, with `DISABLE_TELEMETRY` set to `1`, your Claude Code metrics in Claude Console leave out those tasks and chats.

### Claude Console sign-in

The app opens the browser, and the user signs in and selects a Claude Console (API) organization. Usage is billed to that organization.

* **Hosts**: devices need to reach `api.anthropic.com`, `platform.claude.com`, `hcaptcha.com`, `*.hcaptcha.com`, and `challenges.cloudflare.com`. If users sign in to Claude Console with single sign-on, devices also need `api.workos.com`, `auth.workos.com`, and `sso.claude.com`.
* **Renewal**: the app keeps the sign-in encrypted on the device and renews it as needed, without creating an API key. About a month after a user signs in, the app asks them to sign in again.
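
One way to check a proxy or firewall allowlist against these hosts is sketched here. It assumes that your allowlist is a list of host names whose only wildcard is `*`, which may not match your product's rule syntax. The function name and the sample allowlist are hypothetical.

```python
from fnmatch import fnmatchcase

BASE_HOSTS = [
    "api.anthropic.com",
    "platform.claude.com",
    "hcaptcha.com",
    "*.hcaptcha.com",
    "challenges.cloudflare.com",
]
SSO_HOSTS = ["api.workos.com", "auth.workos.com", "sso.claude.com"]


def missing_hosts(allowlist, uses_sso):
    """Hypothetical helper: list the required hosts that no rule covers."""
    required = BASE_HOSTS + (SSO_HOSTS if uses_sso else [])
    # Assumption: rules use shell-style "*". The required entry
    # "*.hcaptcha.com" is matched as text, so only a wildcard rule covers it.
    return [
        host
        for host in required
        if not any(fnmatchcase(host, rule) for rule in allowlist)
    ]


sample = ["api.anthropic.com", "*.claude.com", "*.hcaptcha.com"]  # hypothetical
print(missing_hosts(sample, uses_sso=True))
# ['hcaptcha.com', 'challenges.cloudflare.com', 'api.workos.com', 'auth.workos.com']
```

Under these matching rules, `*.hcaptcha.com` doesn't cover the bare `hcaptcha.com`, so the allowlist needs both entries.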

Claude Desktop versions before 3.1623.0 created a personal API key in the Console organization when a user signed in with Claude Console, and the app doesn't delete those keys. A device that signed in that way and then updates to 3.1623.0 or later keeps using its key until you revoke the key in Claude Console, the user signs out, or you [set `enforceConsoleSignInOrgList` to `true`](#limit-claude-console-sign-in-to-your-organizations). The device's next sign-in creates no key.
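
These conditions can be sketched as a small check for an updated device. It is a simplified model, not the app's own logic. It assumes that versions compare as dotted numbers and that `forceLoginOrgUUID` is set wherever `enforceConsoleSignInOrgList` is on. The function and parameter names are hypothetical.

```python
def parse_version(text):
    """Assumption: versions compare part by part as integers."""
    return tuple(int(part) for part in text.split("."))


def uses_legacy_key(signed_in_on, running, revoked, signed_out, enforce_list):
    """Hypothetical model: does an updated device still use its personal key?"""
    if parse_version(signed_in_on) >= (3, 1623, 0):
        return False  # these sign-ins create no API key
    if revoked or signed_out:
        return False
    # Versions before 5.11492.0 ignore enforceConsoleSignInOrgList.
    if enforce_list and parse_version(running) >= (5, 11492, 0):
        return False
    return True


# A hypothetical device that signed in on an old version, then updated.
print(uses_legacy_key("2.0.0", "5.11492.0", False, False, False))  # True
```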

## Configure the app

1. On an evaluation device, open the [in-app configuration window](/docs/third-party/claude-desktop/in-app-configuration#open-the-configuration-window) (**Developer > Configure Third-Party Inference…**).
2. In the **Connection** section, set **Inference provider** to **Claude API**.
3. Set **Credential kind** for the authentication approach that you chose:
   * **Claude Console sign-in**: select **Interactive sign-in**
   * **Static API key**: select **Static API key**, and enter the key in the **Claude API key** field
   * **Credential helper**: select **Helper script**, and enter the helper's full path
4. Click **Export** to produce a `.mobileconfig` (macOS) or `.reg` (Windows) file, and [deploy the file with MDM](/docs/third-party/claude-desktop/mdm).
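
Before you deploy a macOS export, you may want to confirm what it contains. This sketch assumes that the `.mobileconfig` file is an unsigned property list and that the configuration keys appear under their own names at some depth. The function names and the sample payload are hypothetical and don't reproduce the app's export layout.

```python
import plistlib


def find_values(node, key):
    """Yield every value stored under `key`, at any depth."""
    if isinstance(node, dict):
        for name, value in node.items():
            if name == key:
                yield value
            else:
                yield from find_values(value, key)
    elif isinstance(node, list):
        for item in node:
            yield from find_values(item, key)


def review_export(data):
    """Hypothetical helper: return notes about an exported profile."""
    profile = plistlib.loads(data)  # assumption: unsigned property list
    notes = []
    if "anthropic" not in find_values(profile, "inferenceProvider"):
        notes.append("inferenceProvider is not anthropic")
    if any(find_values(profile, "inferenceAnthropicApiKey")):
        notes.append("the profile embeds a static API key")
    return notes


# Hypothetical payload; read your own export with open(path, "rb").read().
sample = plistlib.dumps({"PayloadContent": [{"inferenceProvider": "anthropic"}]})
print(review_export(sample))  # []
```

The search is recursive so that it doesn't depend on where the export nests the keys.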

### Configuration keys

[Entry labels](/docs/third-party/claude-desktop/configuration#entry-labels) explains what each label means.

#### `inferenceAnthropicApiKey`

`string` · Since 1.8089.0

**Claude API key.** Key for the Claude API. To sign in with your browser or use a helper script instead, change **Credential kind**.

## Which devices offer the Claude API account sign-in

On a device with no Claude Desktop configuration, the standard sign-in screen in Claude Desktop 3.1623.1 or later also links to a screen titled **Use your Claude API account**. There a user can click **Sign in with Claude Console** or enter an API key, with no setup from you.

### Devices with a managed profile

Claude Desktop doesn't offer or accept the Claude API account sign-in on a device where an [MDM profile or registry policy](/docs/third-party/claude-desktop/mdm#4-deploy-the-configuration), or the [root-owned configuration file on Linux](/docs/third-party/claude-desktop/configuration-format#the-linux-configuration-file), manages the configuration. A profile takes effect at the app's next launch, and until then a running app can still offer and accept the sign-in.

To confirm that a profile manages a device's configuration, check that the [in-app configuration window](/docs/third-party/claude-desktop/in-app-configuration#open-the-configuration-window) (**Developer > Configure Third-Party Inference…**) opens read-only on that device. If the window is still editable, the profile doesn't manage the configuration, for example because it sets only [app-behavior keys](/docs/third-party/claude-desktop/mdm#update-keys-and-managed-precedence).

On Claude Desktop 4.16336.0 or later, to stop the Claude API account sign-in on devices that use standard Claude Desktop, set `deploymentMode` to `1p` in a managed profile, as described under [Restrict a device to one deployment mode](/docs/third-party/claude-desktop/mdm#restrict-a-device-to-one-deployment-mode).
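
Taken together, the rules in this section can be sketched as one check. It is a simplified model, not the app's own logic. It assumes that the app has relaunched since any profile arrived, that the device has no other Claude Desktop configuration, and that versions compare as dotted numbers. The function and parameter names are hypothetical.

```python
def parse_version(text):
    """Assumption: versions compare part by part as integers."""
    return tuple(int(part) for part in text.split("."))


def offers_api_account_sign_in(version, profile_manages, deployment_mode=None):
    """Hypothetical model: does the device offer the Claude API account sign-in?"""
    running = parse_version(version)
    if running < (3, 1623, 1):
        return False  # earlier versions don't link to the screen
    if profile_manages:
        return False  # the configuration window opens read-only
    if deployment_mode == "1p" and running >= (4, 16336, 0):
        return False
    return True


print(offers_api_account_sign_in("4.16336.0", profile_manages=False))  # True
print(offers_api_account_sign_in("4.16336.0", False, deployment_mode="1p"))  # False
```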

### Earlier sign-ins under a profile

Under a profile that manages the configuration, the app ignores any configuration that an earlier Claude API account sign-in saved.

A profile can itself select the Claude API with no static key or credential helper. Users then [sign in with Claude Console](#claude-console-sign-in), and each selects the Console organization that their usage is billed to. A user who already signed in with Claude Console keeps that sign-in, and the Console organization they chose, until the app next asks them to sign in.

> [!NOTE]
>
> If the profile also sets `forceLoginOrgUUID`, [add the ID of each Console organization that you allow](#limit-claude-console-sign-in-to-your-organizations) to that key. To have the app refuse other Console organizations, also [set `enforceConsoleSignInOrgList`](#limit-claude-console-sign-in-to-your-organizations).

## Review of shell commands in Manual mode

In Claude Desktop 19.28495.1 or later, a session in the Claude tab in **Manual** mode asks the Claude API to review Claude's shell commands and the sub-agents that Claude starts, even where [`autoModeEnabled`](/docs/third-party/claude-desktop/configuration#automodeenabled) is `false`. That includes a scheduled task's runs, and a chat where [advanced file analysis](/docs/third-party/claude-desktop/chat#advanced-file-analysis) is on.

Each request from such a session describes the session, with details such as folder paths and a user name. A command that the review flags doesn't run, and no user is asked to approve it. No Claude Desktop setting turns this review off.

## Limit Claude Console sign-in to your organizations

[`forceLoginOrgUUID`](/docs/third-party/claude-desktop/admin-console-sign-in#allow-only-your-organization-with-mdm) alone doesn't limit **Sign in with Claude Console**. If a user selects a Claude Console organization that the key leaves out, Claude Desktop 4.16336.0 or later records a warning in `main.log` and still uses the sign-in.

To have Claude Desktop 5.11492.0 or later refuse that sign-in:

1. Update each device. Earlier versions ignore `enforceConsoleSignInOrgList`, and on Linux they treat it as an error in [`managed-settings.json`](/docs/third-party/claude-desktop/configuration-format#the-linux-configuration-file).
2. For each Claude Console organization that you allow, go to [**Settings > Organization**](https://platform.claude.com/settings/organization) in Claude Console and copy the **Organization ID**.
3. Add those IDs to `forceLoginOrgUUID`, in a JSON array with your Claude organization's ID. Your Claude organization's ID doesn't cover a Claude Console organization. If `forceLoginOrgUUID` is unset or blank, `enforceConsoleSignInOrgList` limits nothing.
4. Tell users what changes. If a device still uses an API key that a version before 3.1623.0 created at sign-in, its user has to sign in again.
5. Set `enforceConsoleSignInOrgList` to `true` in the same managed profile. The app reads the key from that profile alone, not from the admin console or a bootstrap server. On Windows, a key with a [registry value type that the app skips](/docs/third-party/claude-desktop/configuration-format#value-types-in-a-profile-or-registry-policy) counts as unset, so the app doesn't enforce the list.
6. Deliver the whole profile as machine policy (`HKLM`) on Windows or as a [machine profile](/docs/third-party/claude-desktop/mdm#4-deploy-the-configuration) on macOS. A user who can write user policy (`HKCU`) can lift a limit that is delivered there.
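
Steps 3 and 5 can be sketched as a function that builds both values. It assumes that organization IDs are UUIDs, as the key name suggests. The function name and the IDs are hypothetical placeholders, and how a profile or registry policy encodes the array and the boolean depends on its value types.

```python
import json
import uuid


def org_list_settings(claude_org_id, console_org_ids):
    """Hypothetical helper: build the two keys for one managed profile."""
    if not console_org_ids:
        # The Claude organization's ID doesn't cover a Console organization.
        raise ValueError("list at least one Claude Console organization")
    # Assumption: IDs are UUIDs. uuid.UUID raises ValueError on a malformed ID.
    ids = [str(uuid.UUID(org)) for org in [claude_org_id, *console_org_ids]]
    return {
        "forceLoginOrgUUID": list(dict.fromkeys(ids)),  # drop duplicates, keep order
        "enforceConsoleSignInOrgList": True,
    }


settings = org_list_settings(
    "00000000-0000-0000-0000-000000000001",  # placeholder Claude organization
    ["00000000-0000-0000-0000-000000000002"],  # placeholder Console organization
)
print(json.dumps(settings, indent=2))
```

Validating each ID first helps catch a paste error before the profile reaches devices and refuses an organization that you meant to allow.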

A user who selects an unlisted organization then sees a message that begins "This computer only allows certain Claude Console organizations." Sessions in the Claude and Code tabs don't start on a saved sign-in from an unlisted organization. The app also renews the saved sign-in with Anthropic at every launch, and no session starts if that renewal fails.

> **An empty list or an unreadable value**
>
> * **`forceLoginOrgUUID` is `[]` or unreadable**: with `enforceConsoleSignInOrgList` on, the app allows no Claude Console organization
> * **`enforceConsoleSignInOrgList` is unreadable**: it counts as `true`
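
The way the two keys combine on 5.11492.0 or later can be sketched as follows. It is a simplified model of the rules on this page, not the app's own logic. The function name, the `UNREADABLE` marker, and the organization IDs are hypothetical, and `None` stands for an unset key.

```python
UNREADABLE = object()  # hypothetical marker for a value the app can't read


def console_sign_in_allowed(org_id, org_list, enforce):
    """Hypothetical model for Claude Desktop 5.11492.0 or later."""
    # An unreadable enforceConsoleSignInOrgList counts as true.
    if enforce is not True and enforce is not UNREADABLE:
        return True  # the list alone doesn't refuse the sign-in
    if org_list is None or org_list == "":
        return True  # an unset or blank list limits nothing
    if org_list is UNREADABLE:
        return False  # no Console organization is allowed
    # Assumption: org_list is a list of IDs. An empty list allows none.
    return org_id in org_list


print(console_sign_in_allowed("org-b", ["org-a"], enforce=None))  # True
print(console_sign_in_allowed("org-b", None, enforce=True))  # True
print(console_sign_in_allowed("org-b", [], enforce=True))  # False
```

The last two calls show the case to watch: a blank value lifts the limit, while `[]` refuses every organization.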

> **Stop a warning or a refusal**
>
> Add the organization's ID to `forceLoginOrgUUID`, have the user sign in to a listed organization, or lift the limit:
>
> * **Check a device:** search `main.log`, and any numbered copies beside it such as `main1.log`, in the [logs directory](/docs/third-party/claude-desktop/data-storage#where-data-lives) on the user's device for `forceLoginOrgUUID`. If a warning names the ID of a Claude Console organization that you allow, add that ID. For any other warning about Claude Console sign-in, have the user sign out and sign in again with a Claude Console organization that `forceLoginOrgUUID` lists.
> * **Lift the limit:** set `enforceConsoleSignInOrgList` to `false` or remove it. For Claude Console sign-in, the app applies a change to either key shortly after its next [configuration re-check](/docs/third-party/claude-desktop/configuration#configrecheckintervalminutes), with no update and no restart. A change to `forceLoginOrgUUID` still starts the [`relaunchEnforcementHours`](/docs/third-party/claude-desktop/configuration#relaunchenforcementhours) countdown, and removing the whole profile lifts nothing until the app restarts.
> * **Before a user signs in again:** unless [`deploymentOrganizationUuid`](/docs/third-party/claude-desktop/configuration#deploymentorganizationuuid) is set, the app stores sessions and other local data under the organization of the sign-in. After a sign-in to another organization, earlier data can stop appearing in the app. Setting `deploymentOrganizationUuid` at this point can hide earlier data in the same way. Neither change deletes the earlier sessions.
>
> On Claude Desktop versions from 4.23118.0 up to, but not including, 5.11492.0, a user who selected a Claude Console organization that `forceLoginOrgUUID` leaves out sees a notice that reads "Your Claude Console sign-in will stop working after a future update". An update doesn't stop the sign-in unless `enforceConsoleSignInOrgList` is `true`.
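
The log search for checking a device can be sketched as a short script. It assumes that the logs are UTF-8 text and that numbered copies follow the `main1.log` pattern. The function name is hypothetical, and you pass the device's logs directory yourself.

```python
import re
import sys
from pathlib import Path

# Assumption: copies are named main1.log, main2.log, and so on.
LOG_NAME = re.compile(r"main\d*\.log")


def org_list_lines(logs_dir):
    """Hypothetical helper: return (file, line number, line) for each match."""
    hits = []
    for path in sorted(Path(logs_dir).iterdir()):
        if not LOG_NAME.fullmatch(path.name):
            continue
        text = path.read_text(encoding="utf-8", errors="replace")
        for number, line in enumerate(text.splitlines(), start=1):
            if "forceLoginOrgUUID" in line:
                hits.append((path.name, number, line))
    return hits


if __name__ == "__main__" and len(sys.argv) > 1:
    for name, number, line in org_list_lines(sys.argv[1]):
        print(f"{name}:{number}: {line}")
```

The script prints each matching line whole rather than parsing it, so it doesn't depend on the wording of the warning.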

## Keep Auto mode working after the built-in safety check ends

In [**Auto mode**](/docs/third-party/claude-desktop/configuration#automodeenabled), a safety check reviews Claude's actions and blocks the ones it judges risky. Sessions ask your model provider for the review, and each such request describes the session to the provider, with details such as folder paths and a user name.

Claude Code, which runs Claude Desktop's sessions, has a built-in safety check that reviews actions when your provider doesn't. The built-in safety check ends on February 16, 2027, at 10 AM Pacific Time (18:00 UTC), for all organizations. In announcements about this change, "client-side checks" means the built-in safety check, and "server-side checks" means the provider's review.
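
If you schedule rollout work against that date, a minimal sketch of the cutoff looks like this. Pacific Time is UTC-8 in February, so a fixed offset is enough here. The constant and function names are hypothetical.

```python
from datetime import datetime, timedelta, timezone

PST = timezone(timedelta(hours=-8), "PST")  # Pacific Standard Time
CUTOFF = datetime(2027, 2, 16, 10, 0, tzinfo=PST)


def before_cutoff(now):
    """Hypothetical helper: `now` must be a timezone-aware datetime."""
    return now < CUTOFF


print(CUTOFF.astimezone(timezone.utc).isoformat())  # 2027-02-16T18:00:00+00:00
```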

After the built-in safety check ends, sessions that get the provider's review work as before. An action that needs a review and doesn't get one [waits for a user's approval or doesn't run](/docs/third-party/claude-desktop/gateway-auto-mode#what-users-see-after-the-built-in-safety-check-ends). To keep Auto mode working, do the following before the check ends:

1. **Confirm that your provider reviews actions.** For each model that your users can select, follow [Test Auto mode checks on one device](/docs/third-party/claude-desktop/gateway-auto-mode#test-auto-mode-checks-on-one-device), starting at the step **Start a Code session in Auto mode**. Skip any instruction about the **Server-side Auto mode checks** setting, which has no effect with this provider. The test passes when the diagnostic report shows a `verdict` line and doesn't show a `no_verdict` line.

   Where the [results table](/docs/third-party/claude-desktop/gateway-auto-mode#auto-mode-check-results-in-the-diagnostic-report) tells you to check a gateway, check the proxy that you set with a base URL key, if you use one.

2. **Update Claude Desktop to 19.9903.1 or later on every device.** After the check ends, turns in Auto mode can fail on earlier versions. If you install Claude Code on SSH hosts yourself, [update those hosts first](/docs/third-party/claude-desktop/ssh-remote-sessions#install-new-versions-before-devices-update).
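
The second step can be sketched as a simple check. The sketch assumes that versions compare as dotted numbers. The function name and the device inventory are hypothetical.

```python
MINIMUM = (19, 9903, 1)


def devices_to_update(inventory):
    """Hypothetical check: list devices that run a version below MINIMUM."""
    # Assumption: versions compare part by part as integers.
    return [
        device
        for device, version in inventory.items()
        if tuple(int(part) for part in version.split(".")) < MINIMUM
    ]


inventory = {  # hypothetical devices
    "laptop-a": "19.9903.1",
    "laptop-b": "19.28495.1",
    "laptop-c": "5.11492.0",
}
print(devices_to_update(inventory))  # ['laptop-c']
```

A plain string comparison would get this inventory wrong, because it sorts `19.28495.1` before `19.9903.1` and `5.11492.0` after it.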

If your provider still doesn't review actions for a model that your users need when the built-in safety check ends, turn off **Allow Auto mode** ([`autoModeEnabled`](/docs/third-party/claude-desktop/configuration#automodeenabled)). This removes Auto mode from the Claude tab and the Code tab once each user [quits and reopens Claude Desktop](/docs/third-party/claude-desktop/configuration-format#when-a-configuration-change-on-a-device-takes-effect).

After the built-in safety check ends, sessions ask your provider for the review even if the `CLAUDE_CODE_AUTO_MODE_SERVER` variable is `0`. If you rely on that variable to stop Code sessions from sending session details to your provider, turn off **Allow Auto mode** before the check ends.