# Deploy Claude Desktop on 3P with Claude Platform on AWS
Source: https://claude.com/docs/third-party/claude-desktop/claude-platform-on-aws

Connect Claude Desktop on 3P to Claude Platform on AWS with AWS sign-in, an AWS profile, an API key, or a helper script

Claude Platform on AWS is the Claude API, operated by Anthropic and billed through your AWS account. If your organization has a Claude Platform on AWS workspace, you can connect Claude Desktop on 3P to that workspace.

> [!NOTE]
>
> These cases are covered on other pages:
>
> * **You need AWS to be the sole data processor**: see [Deploy with Amazon Bedrock](/docs/third-party/claude-desktop/bedrock)
> * **You buy the Claude API from Anthropic directly**: see [Deploy with the Claude API](/docs/third-party/claude-desktop/claude-api)

## Data handling on Claude Platform on AWS

Your users' conversations are sent to Anthropic and governed by Anthropic's [Commercial Terms of Service](https://www.anthropic.com/legal/commercial-terms).

Anthropic's [Business Associate Agreement (BAA)](/docs/third-party/claude-desktop/overview#hipaa) doesn't cover Claude Desktop on Claude Platform on AWS or Claude Models on Google Cloud (Anthropic managed), even with HIPAA readiness enabled. Keep protected health information (PHI) out of sessions that use these providers.

Your workspace's AWS region sets the address that Claude Desktop calls, not where inference runs. To keep inference in the United States on Claude 4.6 and later models, set the workspace's [default inference geography](https://platform.claude.com/docs/en/manage-claude/data-residency#workspace-level-restrictions) to `us` and allow only `us`. If you need AWS to be the sole data processor, use [Amazon Bedrock](/docs/third-party/claude-desktop/bedrock).

## Before you begin

You need:

* **Claude Desktop 19.9903.0 or later** on each device.
* **A Claude Platform on AWS workspace.** Note the workspace's ID and region, which are in the AWS Console under **Claude Platform on AWS > Workspaces**.
* **Outbound web identity federation**, turned on once for your AWS account. See [Enable outbound web identity federation](https://platform.claude.com/docs/en/build-with-claude/claude-platform-on-aws#enable-outbound-web-identity-federation).
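
If you check the version requirement against a device inventory, compare each part of the version as a number. This is a minimal sketch, assuming that versions are dot-separated integers that order numerically. The device names and the inventory format are hypothetical.

```python
MIN_VERSION = "19.9903.0"  # Minimum version for this provider


def parse_version(version: str) -> tuple[int, ...]:
    # Assumption: every part is an integer, so tuples compare in release order.
    return tuple(int(part) for part in version.split("."))


def needs_update(inventory: dict[str, str], minimum: str = MIN_VERSION) -> list[str]:
    """Return the names of devices that run a version below the minimum."""
    floor = parse_version(minimum)
    return sorted(name for name, version in inventory.items() if parse_version(version) < floor)


# Hypothetical inventory: device name -> installed version.
inventory = {"laptop-01": "19.9903.0", "laptop-02": "19.39161.1", "laptop-03": "19.812.0"}
print(needs_update(inventory))  # ['laptop-03']
```

A plain string comparison would sort `19.39161.1` before `19.9903.0` and wrongly flag `laptop-02`.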

Configure this provider in the app, with MDM, with a bootstrap server, or in the [Enterprise Admin Console](#configure-the-provider-in-the-enterprise-admin-console).

## Choose how Claude Desktop authenticates

| Method | When to use it | What you provide |
| - | - | - |
| [AWS sign-in](#set-up-aws-sign-in) | Each person signs in as themselves, with no AWS tools on their device | Your IAM Identity Center details |
| [AWS profile](#use-an-aws-profile) | Your developers already use the AWS CLI | A named profile on each device |
| [API key](#use-an-api-key-or-a-helper-script) | You're trying out the connection. Everyone shares one long-lived key, so requests aren't tied to individual people. | A key in the configuration |
| [Helper script](#use-an-api-key-or-a-helper-script) | A key can't be stored in the configuration | A script on each device that prints the key |

With an API key or a helper script, Claude Desktop finds the models that your workspace offers. With AWS sign-in or an AWS profile, you list the models yourself. Model IDs are the same as on the Claude API, such as `claude-sonnet-5-5`.
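
One way to read the table and the model rule together is as a short decision function. This is a sketch: the order of the checks and the parameter names are assumptions, and your organization might weigh them differently.

```python
def choose_method(*, uses_aws_cli: bool, per_person_sign_in: bool, key_may_be_stored: bool) -> tuple[str, bool]:
    """Return the method and whether you must list the models yourself."""
    # Assumption: this order of checks is one reasonable reading of the table.
    if uses_aws_cli:
        method = "AWS profile"
    elif per_person_sign_in:
        method = "AWS sign-in"
    elif key_may_be_stored:
        method = "API key"
    else:
        method = "Helper script"
    # Only the key-based methods let the app find the workspace's models.
    must_list_models = method in ("AWS sign-in", "AWS profile")
    return method, must_list_models


print(choose_method(uses_aws_cli=False, per_person_sign_in=True, key_may_be_stored=False))
# ('AWS sign-in', True)
```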

## Use an API key or a helper script

**1. Get a key**

In the AWS Console, go to **Claude Platform on AWS > API keys** and generate a key. Keys from the Claude Console don't work with this provider. The key's IAM principal needs `aws-external-anthropic:CallWithBearerToken` and the permissions under [IAM policies](https://platform.claude.com/docs/en/build-with-claude/claude-platform-on-aws#iam-policies).

To supply the key from a script instead, see [Write a credential helper](/docs/third-party/claude-desktop/credential-helper).
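
A helper script can be as small as the following sketch, which assumes that the app reads the bare key from standard output. Confirm the exact output format on the credential helper page. `SECRET_COMMAND` is a hypothetical stand-in that prints a fake key.

```python
#!/usr/bin/env python3
import subprocess
import sys

# Hypothetical stand-in: replace it with the command that reads the key
# from your secret store.
SECRET_COMMAND = [sys.executable, "-c", "print('example-key')"]


def fetch_key(command: list[str]) -> str:
    # check=True raises an error if the command exits with a nonzero status.
    result = subprocess.run(command, capture_output=True, text=True, check=True)
    key = result.stdout.strip()
    if not key:
        raise RuntimeError("the secret command returned an empty key")
    return key


if __name__ == "__main__":
    # Assumption: only the key goes to standard output. Errors go to standard error.
    print(fetch_key(SECRET_COMMAND))
```

On macOS, for example, the command could be `security find-generic-password -s <service> -w`, which prints a password stored in the keychain.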

**2. Enter the connection**

Open the [in-app configuration window](/docs/third-party/claude-desktop/in-app-configuration#open-the-configuration-window) (**Developer > Configure Third-Party Inference…**). In the **Connection** section, set **Inference provider** to **Claude Platform on AWS**, set **Credential kind** to **Static API key** or **Helper script**, and fill in the [connection fields](#connection-fields-and-configuration-keys).

**3. Test and apply**

Click **Test connection**. When the test passes, the app shows how many models it found. Then click **Apply Changes** and **Save & Restart**.

> [!WARNING]
>
> With **Static API key**, an exported configuration file holds the key in plain text, and deploying the file puts the key on every device. To deploy to many devices, use [AWS sign-in](#set-up-aws-sign-in) or a helper script that prints a [short-term key](https://platform.claude.com/docs/en/build-with-claude/claude-platform-on-aws#short-term-api-keys).

To set up other devices, [open the configuration window](/docs/third-party/claude-desktop/in-app-configuration#open-the-configuration-window) again, click **Export**, and deploy the file as described in [Deploy with MDM](/docs/third-party/claude-desktop/mdm).

## Set up AWS sign-in

With AWS sign-in, people sign in through your organization's IAM Identity Center. Their own AWS credentials sign each request, so you don't share a key.

**1. Create a permission set**

In the [IAM Identity Center console](https://console.aws.amazon.com/singlesignon/), create a permission set with this inline policy. Replace the workspace ARN with your own:

```json
{
  "Version": "2012-10-17",
  "Statement": [
    {
      "Effect": "Allow",
      "Action": [
        "aws-external-anthropic:CreateInference",
        "aws-external-anthropic:CountTokens"
      ],
      "Resource": "arn:aws:aws-external-anthropic:us-west-2:123456789012:workspace/wrkspc_01AbCdEf23GhIj"
    },
    {
      "Effect": "Allow",
      "Action": "sts:TagGetWebIdentityToken",
      "Resource": "*"
    },
    {
      "Effect": "Allow",
      "Action": "sts:GetWebIdentityToken",
      "Resource": "*",
      "Condition": {
        "ForAnyValue:StringEquals": {
          "sts:IdentityTokenAudience": [
            "https://api.anthropic.com",
            "https://platform.claude.com"
          ]
        },
        "StringEquals": {
          "aws:CalledViaLast": "aws-external-anthropic.amazonaws.com"
        }
      }
    }
  ]
}
```
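
The workspace ARN combines the region, the account ID, and the workspace ID. This sketch infers the format from the sample policy and assumes the standard `aws` partition. The function name is hypothetical.

```python
import re


def workspace_arn(region: str, account_id: str, workspace_id: str) -> str:
    """Build the Resource value for the first statement of the policy."""
    if not re.fullmatch(r"\d{12}", account_id):
        raise ValueError("the AWS account ID must have 12 digits")
    if not workspace_id.startswith("wrkspc_"):
        raise ValueError("the workspace ID must start with wrkspc_")
    # Assumption: the format matches the sample policy, in the "aws" partition.
    return f"arn:aws:aws-external-anthropic:{region}:{account_id}:workspace/{workspace_id}"


print(workspace_arn("us-west-2", "123456789012", "wrkspc_01AbCdEf23GhIj"))
```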

Assign the people who need access to the AWS account that has your workspace, and select this permission set for the assignment.

**2. Enter the connection**

Open the [in-app configuration window](/docs/third-party/claude-desktop/in-app-configuration#open-the-configuration-window) (**Developer > Configure Third-Party Inference…**). In the **Connection** section, set **Inference provider** to **Claude Platform on AWS** and **Credential kind** to **Interactive sign-in**. Fill in the [connection fields](#connection-fields-and-configuration-keys), then add at least one model under **Models**.

**3. Test and apply**

Click **Test connection**, and sign in when the browser opens. Then click **Apply Changes** and **Save & Restart**. If the app asks you to sign in again, click **Sign in with AWS**.

To set up other devices, [open the configuration window](/docs/third-party/claude-desktop/in-app-configuration#open-the-configuration-window) again, click **Export**, and deploy the file as described in [Deploy with MDM](/docs/third-party/claude-desktop/mdm). People on those devices click **Sign in with AWS** when they first open the app. The **AWS access portal session duration** setting in IAM Identity Center controls how long they stay signed in.

## Use an AWS profile

1. Prepare the profile on each device, as described under [Named profile](/docs/third-party/claude-desktop/bedrock#named-profile) on the Amazon Bedrock page. For SSH sessions, see [Code sessions over SSH](#code-sessions-over-ssh).
2. Give the profile's role the permissions in [the policy for AWS sign-in](#set-up-aws-sign-in).
3. Open the [in-app configuration window](/docs/third-party/claude-desktop/in-app-configuration#open-the-configuration-window) (**Developer > Configure Third-Party Inference…**). In the **Connection** section, set **Inference provider** to **Claude Platform on AWS** and **Credential kind** to **Cloud vendor profile**.
4. Fill in the [connection fields](#connection-fields-and-configuration-keys), and add at least one model under **Models**.
5. Click **Test connection**. When the test passes, click **Apply Changes** and **Save & Restart**.
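
To confirm that a device has the named profile before you test, you can look for it in the AWS files. This is a minimal sketch, assuming the standard layout of the `config` and `credentials` files. It checks only that the profile is defined, not that its credentials or permissions work.

```python
import configparser
from pathlib import Path


def profile_exists(name: str, aws_dir: Path) -> bool:
    # In the config file, named profiles use [profile NAME], except [default].
    config = configparser.RawConfigParser()
    config.read(aws_dir / "config")  # read() skips a missing file
    section = "default" if name == "default" else f"profile {name}"
    if config.has_section(section):
        return True
    # In the credentials file, the section is the bare profile name.
    credentials = configparser.RawConfigParser()
    credentials.read(aws_dir / "credentials")
    return credentials.has_section(name)
```

For example, call `profile_exists("claude-desktop", Path.home() / ".aws")`, where `claude-desktop` is a hypothetical profile name. If you set **AWS config directory**, pass that folder instead.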

To set up other devices, [open the configuration window](/docs/third-party/claude-desktop/in-app-configuration#open-the-configuration-window) again, click **Export**, and deploy the file as described in [Deploy with MDM](/docs/third-party/claude-desktop/mdm).

## Configure the provider in the Enterprise Admin Console

If you use the [Enterprise Admin Console](/docs/third-party/claude-desktop/admin-console), enter the connection in the console instead of exporting a file from the app.

> [!WARNING]
>
> Before you save Claude Platform on AWS as the provider, check whether your organization manages these products from the console:
>
> * **Claude Code outside Claude Desktop**: Claude Code doesn't use this connection. It uses the provider and credentials that the computer sets, and doesn't start if the computer sets no provider.
> * **Claude for Microsoft 365**: the add-in can't use this connection.

1. Update every device to Claude Desktop 19.9903.0 or later.
2. [Allow network access](#allow-network-access-to-claude-platform-on-aws) from your devices.
3. Prepare [AWS sign-in](#set-up-aws-sign-in), [an AWS profile](#use-an-aws-profile), or [a helper script](#use-an-api-key-or-a-helper-script), and test the connection in the app on a device that the console doesn't manage. The console doesn't store API keys.
4. On claude.ai, switch to your deployment's organization. Go to **Organization settings > Desktop 3P > Connection** and set **Inference provider** to **Claude Platform on AWS**.
5. Fill in **Workspace region** and **Workspace ID**.
6. Set **Credential kind** to **Interactive sign-in** for AWS sign-in, **Cloud vendor profile** for an AWS profile, or **Helper script**. Fill in the [connection fields](#connection-fields-and-configuration-keys) for that method. For a helper script on both macOS and Windows devices, put the Windows path in **Helper script (Windows)**.
7. Unless you use a helper script, add at least one full model ID under **Models**, such as `claude-sonnet-5-5`. Changing the provider clears the **Models** settings. Whichever method you use, re-enter the settings that you still want and update any permission policy that selects models.
8. Click **Save changes**, then [onboard your users](/docs/third-party/claude-desktop/admin-console#set-up-the-admin-console).
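
The rules in these steps can be sketched as a checklist to run against your planned values before you save. The function and its messages are hypothetical. It isn't the console's own validation.

```python
# The console doesn't store API keys, so Static API key isn't in this set.
CONSOLE_KINDS = {"Interactive sign-in", "Cloud vendor profile", "Helper script"}


def console_problems(kind: str, region: str, workspace_id: str, models: list[str]) -> list[str]:
    """Hypothetical checklist: return the issues to fix before you save."""
    problems = []
    if kind not in CONSOLE_KINDS:
        problems.append("credential kind isn't available in the console")
    if not region or not workspace_id:
        problems.append("workspace region and ID are required")
    # Of these three kinds, only a helper script lets the app find the models on its own.
    if kind != "Helper script" and not models:
        problems.append("add at least one full model ID")
    return problems


print(console_problems("Interactive sign-in", "us-west-2", "wrkspc_01AbCdEf23GhIj", []))
# ['add at least one full model ID']
```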

## Connection fields and configuration keys

These are the main connection fields and the keys that they set. For other optional fields, see the [configuration reference](/docs/third-party/claude-desktop/configuration).

| Field | Needed for | Value | Configuration key |
| - | - | - | - |
| **Workspace region** | All methods | The workspace's AWS region, such as `us-west-2` | `inferenceAnthropicAwsRegion` |
| **Workspace ID** | All methods | The ID that starts with `wrkspc_` | `inferenceAnthropicAwsWorkspaceId` |
| **AWS API key** | API key | The key from the AWS Console | `inferenceAnthropicAwsApiKey` |
| **Helper script** | Helper script | The script's absolute path | `inferenceCredentialHelper` |
| **Helper script (Windows)** | Helper script (optional) | The script's absolute path on Windows devices | `inferenceCredentialHelperWindows` |
| **AWS SSO start URL** | AWS sign-in | Your AWS access portal's address, such as `https://d-xxxxxxxxxx.awsapps.com/start` | `inferenceBedrockSsoStartUrl` |
| **AWS SSO region** | AWS sign-in | The region where IAM Identity Center is turned on, which can differ from **Workspace region** | `inferenceBedrockSsoRegion` |
| **AWS SSO account ID** | AWS sign-in | The 12-digit ID of the AWS account | `inferenceBedrockSsoAccountId` |
| **AWS SSO role name** | AWS sign-in | The permission set's name, such as `ClaudeInference` | `inferenceBedrockSsoRoleName` |
| **AWS profile name** | AWS profile | The profile's name | `inferenceBedrockProfile` |
| **AWS config directory** | AWS profile (optional) | The folder with the AWS config and credentials files, if it isn't `~/.aws` | `inferenceBedrockAwsDir` |
| **AWS CLI path** | AWS profile (optional) | The absolute path of the `aws` executable | `inferenceBedrockAwsCliPath` |
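
The required rows of the table can be turned into a check for missing connection keys. This sketch assumes that you've loaded the configuration as a flat dictionary of keys and values. The function name and the sample values are hypothetical.

```python
COMMON_KEYS = {"inferenceAnthropicAwsRegion", "inferenceAnthropicAwsWorkspaceId"}
METHOD_KEYS = {  # Optional fields are left out
    "API key": {"inferenceAnthropicAwsApiKey"},
    "Helper script": {"inferenceCredentialHelper"},
    "AWS sign-in": {
        "inferenceBedrockSsoStartUrl",
        "inferenceBedrockSsoRegion",
        "inferenceBedrockSsoAccountId",
        "inferenceBedrockSsoRoleName",
    },
    "AWS profile": {"inferenceBedrockProfile"},
}


def missing_keys(method: str, config: dict[str, str]) -> list[str]:
    # Assumption: config is flat, and an empty value counts as missing.
    required = COMMON_KEYS | METHOD_KEYS[method]
    return sorted(key for key in required if not config.get(key))


# Hypothetical configuration with no workspace ID.
config = {"inferenceAnthropicAwsRegion": "us-west-2", "inferenceBedrockProfile": "claude-desktop"}
print(missing_keys("AWS profile", config))  # ['inferenceAnthropicAwsWorkspaceId']
```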

Some key names contain `Bedrock` because the Amazon Bedrock provider uses the same keys. If you move from Amazon Bedrock, replace each Bedrock model ID in your configuration with a Claude API model ID, such as `claude-sonnet-5-5`. If you reuse a role, also give it [this provider's policy](#set-up-aws-sign-in).
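
To find leftover Bedrock IDs during a move, a rough filter can help. This sketch assumes that Bedrock IDs contain `anthropic.` or are Bedrock ARNs. It flags IDs instead of converting them, because you need to pick each replacement yourself. The Bedrock ID in the sample is hypothetical.

```python
def looks_like_bedrock_id(model_id: str) -> bool:
    # Assumption: Bedrock IDs contain "anthropic." or are Bedrock ARNs.
    return "anthropic." in model_id or model_id.startswith("arn:aws:bedrock:")


# The first ID is a hypothetical Bedrock-style ID.
models = ["us.anthropic.claude-example-v1:0", "claude-sonnet-5-5"]
to_replace = [model for model in models if looks_like_bedrock_id(model)]
print(to_replace)  # ['us.anthropic.claude-example-v1:0']
```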

If you write the configuration yourself instead of exporting it from the app, also set `inferenceProvider` to `anthropicAws`. Set `inferenceCredentialKind` to `interactive` for AWS sign-in, `vendor-profile` for an AWS profile, `static` for an API key, or `helper-script` for a helper script. AWS sign-in and AWS profiles also need `inferenceModels`.
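
As a sketch, a hand-written configuration for AWS sign-in could hold the following keys. The key names come from this page. The dictionary only lists keys and values and doesn't show a file format. All values are placeholders.

```python
CREDENTIAL_KINDS = {
    "AWS sign-in": "interactive",
    "AWS profile": "vendor-profile",
    "API key": "static",
    "Helper script": "helper-script",
}

config = {
    "inferenceProvider": "anthropicAws",
    "inferenceCredentialKind": CREDENTIAL_KINDS["AWS sign-in"],
    "inferenceAnthropicAwsRegion": "us-west-2",
    "inferenceAnthropicAwsWorkspaceId": "wrkspc_01AbCdEf23GhIj",
    "inferenceBedrockSsoStartUrl": "https://d-xxxxxxxxxx.awsapps.com/start",
    # The SSO region can differ from the workspace region.
    "inferenceBedrockSsoRegion": "us-east-1",
    "inferenceBedrockSsoAccountId": "123456789012",
    "inferenceBedrockSsoRoleName": "ClaudeInference",
    # Also set inferenceModels to a model list with at least one full model ID,
    # such as claude-sonnet-5-5.
}

for key, value in config.items():
    print(key, value)
```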

If you use a bootstrap server, the [keys that require user consent](/docs/third-party/claude-desktop/bootstrap#keys-that-require-user-consent) include those for **Workspace ID**, the **AWS SSO** fields, **AWS profile name**, **AWS config directory**, **AWS CLI path**, and both **Helper script** paths.
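
To see which of your keys fall into that group, you can map the field names to their keys. This sketch covers only the fields named here, so the list on the bootstrap page can be longer. The function name and the sample configuration are hypothetical.

```python
# Only the fields named on this page. The full list can include more keys.
CONSENT_KEYS = {
    "inferenceAnthropicAwsWorkspaceId",
    "inferenceBedrockSsoStartUrl",
    "inferenceBedrockSsoRegion",
    "inferenceBedrockSsoAccountId",
    "inferenceBedrockSsoRoleName",
    "inferenceBedrockProfile",
    "inferenceBedrockAwsDir",
    "inferenceBedrockAwsCliPath",
    "inferenceCredentialHelper",
    "inferenceCredentialHelperWindows",
}


def keys_needing_consent(config: dict[str, str]) -> list[str]:
    """Return the configured keys that appear in CONSENT_KEYS."""
    return sorted(CONSENT_KEYS & config.keys())


# Hypothetical configuration for a helper script.
config = {"inferenceProvider": "anthropicAws", "inferenceCredentialHelper": "/opt/example/helper"}
print(keys_needing_consent(config))  # ['inferenceCredentialHelper']
```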

## Allow network access to Claude Platform on AWS

Your firewall must allow the hosts listed on the **Claude Platform on AWS** tab under [Inference provider hosts](/docs/third-party/claude-desktop/firewall#inference-provider-hosts).

If you use AWS PrivateLink, turn on private DNS for the endpoint. Claude Desktop then reaches the endpoint at the same address.
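
With private DNS on, the host name should resolve to the endpoint's addresses inside your VPC. This sketch checks that from a device, assuming that the endpoint uses private IPv4 addresses. Take the host name from the firewall page. The addresses in the sample are hypothetical.

```python
import ipaddress
import socket


def resolve_ipv4(host: str) -> list[str]:
    """Return the IPv4 addresses that this device resolves for the host."""
    infos = socket.getaddrinfo(host, 443, family=socket.AF_INET, type=socket.SOCK_STREAM)
    return sorted({info[4][0] for info in infos})


def all_private(addresses: list[str]) -> bool:
    # Assumption: the PrivateLink endpoint has only private IPv4 addresses.
    return bool(addresses) and all(ipaddress.ip_address(a).is_private for a in addresses)


# Hypothetical lookup result, so the sample runs without a network.
print(all_private(["10.0.1.25", "10.0.2.31"]))  # True
```

To check a device, call `all_private(resolve_ipv4(host))`. A `False` result suggests that the device doesn't use the private DNS records.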

## Review of shell commands in Manual mode

In Claude Desktop 19.39161.1 or later, a session in the Claude tab in **Manual** mode asks your inference provider to review Claude's shell commands and the sub-agents that Claude starts, even when [`autoModeEnabled`](/docs/third-party/claude-desktop/configuration#automodeenabled) is `false`. The review also covers scheduled task runs and chats where [advanced file analysis](/docs/third-party/claude-desktop/chat#advanced-file-analysis) is on. No Claude Desktop setting turns this review off.

* **What the provider receives**: each request in such a session includes a description of the session, with details such as folder paths and a user name.
* **If the review flags a command**: the command doesn't run, and Claude doesn't ask the user.
* **If a command gets no verdict**: your [`builtinToolPolicy`](/docs/third-party/claude-desktop/configuration#builtintoolpolicy) decides. By default, the command runs, but Claude can refuse it if the request's content prevented the review, for example because the request was too long. With `Bash` set to `"ask"`, Claude asks the user first.
* **If you send requests through your own proxy**: have the proxy pass each request through unchanged. If the proxy refuses requests that ask for the review, turns in the Claude tab can fail.
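
The outcomes in this list can be sketched as a small function. It models the described behavior and isn't the app's code. The verdict labels and parameter names are hypothetical.

```python
from typing import Optional


def command_outcome(verdict: Optional[str], bash_policy: Optional[str] = None,
                    content_prevented_review: bool = False) -> str:
    """verdict is "flagged", or None for no verdict (hypothetical labels)."""
    if verdict == "flagged":
        return "blocked without asking the user"
    # No verdict: builtinToolPolicy decides.
    if bash_policy == "ask":
        return "asks the user first"
    if content_prevented_review:
        return "runs, but Claude can refuse it"
    return "runs"


print(command_outcome(None, bash_policy="ask"))  # asks the user first
```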

Your inference provider is Claude Platform on AWS, which Anthropic operates. Your users' conversations are [sent to Anthropic](#data-handling-on-claude-platform-on-aws).

## Code sessions in WSL

In Claude Desktop 20.10192.0 or later, Code sessions in Windows Subsystem for Linux (WSL) work with AWS sign-in. The WSL distribution must mount the Windows drive, as it does by default. Earlier versions can refuse to start these sessions. Claude Desktop refuses WSL sessions that use an AWS profile, so use an API key or a helper script instead.
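
The WSL rules for AWS sign-in and AWS profiles can be sketched as follows. The function name and the result labels are hypothetical.

```python
WSL_SIGN_IN_MIN = (20, 10192, 0)


def wsl_support(method: str, version: str, windows_drive_mounted: bool = True) -> str:
    """method is "AWS sign-in" or "AWS profile"."""
    if method == "AWS profile":
        return "refused"
    # AWS sign-in from here on.
    # Compare version parts as numbers, not as text.
    if tuple(int(part) for part in version.split(".")) < WSL_SIGN_IN_MIN:
        return "can be refused"
    if not windows_drive_mounted:
        return "needs the Windows drive mounted"
    return "supported"


print(wsl_support("AWS sign-in", "19.9903.0"))  # can be refused
```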

## Code sessions over SSH

In Claude Desktop 20.12914.0 or later, with AWS sign-in or an AWS profile, users [sign in to AWS on each macOS or Linux host](/docs/third-party/claude-desktop/ssh-remote-sessions#sign-in-on-the-host-with-aws-or-google). In an earlier version, these hosts need [a launcher](/docs/third-party/claude-desktop/code-launcher) that supplies the credential. For Code sessions on a Windows host, use an API key or a helper script.

> [!WARNING]
>
> Without a launcher, Claude Desktop passes the API key, or the key that the helper script prints, to the SSH host. The same user account on the host, or a root user, can get that key, so prefer a helper script that prints a [short-term key](https://platform.claude.com/docs/en/build-with-claude/claude-platform-on-aws#short-term-api-keys). List only hosts that you trust in `sshHostAllowlist`, as described under [Inference credentials on the remote host](/docs/third-party/claude-desktop/ssh-remote-sessions#inference-credentials-on-the-remote-host).
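
How the credential reaches an SSH host depends on the method, the host's operating system, the app version, and whether you use a launcher. This sketch restates those rules. The function name and the result labels are hypothetical.

```python
SSH_SIGN_IN_MIN = (20, 12914, 0)


def ssh_credential_path(method: str, host_os: str, version: str, has_launcher: bool) -> str:
    if method in ("API key", "Helper script"):
        # Without a launcher, the app passes the key to the host.
        return "app passes no credential" if has_launcher else "app passes the key to the host"
    # AWS sign-in or an AWS profile from here on.
    if host_os == "Windows":
        return "use an API key or a helper script"
    if tuple(int(part) for part in version.split(".")) >= SSH_SIGN_IN_MIN:
        return "user signs in to AWS on the host"
    return "launcher supplies it" if has_launcher else "launcher required"


print(ssh_credential_path("Helper script", "Linux", "20.12914.0", has_launcher=False))
# app passes the key to the host
```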

## Troubleshoot a failed connection test

| What you see | What to check |
| - | - |
| HTTP 400 | The workspace ID is complete |
| HTTP 401 | The key is current, and the region is the workspace's own region |
| HTTP 404 that names the model | The model ID is a Claude API model ID, not an Amazon Bedrock ID |
| The host isn't found | The region is spelled correctly |
| HTTP 403, or a message that outbound web identity federation is disabled | [Federation is turned on](#before-you-begin) for your AWS account, and the IAM principal has the permissions under [IAM policies](https://platform.claude.com/docs/en/build-with-claude/claude-platform-on-aws#iam-policies) |
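
If you collect failed tests from many devices, the table can be sketched as a lookup. The function is hypothetical, so adjust the text that it matches to the messages that you see.

```python
from typing import Optional


def what_to_check(status: Optional[int], message: str = "", model_id: str = "",
                  host_found: bool = True) -> str:
    """host_found is False when the test shows that the host isn't found."""
    # The table lists a message that outbound web identity federation is disabled.
    if status == 403 or "web identity federation" in message.lower():
        return "federation setting and IAM permissions"
    if status == 400:
        return "workspace ID"
    if status == 401:
        return "key and workspace region"
    if status == 404 and model_id and model_id in message:
        return "model ID"
    if not host_found:
        return "region spelling"
    return "not covered by the table"


print(what_to_check(401))  # key and workspace region
```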