# Code in Claude Desktop on 3P
Source: https://claude.com/docs/third-party/claude-desktop/code

Set up Code in Claude Desktop on 3P, keep your policy in effect beside Claude Code managed settings, and look up how each key applies

Code in Claude Desktop on third-party (3P) is the embedded [Claude Code](https://code.claude.com/docs/en/overview) interface. It runs the same Claude Code engine as the standalone CLI, with a graphical session manager, and it inherits your Claude Desktop on 3P configuration automatically.

## Set up Code

Set each key where your devices [get their configuration](/docs/third-party/claude-desktop/configuration-format#which-configuration-source-applies-on-a-device).

**1. Choose who gets Code**

Code is on by default. To keep it off some devices, [turn off Code](#turn-off-code) in the configuration that you deploy to them.

**2. Set the limits for sessions**

Choose the limits that you need:

* **Folders**: list the folders that Claude works in with [`allowedWorkspaceFolders`](/docs/third-party/claude-desktop/code-sandbox#allowed-workspace-folders), and limit reads with [`blockReadsOutsideWorkingDirectories`](/docs/third-party/claude-desktop/code-sandbox#reads-outside-the-working-directories)
* **Network**: list the hosts that shell commands can reach with [`allowedEgressHosts`](/docs/third-party/claude-desktop/code-sandbox#allowed-network-hosts). On a [Claude apps gateway](https://code.claude.com/docs/en/claude-apps-gateway), and on Claude Desktop versions earlier than 19.28495.0, use the key's [earlier name](/docs/third-party/claude-desktop/configuration#earlier-names-of-six-keys), `coworkEgressAllowedHosts`. The list doesn't block Web Fetch requests to other hosts. Before you leave the key unset, see [what an unset key does](/docs/third-party/claude-desktop/web-tools#unset-allowlist-in-code-sessions).
* **Tools**: remove tools with [`disabledBuiltinTools`](/docs/third-party/claude-desktop/configuration#disabledbuiltintools), or require approval with [`builtinToolPolicy`](/docs/third-party/claude-desktop/configuration#builtintoolpolicy)
* **Hooks, local MCP servers, and mods**: these run outside the sandbox, so [limit which of them run](/docs/third-party/claude-desktop/code-sandbox#what-runs-outside-the-sandbox)
* **Permission modes**: [configure Auto mode](/docs/third-party/claude-desktop/auto-mode), and remove bypass permissions mode with [`disableBypassPermissionsMode`](/docs/third-party/claude-desktop/configuration#disablebypasspermissionsmode)

**3. Prepare devices for the sandbox**

The folder and network limits apply to shell commands through a sandbox. Check [where the sandbox runs](/docs/third-party/claude-desktop/code-sandbox#where-the-sandbox-runs), because shell commands run unsandboxed on Windows devices and on some other machines and configurations. On Linux devices and Linux SSH hosts, [check and install two packages](/docs/third-party/claude-desktop/code-sandbox#prepare-linux-devices-and-ssh-hosts).

**4. Keep your policy beside Claude Code managed settings**

If a session has [Claude Code's own managed settings](#interaction-with-claude-code%E2%80%99s-own-managed-settings), Claude Code by default ignores Claude Desktop's [managed policy](#how-configuration-reaches-a-code-session), including the sandbox limits. To keep the policy, [merge the two policies](#merge-the-two-policies).

**5. Check that your policy applies**

Start a new Code session on a test device that runs Claude Desktop 5.1231.0 or later. If the session shows `Your organization's policy isn't fully applied on this computer`, follow [Policy status on the device](/docs/third-party/claude-desktop/code-policy-status). Even when the session doesn't show this message, Claude Code can still leave out part of your policy.

## How configuration reaches a Code session

When the app starts a Code session, it translates your Claude Desktop on 3P [configuration keys](/docs/third-party/claude-desktop/configuration) into the equivalent Claude Code settings and passes them to the session. You configure one profile, and the Claude and Code tabs both honor it. Each key reaches Claude Code in one of these ways:

* **[Always applied](/docs/third-party/claude-desktop/code-keys#always-applied)**: Claude Desktop passes keys such as your inference provider and models directly to the Claude Code process
* **[Applied as managed policy](/docs/third-party/claude-desktop/code-keys#applied-as-managed-policy)**: Claude Desktop supplies keys such as the sandbox's folder and network limits as policy, which [Claude Code's own managed settings](#interaction-with-claude-code%E2%80%99s-own-managed-settings) can replace. The limits on shell commands also depend on [where the sandbox runs](/docs/third-party/claude-desktop/code-sandbox#where-the-sandbox-runs) and [what runs outside the sandbox](/docs/third-party/claude-desktop/code-sandbox#what-runs-outside-the-sandbox). The sandbox can hide [saved logins](/docs/third-party/claude-desktop/code-sandbox#saved-ssh-and-cloud-logins).

![Diagram of the common cases, on two paths, from your Claude Desktop configuration to a Code session. Always applied keys, such as the provider and models, go directly to the session. Managed policy keys, such as the sandbox limits, depend on Claude Code managed settings. With no such settings, the policy applies. With parentSettingsBehavior set to merge, the policy is layered under those settings. Otherwise, Claude Code ignores the policy by default.](https://mintcdn.com/claude-ai/a6BdppoXz6Wm4vdx/images/third-party/diagrams/code-configuration-paths.svg?fit=max\&auto=format\&n=a6BdppoXz6Wm4vdx\&q=85\&s=17d5840d4536142b60fbe0ad7de1a932)

Server-managed settings, a Claude apps gateway, and a `policyHelper` [work differently](#merge-the-two-policies) from these common cases, and [some always-applied keys](/docs/third-party/claude-desktop/code-keys#always-applied) have exceptions.

## Interaction with Claude Code's own managed settings

> [!NOTE]
>
> For `claudeCodeProcessWrapperEnabled`, see [Start Code sessions through a corporate launcher](/docs/third-party/claude-desktop/code-launcher).

You can also configure Claude Code directly, in any of these ways:

* A [`managed-settings.json` file](https://code.claude.com/docs/en/settings#settings-files)
* An OS configuration profile for Claude Code
* A Windows registry policy under `HKLM\SOFTWARE\Policies\ClaudeCode`
* With the Claude API as the inference provider, [server-managed settings](https://code.claude.com/docs/en/server-managed-settings)

If a Code session has any of these, Claude Code treats it as the administrator policy. By default, Claude Code then ignores the [managed policy](/docs/third-party/claude-desktop/code-keys#applied-as-managed-policy) values that Claude Desktop supplies, except in a Code session that gets [`code` settings from a Claude apps gateway](https://code.claude.com/docs/en/claude-apps-gateway-config#apply-code-settings-in-the-code-tab). The [Always applied](/docs/third-party/claude-desktop/code-keys#always-applied) keys are unaffected.

Without any of those four sources, Claude Desktop's policy applies automatically and you don't need to set `parentSettingsBehavior`. When a guide has you set a key in Claude Code managed settings, follow [Add a key to Claude Code managed settings](/docs/third-party/claude-desktop/code-managed-settings).

### Merge the two policies

To have Claude Desktop's restrictions apply in addition to your Claude Code policy, set `parentSettingsBehavior` to `"merge"` in the Claude Code managed settings you deploy:

```json managed-settings.json
{
  "parentSettingsBehavior": "merge"
}
```

With `"merge"`, Claude Desktop's policy values are layered under your Claude Code policy. For how Claude Code combines the two policies, see [Let an embedding host add policy](https://code.claude.com/docs/en/managed-settings#let-an-embedding-host-add-policy) in the Claude Code documentation. This setting requires Claude Code v2.1.133 or later, which Claude Desktop on 3P includes.
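
If you already deploy a Claude Code policy, the key would sit beside your existing settings at the top level of the same file. In this sketch, the `permissions.deny` rule and its folder name are hypothetical stand-ins for whatever your policy already contains.

```json managed-settings.json
{
  "parentSettingsBehavior": "merge",
  "permissions": {
    "deny": ["Read(./hypothetical-secrets/**)"]
  }
}
```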

If `managedMcpServers` lists a server or `allowedPluginMcpServers` is set, `"merge"` also stops Code sessions from loading the MCP servers that users add to Claude Code. Before you deploy `"merge"`, check [which MCP servers load in Code sessions](/docs/third-party/claude-desktop/code-keys#mcp-servers-that-load-in-code-sessions).

Where you set `parentSettingsBehavior` differs for [server-managed settings](#server-managed-settings-with-the-claude-api) and for [a Claude apps gateway's `code` settings](#code-settings-from-a-claude-apps-gateway). If a device has several sources or uses a `policyHelper`, see [Apply your policy on the device](/docs/third-party/claude-desktop/code-policy-status#apply-your-policy-on-the-device). Claude Code never merges a `policyHelper`'s output with Claude Desktop's values.

> [!WARNING]
>
> With `"merge"`, two Claude Code policy keys weaken [`blockReadsOutsideWorkingDirectories`](/docs/third-party/claude-desktop/code-sandbox#reads-outside-the-working-directories). Leave both out of your Claude Code policy if you rely on the block.
>
> * **`sandbox.filesystem.allowManagedReadPathsOnly`**: limits the block to Claude's file tools, so a shell command that Claude Code recognizes as reading outside the working directories [needs approval](/docs/third-party/claude-desktop/code-sandbox#reads-outside-the-working-directories) instead of failing
> * **`allowManagedPermissionRulesOnly`**: removes the session's read access to its plugin and attachment folders, so skills that read their own files stop working

To check the result, see [Policy status on the device](/docs/third-party/claude-desktop/code-policy-status).

### Server-managed settings with the Claude API

With the [Claude API](/docs/third-party/claude-desktop/claude-api) as the inference provider, Code sessions ask Anthropic for the server-managed settings of [the organization that owns the credential](https://code.claude.com/docs/en/server-managed-settings#platform-availability). This applies whether the credential is an API key in your configuration, an API key from a credential helper, or comes from **Sign in with Claude Console**.

If that organization has server-managed settings, set [`parentSettingsBehavior`](https://code.claude.com/docs/en/managed-settings#let-an-embedding-host-add-policy) to `"merge"` in them to keep Claude Desktop's [policy values](/docs/third-party/claude-desktop/code-keys#applied-as-managed-policy). While server-managed settings apply, Claude Code by default [ignores most keys](https://code.claude.com/docs/en/managed-settings#how-claude-code-combines-managed-sources) in the device's `managed-settings.json` file, OS profile, or `HKLM` registry policy, and setting `"merge"` there has no effect.

### Code settings from a Claude apps gateway

In a session that gets [a Claude apps gateway's `code` settings](https://code.claude.com/docs/en/claude-apps-gateway-config#apply-code-settings-in-the-code-tab), those settings are the administrator policy, and `parentSettingsBehavior` defaults to `"merge"`. Set the key explicitly in those `code` settings instead of relying on the default: use `"merge"` to keep Claude Desktop's policy values, or `"first-wins"` to drop them.
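
For example, a fragment that drops Claude Desktop's policy values might look like the following. It shows only the key and its value as JSON. The surrounding gateway configuration and its file format aren't shown, so adapt the fragment to the format that your gateway uses.

```json
{
  "parentSettingsBehavior": "first-wins"
}
```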

To keep Claude Desktop's policy values, also set `"merge"` in the Claude Code managed settings on each device, because a session that starts without the gateway's `code` settings follows the device's settings instead.

## Turn Code features on or off

Remote sessions over SSH and the iOS Simulator are off by default.

### Remote sessions over SSH

To let users run Code sessions on another machine, [set up SSH remote sessions](/docs/third-party/claude-desktop/ssh-remote-sessions). They're off until you allow hosts, because a session can [send your inference credential to the host](/docs/third-party/claude-desktop/ssh-remote-sessions#inference-credentials-on-the-remote-host).

### iOS Simulator

Set [`iosSimulatorEnabled`](/docs/third-party/claude-desktop/configuration#iossimulatorenabled) to `true` to show the **iOS Simulator** pane in Code and to give Claude tools that build iOS apps, launch them in the simulator, and tap and type in them. The key is off by default. The feature works on Macs that run macOS 15 or later and have Xcode installed.
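
A minimal sketch, assuming you deploy the Claude Desktop configuration as JSON and add this key to the keys you already set:

```json
{
  "codeSurface": {
    "iosSimulatorEnabled": true
  }
}
```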

> [!WARNING]
>
> Claude's simulator tools run outside [the sandbox that Claude Desktop turns on](/docs/third-party/claude-desktop/code-sandbox), so `allowedEgressHosts`, `allowedWorkspaceFolders`, and `blockReadsOutsideWorkingDirectories` don't limit them. A build runs the project's own scripts, and the simulator uses the Mac's network and can open files in the user's home folder.

### Mods

Users can load their own mods, which run code outside the sandbox. See [what a mod can do without approval](/docs/third-party/claude-desktop/code-mods#what-a-mod-can-do-without-approval) and how to [stop user-installed mods from loading](/docs/third-party/claude-desktop/code-mods#stop-user-installed-mods-from-loading).

### Code Mode

[Code Mode](https://code.claude.com/docs/en/code-mode) is an experimental Claude Code feature in which Claude writes scripts that call its tools. It's off until a user turns it on in their own Claude Code `settings.json` file.

Users can turn on Code Mode when Claude Desktop connects directly to Amazon Bedrock, Amazon Bedrock Mantle, Google Cloud's Agent Platform, or Microsoft Foundry, and isn't managed from the [Enterprise Admin Console](/docs/third-party/claude-desktop/admin-console). Code sessions on the device and on Linux and macOS [SSH hosts](/docs/third-party/claude-desktop/ssh-remote-sessions) can then run in Code Mode.

To keep Code Mode off, add `REPL` to [`disabledBuiltinTools`](/docs/third-party/claude-desktop/configuration#disabledbuiltintools). On a device that gets its configuration from a bootstrap server or from a [managed source](/docs/third-party/claude-desktop/configuration-format#where-claude-desktop-reads-configuration-on-a-device) such as an MDM profile, Code Mode also stays off while any of these is true:

* [`allowedEgressHosts`](/docs/third-party/claude-desktop/configuration#allowedegresshosts) doesn't contain `*`, unless you [allow Code Mode where you require the sandbox](#allow-code-mode-where-you-require-the-sandbox)
* [`allowedWorkspaceFolders`](/docs/third-party/claude-desktop/configuration#allowedworkspacefolders) is set
* `disabledBuiltinTools` removes a tool from Code sessions
* [`builtinToolPolicy`](/docs/third-party/claude-desktop/configuration#builtintoolpolicy) sets a tool or a rule to `"ask"`

Whichever of these settings you use, a session that already runs in Code Mode on an SSH host can stay in Code Mode until the user archives or deletes the session.
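
The `REPL` entry might look like this sketch of the value of `disabledBuiltinTools`, which is a list of tool names. If you already remove other tools, add `REPL` to the existing list.

```json
["REPL"]
```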

#### Allow Code Mode where you require the sandbox

In Claude Desktop 19.39161.0 or later, you can let users turn on Code Mode in sessions that use [the sandbox](/docs/third-party/claude-desktop/code-sandbox). Code Mode still stays off if `allowedWorkspaceFolders` is set or one of the [limits on built-in tools](#code-mode) applies.

> [!WARNING]
>
> Claude's scripts run outside the sandbox. If a web page or a file misleads Claude, a script can act with the user's full access and reach hosts outside `allowedEgressHosts`.

1. In Claude Desktop's configuration, set [`codeModeWithSandboxEnabled`](/docs/third-party/claude-desktop/configuration#codemodewithsandboxenabled) to `true`.
2. If [Claude Code managed settings](https://code.claude.com/docs/en/managed-settings) on the device or on an SSH host also require the sandbox, set `sandbox.allowCodeMode` to `true` in each file or profile that requires it.
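
The two steps change two different configurations, sketched here as JSON fragments. The first belongs in Claude Desktop's configuration:

```json
{
  "codeSurface": {
    "codeModeWithSandboxEnabled": true
  }
}
```

The second belongs in the Claude Code managed settings. `sandbox.allowCodeMode` is a key nested inside the `sandbox` object, so you add it to the `sandbox` settings the file already has.

```json managed-settings.json
{
  "sandbox": {
    "allowCodeMode": true
  }
}
```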

### Nested sessions

To stop Claude from starting nested sessions (separate sessions for a task), add `mcp__ccd_session__start_session` and `mcp__ccd_session__hand_off_to_session` to [`disabledBuiltinTools`](/docs/third-party/claude-desktop/configuration#disabledbuiltintools). Claude then can't start a nested session, even at a user's request or from inside one. Add the names where your devices get their configuration:

* **[In-app configuration window](/docs/third-party/claude-desktop/in-app-configuration#set-up-a-device-without-mdm) or [Enterprise Admin Console](/docs/third-party/claude-desktop/admin-console-migration#start-from-an-existing-configuration-file)**: the tool picker doesn't list these names, so import your full configuration as JSON with the names added. In the console, the import replaces your configuration, so start from [the current configuration](/docs/third-party/claude-desktop/admin-console-api#read-the-configuration).
* **MDM profile or bootstrap server**: add the names to your profile or to the server's response
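
As a sketch, the value of `disabledBuiltinTools`, which is a list of tool names, might look like this. It's only a fragment, so add the names to your full configuration before you import anything.

```json
[
  "mcp__ccd_session__start_session",
  "mcp__ccd_session__hand_off_to_session"
]
```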

## Turn off Code

To turn off Code, set [`isClaudeCodeForDesktopEnabled`](/docs/third-party/claude-desktop/configuration#isclaudecodefordesktopenabled) to `false` in your Claude Desktop on 3P configuration. Users can no longer open Code. The Claude tab is unaffected.

To give users only Code, set `desktopHome` to `off` and keep Code on. For what `desktopHome` does, see [Unified Claude](/docs/third-party/claude-desktop/unified-claude).
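
One possible Code-only fragment follows, in the JSON form for non-MDM users or Bootstrap. `desktopHome` takes `off` as a string under `chatSurface`, and the fragment leaves out `isClaudeCodeForDesktopEnabled` because Code is on by default.

```json
{
  "chatSurface": {
    "desktopHome": "off"
  }
}
```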

Turning off Code doesn't delete Code sessions or their conversations on users' devices. The app still deletes them after a period without activity if you set [`codeSessionRetentionDays`](/docs/third-party/claude-desktop/data-storage#automatic-deletion-of-idle-sessions).
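
For example, the key takes a whole number of days from 1 to 3650, and a fragment like this one would set the idle period in a JSON configuration, where the key is `codeDays` under `sessionRetention`. The value `30` is a hypothetical choice, not a recommended default.

```json
{
  "sessionRetention": {
    "codeDays": 30
  }
}
```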

## Next steps

* [Prepare Linux devices and SSH hosts](/docs/third-party/claude-desktop/code-sandbox#prepare-linux-devices-and-ssh-hosts) for the sandbox
* See how Claude reads [plugin files](/docs/third-party/claude-desktop/code-sandbox#plugin-files-under-allowedworkspacefolders), and how [file path rules](/docs/third-party/claude-desktop/code-sandbox#file-path-rules-and-shell-commands) apply to shell commands
* [Tune the Auto mode classifier](/docs/third-party/claude-desktop/auto-mode#tune-the-auto-mode-classifier), or [set Auto mode rules in Claude Code managed settings](/docs/third-party/claude-desktop/auto-mode#set-auto-mode-rules-in-claude-code-managed-settings)
* [Choose the Auto mode classifier model](/docs/third-party/claude-desktop/auto-mode#choose-the-auto-mode-classifier-model)
* [Run vetted connector tools without classifier review](/docs/third-party/claude-desktop/auto-mode#run-vetted-connector-tools-without-classifier-review)
* [Start Code sessions through a corporate launcher](/docs/third-party/claude-desktop/code-launcher), and check for [devices that skip it](/docs/third-party/claude-desktop/code-launcher#devices-that-skip-the-corporate-launcher)
* On macOS, [renew a launcher's gateway token](/docs/third-party/claude-desktop/code-launcher#renew-the-gateway-token-that-a-launcher-sets-on-macos), or use [a launcher with its own sandbox](/docs/third-party/claude-desktop/code-launcher#a-launcher-with-its-own-sandbox-on-macos)