# How configuration keys apply in Code sessions
Source: https://claude.com/docs/third-party/claude-desktop/code-keys

Look up what each Claude Desktop on 3P configuration key does in Code sessions, and whether Claude Code managed settings can replace it

Claude Desktop passes its configuration keys to each [Code](/docs/third-party/claude-desktop/code) session either directly, as [always applied](#always-applied) keys, or as [managed policy](#applied-as-managed-policy). For each key's values and defaults, see the [configuration reference](/docs/third-party/claude-desktop/configuration).

## Always applied

These keys are passed directly to the Claude Code process as environment variables or launch options. They take effect on every Code session and, except where a row below says otherwise, cannot be overridden by user-level Claude Code settings or by a separately deployed `managed-settings.json`.

| Claude Desktop on 3P key | Effect in Code sessions |
| - | - |
| `inferenceProvider` and all provider credential keys (`inferenceGateway*`, `inferenceAnthropicApiKey`, `inferenceAnthropicAws*`, `inferenceAnthropicGoogleCloud*`, `inferenceVertex*`, `inferenceBedrock*`, `inferenceFoundry*`, `inferenceCredentialHelper*`) | Selects the inference backend and supplies credentials. Code sessions use the same provider and endpoint as tasks, and the same credentials unless [your organization's launcher](/docs/third-party/claude-desktop/code-launcher) starts them or an SSH session uses [an AWS or Google sign-in on the host](/docs/third-party/claude-desktop/ssh-remote-sessions#sign-in-on-the-host-with-aws-or-google). |
| `inferenceModels` | Populates the model picker. The first entry is the default for new Code sessions. |
| `autoModeEnabled` | Controls **Auto mode**. A separately deployed Claude Code managed-settings file can also turn the mode off. See [Turn Auto mode on or off](/docs/third-party/claude-desktop/auto-mode#turn-auto-mode-on-or-off). |
| `autoModeClassifierModel` | Sets the model for Claude Code's built-in safety check in **Auto mode**, until that check ends. Claude Code managed settings that set `CLAUDE_CODE_AUTO_MODE_MODEL` can take priority. See [Choose the Auto mode classifier model](/docs/third-party/claude-desktop/auto-mode#choose-the-auto-mode-classifier-model). |
| `scheduledTasksEnabled` | When `false`, no scheduled task starts in either tab, and Code hides its list of scheduled tasks, except that tasks saved on the device stay listed until the user deletes them. Code sessions start without Claude Code's in-session scheduling tools, so the `/loop` command cannot schedule recurring work. |
| `disabledBuiltinTools` | Removes the listed tools from Code sessions, except a web tool that you [remove only outside Code](/docs/third-party/claude-desktop/web-tools#disabling-web-tools). A `Read(…)` rule applies to Claude's file tools, and [only in part to shell commands](/docs/third-party/claude-desktop/code-sandbox#file-path-rules-and-shell-commands). Tools your provider doesn't support, such as WebSearch on Amazon Bedrock, are removed automatically in addition to your list. To stop nested sessions, see [Nested sessions](/docs/third-party/claude-desktop/code#nested-sessions). |
| `builtinToolPolicy` | Tools set to `"ask"` require approval on each call in Code sessions. Argument-scoped rules such as `Bash(curl *)` are [applied as managed policy](#applied-as-managed-policy) instead. |
| [`disableBypassPermissionsMode`](/docs/third-party/claude-desktop/configuration#disablebypasspermissionsmode) | Removes bypass permissions mode. The app stops offering the mode, and a session that requests it starts in a stricter permission mode instead, regardless of Claude Code managed-settings precedence. The key requires Claude Desktop 1.46388.1 or later. A separately deployed Claude Code managed-settings file that sets `permissions.disableBypassPermissionsMode` to `"disable"` removes the mode as well. |
| `skipWebFetchPreflight` | Turns off Claude Code's Web Fetch [domain check](/docs/third-party/claude-desktop/web-tools#web-fetch) against `api.anthropic.com`. A separately deployed Claude Code managed-settings file that sets `skipWebFetchPreflight` takes precedence. |
| `managedMcpServers` | Makes the same managed MCP servers available in Code sessions. The app handles the connection and authentication; the Code session sees only the resulting tool list. |
| `mcpToolTimeoutSec` | Applies your per-call MCP tool timeout to Code sessions as well, taking precedence over a user-set `MCP_TOOL_TIMEOUT`. |
| `organizationInstructions` | Appended to the Code session's system prompt after Claude Code's own. `CLAUDE.md` instructions still apply. |
| `otlpEndpoint`, `otlpProtocol`, `otlpHeaders`, `otlpResourceAttributes` | Routes Claude Code's OpenTelemetry metrics and logs to your collector. See [Export telemetry to your collector](/docs/third-party/claude-desktop/telemetry-export). |
| `disableEssentialTelemetry`, `disableNonessentialTelemetry` | Disables Claude Code's crash reporting and usage telemetry to Anthropic, as in the Claude tab. `disableNonessentialTelemetry` also stops [automatic plugin updates](/docs/third-party/claude-desktop/extensions#automatic-plugin-updates-in-local-code-sessions) in local Code sessions, unless a user sets Claude Code's `FORCE_AUTOUPDATE_PLUGINS` variable. |
| `disableAutoUpdates` | Stops [automatic plugin updates](/docs/third-party/claude-desktop/extensions#automatic-plugin-updates-in-local-code-sessions) in local Code sessions, unless a user sets Claude Code's `FORCE_AUTOUPDATE_PLUGINS` variable. The embedded Claude Code engine never self-updates regardless of this key; its version is managed by the app's own updater. |
| `inferenceMaxTokensPerWindow`, `inferenceTokenWindowHours` | The token budget is shared across chats, tasks, and Code sessions, and enforced before each turn and while a turn runs. See [Token budget in Code sessions](#token-budget-in-code-sessions). |
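
Precedence differs from row to row: the Claude Desktop key can win, the Claude Code managed-settings file can win, either source can be enough, or a user's variable can override the key. The following minimal sketch models one row of each kind. It isn't the app's code. The function names are hypothetical.

```python
from typing import Any, Mapping

# Illustrative model only. All function names are hypothetical.
Settings = Mapping[str, Any]


def mcp_timeout_source(desktop: Settings, user_env: Settings) -> str:
    """The Claude Desktop key wins over a user-set MCP_TOOL_TIMEOUT."""
    if "mcpToolTimeoutSec" in desktop:
        return "desktop"
    return "user" if "MCP_TOOL_TIMEOUT" in user_env else "default"


def skips_web_fetch_preflight(desktop: Settings, managed: Settings) -> bool:
    """A managed-settings file that sets the key wins over Claude Desktop."""
    key = "skipWebFetchPreflight"
    return bool(managed.get(key, desktop.get(key, False)))


def bypass_mode_removed(desktop: Settings, managed: Settings) -> bool:
    """Either source is enough to remove bypass permissions mode."""
    permissions = managed.get("permissions", {})
    return (
        bool(desktop.get("disableBypassPermissionsMode"))
        or permissions.get("disableBypassPermissionsMode") == "disable"
    )


def plugin_updates_stopped(desktop: Settings, user_env: Settings) -> bool:
    """Either key stops plugin updates in local sessions, unless the user forces them."""
    if "FORCE_AUTOUPDATE_PLUGINS" in user_env:
        return False
    return bool(
        desktop.get("disableAutoUpdates") or desktop.get("disableNonessentialTelemetry")
    )
```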

### Saved approvals for MCP tools

[`mcpPersistentAlwaysAllowEnabled`](/docs/third-party/claude-desktop/configuration#mcppersistentalwaysallowenabled) also applies to Code sessions. When it's `false`, the approval prompt for an MCP tool offers **Allow for this session** in place of **Always allow**, and the approval isn't saved to Claude Code's settings files. Hooks, and allow rules already in those files, keep allowing the tool until someone removes them. The one exception is the [built-in Microsoft 365 connector's write tools](/docs/third-party/claude-desktop/connectors-m365-local-permissions#approvals-that-last-for-write-tools): when the key is `false`, Claude Desktop ignores the allow rules that users saved for them. A hook can still allow these tools.
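
A minimal sketch of how these rules combine for a single MCP tool call, assuming no other key, `toolPolicy` value, or permission mode affects the call. The function, its parameters, and its return values are hypothetical.

```python
def mcp_tool_outcome(
    persistent_always_allow: bool,  # value of mcpPersistentAlwaysAllowEnabled
    saved_allow_rule: bool,  # an allow rule is already in Claude Code's settings files
    hook_allows: bool,
    m365_write_tool: bool,
) -> str:
    """Hypothetical model. Assumes no other key or policy affects the call."""
    if hook_allows:
        return "allowed"  # a hook can allow the tool whatever the key says
    # With the key off, saved rules for Microsoft 365 write tools are ignored.
    rule_ignored = m365_write_tool and not persistent_always_allow
    if saved_allow_rule and not rule_ignored:
        return "allowed"
    if persistent_always_allow:
        return "prompt: Always allow"
    return "prompt: Allow for this session"


# Key off, rule saved earlier: an ordinary tool stays allowed.
print(mcp_tool_outcome(False, True, False, False))  # allowed
# Same setup for a Microsoft 365 write tool: the user is asked again.
print(mcp_tool_outcome(False, True, False, True))  # prompt: Allow for this session
```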

[`mcpWriteToolsAlwaysAllowEnabled`](/docs/third-party/claude-desktop/configuration#mcpwritetoolsalwaysallowenabled) doesn't apply to most tools in local Code sessions. In Claude Desktop 20.12914.0 or later, it applies there to the [built-in Microsoft 365 connector's write tools](/docs/third-party/claude-desktop/connectors-m365-local-permissions#approvals-that-last-for-write-tools). For scheduled tasks, see [Tool approvals on scheduled tasks](/docs/third-party/claude-desktop/configuration#tool-approvals-on-scheduled-tasks).

In version 20.10192.0 or later, Claude Desktop can keep an **Always allow** choice from a Code session on an SSH host for later sessions on that host. This applies to tools of your `managedMcpServers`, other than a built-in connector's write tools, and only if the connection uses the device's OpenSSH client. Over the app's [built-in SSH client](/docs/third-party/claude-desktop/ssh-clients#choose-the-ssh-client), the approval lasts only for the session. Claude asks again if you change how the server's entry connects, such as its address. Users can remove these approvals in **Settings > Code**, under **Allowed connector tools for SSH**.

If you set `mcpPersistentAlwaysAllowEnabled` or `mcpWriteToolsAlwaysAllowEnabled` to `false`, Claude Desktop neither keeps nor uses these approvals. In Claude Desktop 20.12914.0 or later, `mcpWriteToolsAlwaysAllowEnabled` no longer affects tools that the server marks as read-only. Setting `mcpPersistentAlwaysAllowEnabled` to `false` still ends the approvals for all tools.

In version 20.24353.0 or later, Claude Desktop also keeps **Always allow** on an SSH host for the [built-in Microsoft 365 connector's write tools](/docs/third-party/claude-desktop/connectors-m365-local-permissions#approvals-that-last-for-write-tools) that offer that choice.
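
Whether an approval outlasts an SSH session depends on the app version, the SSH client, two keys, and the kind of tool. The following sketch puts those conditions in one place for tools other than a built-in connector's write tools. All names are hypothetical.

```python
from dataclasses import dataclass


@dataclass(frozen=True)
class Tool:
    """Hypothetical description of a tool of a managed MCP server."""

    read_only: bool = False  # the server marks the tool as read-only


def ssh_approval_kept(
    version: tuple[int, int, int],
    uses_openssh: bool,
    tool: Tool,
    persistent_always_allow: bool = True,  # mcpPersistentAlwaysAllowEnabled
    write_tools_always_allow: bool = True,  # mcpWriteToolsAlwaysAllowEnabled
) -> bool:
    """Return True if Always allow carries over to later sessions on the host."""
    if version < (20, 10192, 0) or not uses_openssh:
        return False
    if not persistent_always_allow:
        return False  # ends the approvals for all tools
    read_only_exempt = tool.read_only and version >= (20, 12914, 0)
    if not write_tools_always_allow and not read_only_exempt:
        return False
    return True


reader = Tool(read_only=True)
print(ssh_approval_kept((20, 10192, 0), True, reader, write_tools_always_allow=False))  # False
print(ssh_approval_kept((20, 12914, 0), True, reader, write_tools_always_allow=False))  # True
```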

### Claude's control of your MCP servers

In Code sessions on Claude Desktop 20.24353.0 or later, Claude can check which of your `managedMcpServers` work, reconnect a server that failed, and turn a server on or off for the user. Outside **Auto mode** and bypass permissions mode, Claude asks the user before it turns a server on or off.

### Token budget in Code sessions

The following tokens also count toward the budget that [`inferenceMaxTokensPerWindow`](/docs/third-party/claude-desktop/configuration#inferencemaxtokensperwindow) sets:

* **Claude Desktop 5.1231.0 or later**: tokens from [subagents](https://code.claude.com/docs/en/sub-agents) and [conversation compaction](/docs/third-party/claude-desktop/gateway-context-window)
* **Claude Desktop 6.6395.0 or later**: tokens from Claude Code's [built-in safety check](/docs/third-party/claude-desktop/auto-mode#choose-the-auto-mode-classifier-model) in **Auto mode**, and from responses that users stop partway
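
The same work can therefore use more of the budget on a later version. A minimal sketch, with hypothetical source labels and made-up token counts, that covers only the sources listed above:

```python
# First version that counts each source. The labels are hypothetical.
FIRST_COUNTED = {
    "subagents": (5, 1231, 0),
    "compaction": (5, 1231, 0),
    "auto_mode_check": (6, 6395, 0),
    "stopped_responses": (6, 6395, 0),
}


def parse_version(text: str) -> tuple[int, ...]:
    """Turn a dotted version into integers so that it compares numerically."""
    return tuple(int(part) for part in text.split("."))


def counted_tokens(usage: dict[str, int], version: str) -> int:
    """Sum the tokens from these sources that count toward the budget on the given version."""
    current = parse_version(version)
    return sum(
        tokens
        for source, tokens in usage.items()
        if current >= FIRST_COUNTED[source]
    )


# Made-up token counts, for illustration only.
usage = {
    "subagents": 12_000,
    "compaction": 3_000,
    "auto_mode_check": 1_000,
    "stopped_responses": 500,
}
print(counted_tokens(usage, "5.1231.0"))  # 15000
print(counted_tokens(usage, "20.12914.0"))  # 16500
```

The sketch compares versions as integers because a text comparison would sort `20.12914.0` before `6.6395.0`.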

In Claude Desktop 20.12914.0 or later, when a user reaches the budget, Claude finishes its current answer and the steps in it, and stops before its next request to the model. Usage can therefore go over the budget. Claude instead stops at once in these cases:

* In the user's other chats and sessions
* In sessions over SSH or in WSL
* While another message from the user is waiting
* While Claude has work running in the background
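
A minimal sketch of both behaviors, with hypothetical names and made-up token counts. It simplifies the finishing case to a budget check before each request to the model, which is enough to show why usage can end up over the budget.

```python
def stops_at_once(
    other_session: bool,  # not the chat or session that reached the budget
    ssh_or_wsl: bool,
    message_waiting: bool,
    background_work: bool,
) -> bool:
    """Hypothetical helper: any one condition means Claude doesn't finish first."""
    return other_session or ssh_or_wsl or message_waiting or background_work


def usage_when_finishing(used: int, budget: int, request_costs: list[int]) -> int:
    """Simplified model: check the budget before each request, never during one."""
    for cost in request_costs:
        if used >= budget:
            break  # stop before the next request to the model
        used += cost  # a request that has started runs to the end
    return used


# Made-up numbers: the second request starts under the budget and ends over it.
print(usage_when_finishing(90_000, 100_000, [8_000, 6_000, 5_000]))  # 104000
```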

In Claude Desktop 20.10192.0 or later, a local Code session, or one on an SSH host, that the budget stopped can continue by itself when the next window starts. Claude Desktop sends the session a message that asks Claude to continue, even while nobody is at the device, and the session keeps its permission mode. The new tokens count toward the new window. Claude Desktop doesn't continue the session if the next window starts more than 24 hours later.
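
These conditions can be sketched as a single check for a local Code session or one on an SSH host. The names are hypothetical.

```python
from datetime import timedelta

MAX_WAIT = timedelta(hours=24)


def can_auto_continue(
    version: tuple[int, int, int],
    wait: timedelta,  # how much later the next window starts
) -> bool:
    """Return True if a session that the budget stopped can continue by itself."""
    if version < (20, 10192, 0):
        return False
    return wait <= MAX_WAIT


print(can_auto_continue((20, 10192, 0), timedelta(hours=5)))  # True
print(can_auto_continue((20, 10192, 0), timedelta(hours=30)))  # False
```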

A user can keep sessions from continuing by themselves by clearing **Auto-continue when limits reset** on the card that reports the limit. The choice applies to all of the user's Code sessions on the device until the user selects the checkbox again. To have the checkbox start out cleared for everyone, set `autoContinueAtUsageLimit` to `false` in Claude Code managed settings on users' devices, as described in [Add a key to Claude Code managed settings](/docs/third-party/claude-desktop/code-managed-settings).
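
If you generate your managed settings with a script, a minimal sketch like this one adds the key and keeps the settings you already deploy. It assumes the key sits at the top level of the JSON object, and the helper name is hypothetical. Follow the linked page for where the settings go on each device.

```python
import json


def clear_auto_continue(managed_settings_json: str) -> str:
    """Hypothetical helper: set the key and leave every other setting unchanged."""
    settings = json.loads(managed_settings_json)
    # Assumption: autoContinueAtUsageLimit is a top-level key.
    settings["autoContinueAtUsageLimit"] = False
    return json.dumps(settings, indent=2)


existing = '{"permissions": {"disableBypassPermissionsMode": "disable"}}'
print(clear_auto_continue(existing))
```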

## Applied as managed policy

These keys are translated into Claude Code [managed settings](https://code.claude.com/docs/en/settings#settings-files) and supplied to the session as policy. They take precedence over user and project settings, but a [separate Claude Code policy](/docs/third-party/claude-desktop/code#interaction-with-claude-code%E2%80%99s-own-managed-settings), if you have deployed one, can replace them. For the MCP keys, also see [MCP servers that load in Code sessions](#mcp-servers-that-load-in-code-sessions).

| Claude Desktop on 3P key | Claude Code policy it produces |
| - | - |
| `allowedEgressHosts` | A network sandbox restricted to your hosts, `allowManagedDomainsOnly`, and `WebFetch` allow rules for the same hosts, which [don't block other hosts](/docs/third-party/claude-desktop/web-tools#how-the-egress-allowlist-applies-in-code-sessions). Entries that are [objects](/docs/third-party/claude-desktop/web-tools#open-public-pages-or-package-sites) can apply differently. See [Allowed network hosts](/docs/third-party/claude-desktop/code-sandbox#allowed-network-hosts). |
| `allowedWorkspaceFolders` | A filesystem sandbox for shell commands. The roots are also passed as `additionalDirectories` at launch, and that part always applies, regardless of managed-settings precedence. See [Allowed workspace folders](/docs/third-party/claude-desktop/code-sandbox#allowed-workspace-folders). |
| `blockReadsOutsideWorkingDirectories` | Claude Code's `permissions.blockReadsOutsideWorkingDirectories` for Code sessions. See [Reads outside the working directories](/docs/third-party/claude-desktop/code-sandbox#reads-outside-the-working-directories). |
| `managedMcpServers` | `strictPluginOnlyCustomization` set to `["mcp"]`, if at least one entry isn't `policy-only`. Per-tool [`toolPolicy`](/docs/third-party/claude-desktop/configuration#tool-permissions-for-managed-mcp-servers) values on each server become `permissions.deny` (for `blocked`) or `permissions.ask` (for `ask`) rules against the corresponding `mcp__<server>__<tool>` names. In local Code sessions and Code sessions on an SSH host, `allow` doesn't pre-approve the tool. |
| [`strictPluginOnlyCustomization`](/docs/third-party/claude-desktop/configuration#strictpluginonlycustomization) | When the list holds `"mcp"`, `strictPluginOnlyCustomization` set to `["mcp"]`. Requires Claude Desktop 19.56994.0 or later. |
| `isLocalDevMcpEnabled` | When `false` and `allowedPluginMcpServers` is unset, an `allowedMcpServers` list that admits remote servers and [some of your plugins' local servers](/docs/third-party/claude-desktop/extensions#restrict-mcp-servers), with `allowManagedMcpServersOnly`, whether or not `managedMcpServers` is set. |
| `allowedPluginMcpServers` | `strictPluginOnlyCustomization` set to `["mcp"]` together with an `allowedMcpServers` list holding your entries and `allowManagedMcpServersOnly`, whether or not `managedMcpServers` is set. |
| `deniedPluginMcpServers` | A `deniedMcpServers` list holding your entries, whether or not `allowedPluginMcpServers` is set. |
| `userPluginMarketplacesEnabled` | When `false`, a `strictKnownMarketplaces` allowlist. See [Controlling user extensions](/docs/third-party/claude-desktop/extensions#controlling-user-extensions) for what the key does. |
| `builtinToolPolicy`, argument-scoped rules such as `Bash(curl *)` | A `permissions.ask` rule for each rule set to `"ask"`. |
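
To show how several rows feed the same policy, the following sketch translates four of the keys into a settings object. It isn't the app's translation. `ManagedServer`, its fields, and the server and tool names are hypothetical stand-ins for a `managedMcpServers` entry. The sketch also uses a parenthesis to recognize an argument-scoped rule.

```python
import json
from dataclasses import dataclass, field
from typing import Any, Optional


@dataclass
class ManagedServer:
    """Hypothetical stand-in for one managedMcpServers entry."""

    name: str
    policy_only: bool = False
    tool_policy: dict[str, str] = field(default_factory=dict)


def build_policy(
    servers: list[ManagedServer],
    builtin_tool_policy: dict[str, str],
    strict_plugin_only: list[str],
    allowed_plugin_servers: Optional[list[Any]],  # None means the key is unset
) -> dict[str, Any]:
    deny: list[str] = []
    ask: list[str] = []
    for server in servers:
        for tool, value in server.tool_policy.items():
            rule = f"mcp__{server.name}__{tool}"
            if value == "blocked":
                deny.append(rule)
            elif value == "ask":
                ask.append(rule)
            # In local and SSH Code sessions, "allow" doesn't pre-approve the tool.
    # A parenthesis marks an argument-scoped rule such as Bash(curl *).
    ask += [r for r, v in builtin_tool_policy.items() if v == "ask" and "(" in r]

    policy: dict[str, Any] = {}
    if (
        any(not server.policy_only for server in servers)
        or "mcp" in strict_plugin_only
        or allowed_plugin_servers is not None
    ):
        policy["strictPluginOnlyCustomization"] = ["mcp"]
    if allowed_plugin_servers is not None:
        # The list holds your entries.
        policy["allowedMcpServers"] = list(allowed_plugin_servers)
        policy["allowManagedMcpServersOnly"] = True
    permissions = {key: rules for key, rules in (("deny", deny), ("ask", ask)) if rules}
    if permissions:
        policy["permissions"] = permissions
    return policy


# Hypothetical server and tool names.
tickets = ManagedServer(
    "tickets", tool_policy={"delete": "blocked", "update": "ask", "search": "allow"}
)
example = build_policy([tickets], {"Bash(curl *)": "ask", "WebFetch": "ask"}, [], None)
print(json.dumps(example, indent=2))
```

The plain `WebFetch` entry produces no rule here, because a `builtinToolPolicy` entry without arguments is [always applied](#always-applied) instead.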

If you use the Enterprise Admin Console, also see [which of its Claude Code settings apply in Code sessions](/docs/third-party/claude-desktop/admin-console-claude-code#add-claude-code-settings-as-json).

> [!WARNING]
>
> The network and filesystem sandboxes [don't run on every device](/docs/third-party/claude-desktop/code-sandbox#where-the-sandbox-runs). Even where they run, [hooks, local MCP servers, mods, and other processes run outside them](/docs/third-party/claude-desktop/code-sandbox#what-runs-outside-the-sandbox).

### MCP servers that load in Code sessions

A user can define MCP servers on Claude Code's side, in `~/.claude.json`, in a project's `.mcp.json`, or with `claude mcp add`. The policy from each key decides which servers load:

* **`managedMcpServers`, with at least one entry that isn't `policy-only`**: the Code session doesn't load MCP servers that users define on Claude Code's side. Your managed servers, which the app connects and supplies to the session itself, and MCP servers bundled in plugins still load.
* **[`strictPluginOnlyCustomization`](/docs/third-party/claude-desktop/configuration#strictpluginonlycustomization) set to `["mcp"]`**: the Code session doesn't load MCP servers that users define on Claude Code's side, even if `managedMcpServers` lists no server. Update all your devices to Claude Desktop 19.56994.0 or later first, because on an earlier version the key [can turn off other settings](/docs/third-party/claude-desktop/mdm#keys-that-an-earlier-version-does-not-recognize).
* **`isLocalDevMcpEnabled` set to `false`, with `allowedPluginMcpServers` unset**: the Code session refuses local (stdio) servers bundled in plugins from marketplaces or in plugins users install themselves, apart from the [servers of plugins that you require or install automatically](/docs/third-party/claude-desktop/extensions#restrict-mcp-servers). It also refuses local servers that users define on Claude Code's side. Those plugins' remote servers still connect. Your managed servers and the servers from the organization plugins directory aren't subject to this limit, except for that directory's `.mcpb` and `.dxt` files.
* **`isDesktopExtensionEnabled` set to `false`, or `isDesktopExtensionSignatureRequired` set to `true`**: in Claude Desktop 20.10192.0 or later, the Code session doesn't start the servers that plugins bundle as `.mcpb` or `.dxt` files. See [Restrict MCP servers](/docs/third-party/claude-desktop/extensions#restrict-mcp-servers).
* **`allowedPluginMcpServers`**: the Code session doesn't load MCP servers that users define on Claude Code's side. MCP servers bundled in plugins from marketplaces, or in plugins users install themselves, connect only when their URL matches an entry. No such plugin's local (stdio) server is admitted, and an empty list admits none. Your managed servers and the servers from the organization plugins directory still load. If `isLocalDevMcpEnabled` is also `false`, that directory's `.mcpb` and `.dxt` files don't start.
* **`deniedPluginMcpServers`**: when the key is unset or its list is empty, the app sets no `deniedMcpServers` list. When the value is not a list, or holds an entry that the app can't read, the app sets a list whose one entry is `*`, a pattern that matches every URL. See the [`deniedPluginMcpServers` reference](/docs/third-party/claude-desktop/configuration#deniedpluginmcpservers) for what the setting does and what an entry matches.
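
The rules in this list can be sketched as one decision per server. All names, origin labels, and URLs are hypothetical. The sketch models Claude Desktop 20.24353.0 or later, swaps in a simple `*` wildcard match on `serverUrl` for the app's own entry matching, and takes the check for a readable entry as a parameter. It builds the `deniedMcpServers` list but doesn't model what that list blocks.

```python
import re
from dataclasses import dataclass
from typing import Any, Callable, Optional


@dataclass(frozen=True)
class Server:
    origin: str  # hypothetical labels: "managed", "org_directory", "plugin", "user"
    url: Optional[str] = None  # None means a local (stdio) server
    bundle: bool = False  # shipped as a .mcpb or .dxt file
    required_plugin: bool = False  # plugin that you require or install automatically


@dataclass(frozen=True)
class Keys:
    managed_active: bool = False  # a managedMcpServers entry isn't policy-only
    strict_mcp: bool = False  # strictPluginOnlyCustomization is ["mcp"]
    local_dev: bool = True  # isLocalDevMcpEnabled
    extensions: Optional[bool] = None  # isDesktopExtensionEnabled, None if unset
    signature_required: bool = False  # isDesktopExtensionSignatureRequired
    # allowedPluginMcpServers entries such as {"serverUrl": "https://*.example.com/*"}, None if unset
    allowed: Optional[tuple[dict[str, str], ...]] = None


def matches(url: str, pattern: str) -> bool:
    """Match a URL against a pattern with * wildcards."""
    regex = ".*".join(re.escape(part) for part in pattern.split("*"))
    return re.fullmatch(regex, url) is not None


def loads(server: Server, keys: Keys) -> bool:
    """Return True if the Code session loads the server, before any deny list."""
    local = server.url is None
    if server.origin == "managed":
        return True
    if server.bundle and (keys.extensions is False or keys.signature_required):
        return False
    if server.origin == "org_directory":
        return keys.local_dev or not server.bundle
    if server.origin == "user":
        if keys.managed_active or keys.strict_mcp or keys.allowed is not None:
            return False
        return keys.local_dev or not local
    # Plugins from marketplaces, or plugins that users install themselves.
    if keys.allowed is not None:
        return not local and any(matches(server.url, e["serverUrl"]) for e in keys.allowed)
    return (
        keys.local_dev
        or not local
        or (server.required_plugin and keys.extensions is not False)
    )


def denied_list(value: Any, can_read: Callable[[Any], bool]) -> Optional[list[Any]]:
    """Return the deniedMcpServers entries, or None if the app sets no list."""
    if value is None or value == []:
        return None
    if not isinstance(value, list) or not all(can_read(e) for e in value):
        return ["*"]  # matches every URL
    return list(value)


remote = Server("plugin", url="https://mcp.example.com")  # hypothetical URL
print(loads(remote, Keys(local_dev=False)))  # True
print(loads(remote, Keys(allowed=())))  # False
print(denied_list("not a list", can_read=lambda entry: True))  # ['*']
```

An unset key and an empty list mean different things for the two list keys. An empty `allowedPluginMcpServers` list admits no server from marketplace or user-installed plugins, while an empty `deniedPluginMcpServers` list behaves as if the key were unset.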