# Start Code sessions through a corporate launcher
Source: https://claude.com/docs/third-party/claude-desktop/code-launcher

Have Claude Desktop on 3P start Code sessions through your organization's launcher, on devices and SSH hosts, and fix sessions that don't start.

If your organization starts Claude Code through a [corporate launcher](https://code.claude.com/docs/en/corporate-launcher), [Code](/docs/third-party/claude-desktop/code) sessions in Claude Desktop can go through it too. Sessions on a Windows device itself, in WSL, and on a Windows host over SSH start without a launcher.

## Set up the launcher

**1. Turn on the launcher in Claude Desktop**

In Claude Desktop's configuration, set [`claudeCodeProcessWrapperEnabled`](/docs/third-party/claude-desktop/configuration#claudecodeprocesswrapperenabled) to `true`. Without it, Claude Desktop starts Claude Code directly.

If the device's managed profile sets `bootstrapUrl`, also return `claudeCodeProcessWrapperEnabled` from your [bootstrap server](/docs/third-party/claude-desktop/bootstrap), because a response that leaves out that key turns the launcher off. You can also [keep users from turning the launcher off](#keep-users-from-turning-the-launcher-off).
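One way to keep the key from dropping out of a response is to add it as the last step on the bootstrap server. This is a minimal sketch, assuming the response is a flat JSON object of configuration keys. The function name and the sample configuration are hypothetical, so check the bootstrap server page for the exact response format.

```python
import json


# Hypothetical helper for your bootstrap server.
def build_bootstrap_response(config: dict) -> str:
    """Return a response body that always includes the launcher key."""
    # Assumption: the response is a flat JSON object of configuration keys.
    response = dict(config)
    # A response that leaves out this key turns the launcher off.
    response["claudeCodeProcessWrapperEnabled"] = True
    return json.dumps(response, indent=2)


# Hypothetical configuration that the server already returns.
print(build_bootstrap_response({"isLocalDevMcpEnabled": False}))
```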

**2. Name the launcher in Claude Code managed settings**

In Claude Code's managed settings, name the launcher with `processWrapper`, or with `CLAUDE_CODE_PROCESS_WRAPPER` in the `env` block. Put the setting where the session runs:

* **On a macOS or Linux device**: in that device's Claude Code managed settings, not in server-managed settings or the user's own settings
* **On a macOS or Linux host over SSH**, from any device, Windows included: in the host's Claude Code `managed-settings.json` file or `managed-settings.d` folder, not in a configuration profile

New managed settings can replace Claude Desktop's policy, including the sandbox, so follow [Add a key to Claude Code managed settings](/docs/third-party/claude-desktop/code-managed-settings).
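The two ways to name the launcher can be sketched as a merge into settings that you already deploy, so no existing key is lost. The launcher path and the function name are hypothetical, and the sketch assumes that a single full path is a valid launcher value.

```python
import json

# Hypothetical path: use the full path of your own launcher.
LAUNCHER = "/opt/example-corp/bin/claude-launcher"


# Hypothetical helper for the tool that builds your managed settings.
def add_launcher(settings: dict, launcher: str, use_env: bool = False) -> dict:
    """Return a copy of the managed settings that names the launcher."""
    # Assumption: a single full path is a valid launcher value.
    if use_env:
        # Keep the variables that the env block already sets.
        env = {**settings.get("env", {}), "CLAUDE_CODE_PROCESS_WRAPPER": launcher}
        return {**settings, "env": env}
    return {**settings, "processWrapper": launcher}


print(json.dumps(add_launcher({}, LAUNCHER), indent=2))
print(json.dumps(add_launcher({}, LAUNCHER, use_env=True), indent=2))
```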

**3. Have the launcher supply what Claude Code needs**

Code sessions still use the provider and endpoint in Claude Desktop's configuration, but Claude Desktop passes no inference credential and no [`inferenceCustomHeaders`](/docs/third-party/claude-desktop/configuration#inferencecustomheaders) to Claude Code when the launcher starts it. Have the launcher do the following:

* **Set a credential** in Claude Code's environment, such as `ANTHROPIC_AUTH_TOKEN` for a gateway or the variable that your provider's credential uses
* **Pass on the `ANTHROPIC_BASE_URL`** that it receives, or set your gateway's address in its place
* **Pass on the other environment variables** that it receives. Without those variables, Claude Code doesn't receive some [Always applied](/docs/third-party/claude-desktop/code-keys#always-applied) keys, and some Claude Code features that those variables turn off stay on.
* **Run the Claude Code engine at the path that Claude Desktop passes**, as the [launcher contract](https://code.claude.com/docs/en/corporate-launcher#the-launcher-contract) says, and not another copy of Claude Code
* **On an SSH host**, pass [the version check](#the-version-check-on-an-ssh-host)
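These requirements can be sketched as a small launcher for a gateway. It assumes that the engine's path arrives as the first argument, followed by Claude Code's options, so confirm this against the launcher contract. The token file and the function names are hypothetical.

```python
#!/usr/bin/env python3
import os
import sys
from pathlib import Path
from typing import Callable, Mapping

# Hypothetical location of the gateway token.
TOKEN_FILE = Path("/etc/example-corp/gateway-token")


def read_token() -> str:
    return TOKEN_FILE.read_text().strip()


def build_env(
    received: Mapping[str, str], args: list, get_token: Callable[[], str]
) -> dict:
    """Return the environment for Claude Code."""
    # Pass on every received variable, including ANTHROPIC_BASE_URL.
    env = dict(received)
    # Skip the token for the version check, so a missing token can't fail it.
    if args != ["--version"]:
        env["ANTHROPIC_AUTH_TOKEN"] = get_token()
    return env


def main(argv: list) -> None:
    # Assumption: argv[1] is the engine's path and the rest are its options.
    engine, args = argv[1], argv[2:]
    # Replace this process with the engine, so its exit status is the launcher's.
    os.execve(engine, [engine, *args], build_env(os.environ, args, read_token))


if __name__ == "__main__" and len(sys.argv) > 1:
    main(sys.argv)
```

Starting from a copy of the received environment, instead of a list of allowed names, passes on variables that the launcher doesn't know about.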

**4. Check the credential in a Code session**

Start a Code session and send a message. With no credential, the session still starts, and each reply fails with a message that Claude Code has no working credentials.

The Claude tab, the connection test, and session titles don't go through the launcher. They use the credential in Claude Desktop's configuration, so a passing connection test doesn't show that the launcher supplies one.

## Devices that skip the corporate launcher

An SSH host's managed settings alone can't make Claude Desktop's sessions use the launcher. A device where `claudeCodeProcessWrapperEnabled` is `false` or missing doesn't use a launcher that the host's settings name, whether or not you manage that device. What happens instead depends on the device's credential:

* **The inference credential in that device's configuration is a [kind that is refused on a remote host](/docs/third-party/claude-desktop/ssh-remote-sessions#inference-credentials-on-the-remote-host)**: Claude Desktop refuses the SSH session at the start
* **The credential is any other kind**: Claude Desktop starts the Claude Code engine on the host directly, with that credential or with [the user's AWS or Google sign-in on the host](/docs/third-party/claude-desktop/ssh-remote-sessions#sign-in-on-the-host-with-aws-or-google)

### Keep users from turning the launcher off

Set `claudeCodeProcessWrapperEnabled` in the device's [managed profile](/docs/third-party/claude-desktop/admin-console-migration#devices-with-a-managed-profile), which users can't change. Put the key in the same profile as the other app-behavior keys that you use. If the profile sets any key that isn't an [app-behavior key](/docs/third-party/claude-desktop/mdm#update-keys-and-managed-precedence), also [keep the device on its managed profile](/docs/third-party/claude-desktop/admin-console-sign-in#keep-a-device-on-its-managed-profile).

## The version check on an SSH host

Claude Desktop's [remote server](/docs/third-party/claude-desktop/ssh-remote-sessions#how-a-remote-session-works) on the host runs the launcher with the Claude Code engine's path and `--version`. It does so, with a time limit, when Claude Desktop places the engine on the host or checks the one that is there.

Have the launcher run that path with `--version` and exit with Claude Code's status. For this run, Claude Desktop passes none of the variables that it sets for a session, such as `ANTHROPIC_BASE_URL`, so the launcher must not fail when they are missing.

If the run doesn't end with status 0 within the limit, the session doesn't start. If the run fails before the limit, Claude Desktop shows the card `Your organization's launcher on <host> didn't start Claude Code during setup`.
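You can rehearse a similar run on the host before users connect. This sketch is an approximation, not Claude Desktop's own check. The function name is hypothetical, and you choose the time limit.

```python
import os
import subprocess


# Hypothetical rehearsal of the version check.
def passes_version_check(launcher: str, engine: str, limit: float) -> bool:
    """Return True if the launcher exits with status 0 within the limit."""
    # Claude Desktop passes this run none of its session variables, such as ANTHROPIC_BASE_URL.
    env = {
        name: value
        for name, value in os.environ.items()
        if name != "ANTHROPIC_BASE_URL"
    }
    try:
        result = subprocess.run(
            [launcher, engine, "--version"],
            env=env,
            capture_output=True,
            timeout=limit,
        )
    except (subprocess.TimeoutExpired, OSError):
        # The run took too long, or the launcher couldn't be started.
        return False
    return result.returncode == 0
```

Call it with your launcher's path, the path of a Claude Code engine on the host, and a time limit in seconds, as the user that the SSH session signs in as.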

## A launcher that runs its own copy of Claude Code

If a launcher on an SSH host has to run its own copy of Claude Code, such as one built into a container image, Claude Desktop accepts the version that it passed and up to 30 patch releases after it. Claude Desktop doesn't accept a pre-release build or a release that needs a newer Claude Desktop.

These versions of Claude Desktop also accept earlier releases of Claude Code:

* **20.3155.0 to 20.12914.0**: up to 13 patch releases earlier. These versions pass 2.1.358, so they accept 2.1.345 to 2.1.388. A later version of Claude Desktop can lower this limit back to 10.
* **From 19.28495.1 and before 20.3155.0**: up to 10 patch releases earlier, but none before 2.1.341. For example, a version that passes 2.1.355 accepts 2.1.345 to 2.1.385.

Claude Desktop still accepts only the version that it passed in these cases:

* A launcher on the device itself
* A device where [`sshHostProgramsPreinstalled`](/docs/third-party/claude-desktop/configuration#sshhostprogramspreinstalled) is `true`
* A device that gets its configuration from the [Enterprise Admin Console](/docs/third-party/claude-desktop/admin-console)
* A device that runs a Claude Desktop version before 18.35363.0
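The rules above can be sketched as a function that returns the lowest and highest accepted version. It covers 2.1 releases of Claude Code, and it counts on 10 earlier releases for Claude Desktop versions after 20.12914.0, because a later version can go back to 10. It doesn't model pre-release builds or releases that need a newer Claude Desktop. The function and parameter names are hypothetical.

```python
def parse(version: str) -> tuple:
    return tuple(int(part) for part in version.split("."))


# Hypothetical helper, not Claude Desktop's own check.
def accepted_range(desktop: str, passed: str, exact_only: bool = False) -> tuple:
    """Return the (lowest, highest) accepted Claude Code version.

    Set exact_only for a launcher on the device, for sshHostProgramsPreinstalled,
    or for a device that the Enterprise Admin Console configures.
    """
    app = parse(desktop)
    major, minor, patch = parse(passed)
    if exact_only or app < (18, 35363, 0):
        return passed, passed
    low = patch
    if app > (20, 12914, 0):
        # A later version of Claude Desktop can go back to 10.
        low = patch - 10
    elif (20, 3155, 0) <= app <= (20, 12914, 0):
        low = patch - 13
    elif (19, 28495, 1) <= app < (20, 3155, 0):
        # Up to 10 earlier, but none before 2.1.341.
        low = min(patch, max(patch - 10, 341))
    return f"{major}.{minor}.{low}", f"{major}.{minor}.{patch + 30}"


print(accepted_range("20.3155.0", "2.1.358"))  # ('2.1.345', '2.1.388')
```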

If the launcher runs its own copy, do the following:

* **Update the launcher's copy before devices update.** Each Claude Desktop update can raise the version that it passes. Under each release, the [Claude Desktop release notes](/docs/cowork/changelog) give the `Bundled Claude Code version`.
* **Have the launcher pass on every option and every environment variable that it receives.** Before Claude Desktop sends the first message to a release other than the one it passed, it checks that Claude Code received the `--settings` and `--managed-settings` options and that Claude Code's usage analytics are off.

If one of these checks fails, Claude Desktop stops the process and shows the card `Your organization's launcher started a different Claude Code version`, and the card's details say which check failed.
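A minimal sketch of passing everything on, assuming that the engine's path is the first argument. The path of the launcher's copy and the function name are hypothetical, and the sketch leaves out setting a credential.

```python
#!/usr/bin/env python3
import os
import sys

# Hypothetical path of the launcher's own copy of Claude Code.
OWN_COPY = "/opt/example-corp/claude-code/claude"


def build_command(argv: list) -> list:
    """Return the command to run, with every received option in order."""
    # Assumption: argv[1] is the engine's path and the rest are its options.
    passed_engine, args = argv[1], argv[2:]
    # The version check runs the path that Claude Desktop passed.
    program = passed_engine if args == ["--version"] else OWN_COPY
    # Options such as --settings and --managed-settings go through unchanged.
    return [program, *args]


if __name__ == "__main__" and len(sys.argv) > 1:
    command = build_command(sys.argv)
    # execv keeps the current environment, so every received variable goes through.
    os.execv(command[0], command)
```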

## Renew the gateway token that a launcher sets on macOS

Requires Claude Desktop 18.35363.0 or later.

When the gateway token that the launcher set expires, replies fail until the user selects **Try again**. Claude Code can renew the token itself if the gateway's address uses HTTPS:

1. In the launcher, export `CLAUDE_CODE_LAUNCHER_RUNS_API_KEY_HELPER=1`.
2. In the device's Claude Code managed settings, set [`apiKeyHelper`](https://code.claude.com/docs/en/settings-reference#apikeyhelper) to the full path of a command that prints a fresh token and nothing else, and never prompts.
3. Set permissions so that only root can change the command's file, the settings file, and the folders that hold them.
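The steps above can be sketched as the two values to set and a check of the permissions. The helper's path and the function names are hypothetical. The check assumes that the owner and mode bits tell the whole story, so it doesn't see access control lists.

```python
import stat
from pathlib import Path

# Hypothetical full path of the command that prints a fresh token.
HELPER = "/Library/ExampleCorp/bin/print-gateway-token"

LAUNCHER_ENV = {"CLAUDE_CODE_LAUNCHER_RUNS_API_KEY_HELPER": "1"}  # step 1
MANAGED_SETTINGS = {"apiKeyHelper": HELPER}  # step 2


def is_root_only(uid: int, mode: int) -> bool:
    """Return True if root owns the item and no group or other user can write it."""
    # Assumption: no access control list grants extra write access.
    return uid == 0 and not mode & (stat.S_IWGRP | stat.S_IWOTH)


def items_others_can_change(path: str) -> list:
    """Step 3: list the file and parent folders that aren't root-only."""
    resolved = Path(path).resolve()
    problems = []
    for item in (resolved, *resolved.parents):
        info = item.stat()
        if not is_root_only(info.st_uid, info.st_mode):
            problems.append(str(item))
    return problems
```

Run `items_others_can_change` once for the command's file and once for the settings file. An empty list means that the check found no problem.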

## A launcher with its own sandbox on macOS

If your launcher starts Claude Code inside your own sandbox, such as a `sandbox-exec` profile, also complete each of these tasks.

### Turn off the Claude Code sandbox

Set [`"sandbox": { "enabled": false }`](https://code.claude.com/docs/en/settings-reference#sandbox-enabled) in the device's Claude Code managed settings. Without the setting, shell commands can fail with `sandbox_apply: Operation not permitted`.

> [!WARNING]
>
> With `sandbox.enabled` set to `false`, only your sandbox confines shell commands. The setting applies to every Claude Code session on the device, so a session that starts without the launcher has no sandbox.
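A minimal sketch of adding the setting to managed settings that you already deploy, without dropping their other keys. The function name and the sample settings are hypothetical.

```python
import json


# Hypothetical helper for the tool that builds your managed settings.
def turn_off_sandbox(settings: dict) -> dict:
    """Return a copy of the settings with sandbox.enabled set to false."""
    # Keep any other keys in the sandbox block.
    sandbox = {**settings.get("sandbox", {}), "enabled": False}
    return {**settings, "sandbox": sandbox}


# Hypothetical settings that the device already has.
print(json.dumps(turn_off_sandbox({"allowManagedHooksOnly": True}), indent=2))
```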

### Pass certificates as files

In a launcher with its own sandbox, export these variables where they apply:

* **`CLAUDE_CODE_CLIENT_CERT` and `CLAUDE_CODE_CLIENT_KEY`**: if your gateway asks for a [client certificate](https://code.claude.com/docs/en/network-config#mtls-authentication)
* **`NODE_EXTRA_CA_CERTS`**: if your gateway's certificate authority is your organization's own
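A launcher might add these variables as in this sketch, which sets each one only where it applies. The file paths and the function name are hypothetical, and the sketch assumes that the client certificate and its key are separate files.

```python
from typing import Mapping, Optional


# Hypothetical helper for the launcher.
def add_certificates(
    env: Mapping[str, str],
    client_cert: Optional[str] = None,
    client_key: Optional[str] = None,
    ca_file: Optional[str] = None,
) -> dict:
    """Return a copy of env with the certificate variables that apply."""
    # Assumption: the certificate and its key are separate files.
    if bool(client_cert) != bool(client_key):
        raise ValueError("Pass the client certificate and its key together")
    result = dict(env)
    if client_cert and client_key:
        result["CLAUDE_CODE_CLIENT_CERT"] = client_cert
        result["CLAUDE_CODE_CLIENT_KEY"] = client_key
    if ca_file:
        result["NODE_EXTRA_CA_CERTS"] = ca_file
    return result


# Hypothetical path: a gateway with a private authority and no client certificate.
print(add_certificates({}, ca_file="/Library/ExampleCorp/certs/ca.pem"))
```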

### Allow what Claude Code needs

In your launcher's sandbox, allow at least the following, on top of Apple's `bsd.sb` profile and `process-fork`:

* **Run and read**: the engine that Claude Desktop passes to the launcher (a path under `~/Library/Application Support/Claude-3p/claude-code/`), `/bin/sh`, `/bin/bash` (`/bin/sh` runs it), `/usr/bin/plutil`, the user's login shell, your `apiKeyHelper` command, and the programs that users' commands need, such as `git`, each by its resolved path
* **Read**: the certificate files, `/etc/hosts`, `/Library/Application Support/ClaudeCode/`, `~/Library/Application Support/Claude-3p/local-agent-mode-sessions/`, `com.anthropic.claudecode.plist` under `/Library/Managed Preferences/`, `~/Library/Caches/claude-hostloop-plugins/`, and the owner and permissions of `/`, `/Library`, `/Library/Application Support`, and `/Library/Managed Preferences`
* **Write**: the project folder, `~/.claude`, `~/.claude.json` with its `.lock` and `.tmp.*` files, `$TMPDIR`, `/private/tmp/claude-<uid>/`, and `/private/tmp/claude-*-cwd`
* **Connect**: your gateway, and `/private/var/run/mDNSResponder` to look up its name
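The list above can be sketched as a function that writes a `sandbox-exec` profile. Treat it as a starting point to test on your macOS versions. The rule syntax, read access to the writable paths, the `~/.claude.json.lock` and `~/.claude.json.tmp.*` names, and port 443 are assumptions, and the function names are hypothetical. The network rule allows any host on port 443, which is broader than your gateway alone.

```python
import os
import re


def quote(path: str) -> str:
    """Escape regular expression characters in a path."""
    return re.sub(r"([.^$*+?()\[\]{}|\\])", r"\\\1", path)


def filters(kind: str, paths: list) -> str:
    """Build one filter per path, using the resolved path."""
    return " ".join(f'({kind} "{os.path.realpath(p)}")' for p in paths)


# Hypothetical generator. Assumption: paths contain no double quotes.
def build_profile(home, uid, tmpdir, project, programs, cert_files) -> str:
    """programs: the login shell, the apiKeyHelper command, git, and so on."""
    home = os.path.realpath(home)
    support = f"{home}/Library/Application Support/Claude-3p"
    run = ["/bin/sh", "/bin/bash", "/usr/bin/plutil", *programs]
    read_dirs = [
        "/Library/Application Support/ClaudeCode",
        f"{support}/local-agent-mode-sessions",
        f"{home}/Library/Caches/claude-hostloop-plugins",
    ]
    metadata = ["/", "/Library", "/Library/Application Support",
                "/Library/Managed Preferences"]
    write_dirs = [project, f"{home}/.claude", tmpdir, f"/private/tmp/claude-{uid}"]
    plist = r"^/Library/Managed Preferences/(.+/)?com\.anthropic\.claudecode\.plist$"
    # Assumption: the lock and temporary files extend the .claude.json name.
    state = "^" + quote(home) + r"/\.claude\.json(\.lock|\.tmp\..*)?$"
    cwd = r"^/private/tmp/claude-[^/]*-cwd$"
    return "\n".join([
        "(version 1)",
        "(deny default)",
        '(import "bsd.sb")',
        "(allow process-fork)",
        "(allow process-exec file-read* "
        + filters("subpath", [f"{support}/claude-code"]) + " "
        + filters("literal", run) + ")",
        "(allow file-read* " + filters("literal", [*cert_files, "/etc/hosts"]) + " "
        + filters("subpath", read_dirs) + f' (regex #"{plist}"))',
        "(allow file-read-metadata " + filters("literal", metadata) + ")",
        # Assumption: the writable paths must also be readable.
        "(allow file-read* file-write* " + filters("subpath", write_dirs)
        + f' (regex #"{state}") (regex #"{cwd}"))',
        # Assumption: the gateway uses port 443. This allows any host on it.
        '(allow network-outbound (remote tcp "*:443"))',
        '(allow network-outbound (literal "/private/var/run/mDNSResponder"))',
    ])
```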

### Protect Claude Desktop's temporary files

Claude Desktop and macOS's developer tools also use files in the user's temporary folder, outside your sandbox. To keep Claude's commands from changing those files, add this rule to a `sandbox-exec` profile, after the rules that allow writes:

```text
(deny file-write* (regex #"^/private/var/folders/[^/]+/[^/]+/T/(\.?com\.anthropic\.|android-setup\.|ccd-|claude-|dxt-|hlsp-|mcpb-|xcrun_db)"))
```
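To see which paths the rule covers, you can try its pattern on sample paths. This sketch assumes that Python's `re` module reads the pattern the same way that `sandbox-exec` does. The sample paths and the function name are hypothetical.

```python
import re

# The pattern from the rule. Assumption: Python and sandbox-exec read it alike.
PROTECTED = re.compile(
    r"^/private/var/folders/[^/]+/[^/]+/T/"
    r"(\.?com\.anthropic\.|android-setup\.|ccd-|claude-|dxt-|hlsp-|mcpb-|xcrun_db)"
)


def is_protected(path: str) -> bool:
    """Return True if the rule denies writes to the path."""
    return PROTECTED.search(path) is not None


TMP = "/private/var/folders/ab/cd123/T"  # hypothetical temporary folder
print(is_protected(f"{TMP}/claude-example/file"))  # True
print(is_protected(f"{TMP}/build.log"))  # False
print(is_protected(f"{TMP}/sub/claude-example"))  # False
```

The pattern looks at the first name inside `T/`, so it covers a matching item and everything under it, but not a matching name inside another folder.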

### Plan for what commands can reach

A launcher's `sandbox-exec` profile gives the commands that Claude runs the same access as Claude Code:

* **The certificate files**: commands can read them, so use a client certificate for that device or user alone
* **The user's Claude Code settings**: commands can change them, in `~/.claude` and `~/.claude.json`
* **The user's temporary folder**: commands can change the files that other programs keep there
* **The repository's Git configuration**: keep commands from writing `.git/config` and `.git/hooks`, and from moving `.git`. [Claude Code's own sandbox](https://code.claude.com/docs/en/sandbox-environments#what-the-runtime-blocks-on-its-own) does the same, and denies other paths there too. Match these paths by pattern, not by one full path. Commands that run `git init`, `git clone`, `git remote add`, or `git worktree add` then fail.
* **The repository's Claude Code settings**: a command can add a worktree hook there, and Claude Desktop runs that hook outside your sandbox unless you set `allowManagedHooksOnly` to `true` in Claude Code's managed settings
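The Git rules can be sketched as patterns that match in any repository. The patterns and names are hypothetical, and they cover fewer paths than Claude Code's own sandbox. The sketch assumes that denying writes to the `.git` path blocks moving it, and that Python reads the patterns the same way that `sandbox-exec` does, so test both in your profile.

```python
import re

# Hypothetical patterns with no leading path, so they match in any repository.
GIT_PATTERNS = [
    r"/\.git/config$",  # the configuration file
    r"/\.git/hooks(/|$)",  # the hooks folder and its files
    r"/\.git$",  # assumption: this blocks creating or moving .git itself
]

# One deny rule per pattern, to place after the rules that allow writes.
RULES = [f'(deny file-write* (regex #"{pattern}"))' for pattern in GIT_PATTERNS]


def is_denied(path: str) -> bool:
    """Return True if any pattern matches the path."""
    # Assumption: Python and sandbox-exec read these patterns alike.
    return any(re.search(pattern, path) for pattern in GIT_PATTERNS)


print("\n".join(RULES))
```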

### Turn off tools that run outside your sandbox

Claude Desktop itself runs some of Claude's tools, outside the launcher and your sandbox. They include the following:

* **The development server for the Browser pane, and the Terminal pane's tools**: add `mcp__Claude_Browser__preview_start` and `mcp__terminal` to [`disabledBuiltinTools`](/docs/third-party/claude-desktop/configuration#disabledbuiltintools)
* **The pull request tools, and the tools that act on the Mac, such as showing a file in Finder**: add `mcp__ccd_pr` and `mcp__ccd_host` to `disabledBuiltinTools`
* **Worktree hooks of a repository or a user's plugin**: set `allowManagedHooksOnly` to `true` in Claude Code's managed settings. See [Turn off user hooks](/docs/third-party/claude-desktop/hooks#turn-off-user-hooks) for what else it stops.
* **Users' local MCP servers**: set [`isLocalDevMcpEnabled`](/docs/third-party/claude-desktop/configuration#islocaldevmcpenabled) to `false`, which also stops local servers inside your sandbox
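These keys go in two different places, as this sketch shows. It assumes that `disabledBuiltinTools` takes a list of tool names, so check the configuration reference for the format that your delivery method uses. The variable names are hypothetical.

```python
import json

# Keys for Claude Desktop's configuration.
desktop_config = {
    # Assumption: the key takes a list of tool names.
    "disabledBuiltinTools": [
        "mcp__Claude_Browser__preview_start",  # Browser pane's development server
        "mcp__terminal",  # Terminal pane's tools
        "mcp__ccd_pr",  # pull request tools
        "mcp__ccd_host",  # tools that act on the Mac
    ],
    # Also stops local MCP servers inside your sandbox.
    "isLocalDevMcpEnabled": False,
}

# Key for Claude Code's managed settings.
managed_settings = {"allowManagedHooksOnly": True}

print(json.dumps(desktop_config, indent=2))
print(json.dumps(managed_settings, indent=2))
```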

## Troubleshoot the launcher

A session doesn't start if Claude Desktop can't use the launcher you named. Check these causes, among others:

* **The launcher file or value**: the file is missing or isn't executable, or the value doesn't follow Claude Code's [launcher value format](https://code.claude.com/docs/en/corporate-launcher#format-of-the-launcher-value)
* **The version that the launcher runs**: if the launcher runs a version that Claude Desktop doesn't accept, Claude Desktop shows a card, such as one of these:

  * **A version that starts**: Claude Desktop stops that process and shows the card `Your organization's launcher started a different Claude Code version`. The card's details name the version or versions that Claude Desktop accepts.
  * **A much older version**: that version can exit at once because it doesn't know an option that Claude Desktop passes. Claude Desktop then shows the card `Your organization's launcher didn't start Claude Code`.

  Sending another message brings the same card. Over SSH, the card's title also names the host.
* **The checks on an SSH host**: see [The version check on an SSH host](#the-version-check-on-an-ssh-host) and [A launcher that runs its own copy of Claude Code](#a-launcher-that-runs-its-own-copy-of-claude-code)
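
To rule out the first cause, you can check the launcher file on the device or host where the session runs. This sketch assumes that the value is a single full path, so it doesn't check the rest of the launcher value format. The function name and the sample path are hypothetical.

```python
import os
from typing import Optional


# Hypothetical check, not Claude Desktop's own.
def launcher_file_problem(value: str) -> Optional[str]:
    """Return the first problem with the launcher file, or None."""
    # Assumption: the value is a single full path.
    if not os.path.isabs(value):
        return "not a full path"
    if not os.path.isfile(value):
        return "missing"
    # The result applies to the user that runs this check.
    if not os.access(value, os.X_OK):
        return "not executable"
    return None


# Hypothetical path: use the value from your managed settings.
print(launcher_file_problem("/opt/example-corp/bin/claude-launcher"))
```

Run it as the user whose session doesn't start, because another user can have different permissions.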