# Add a key to Claude Code managed settings
Source: https://claude.com/docs/third-party/claude-desktop/code-managed-settings

Deploy a Claude Code setting to devices or SSH hosts, keep your Claude Desktop policy in effect, and check the side effects before you deploy.

Claude Code managed settings are an administrator policy for Claude Code, separate from your Claude Desktop configuration. Follow these steps when a guide for Claude Desktop on third-party (3P) tells you to add a key or an environment variable to those settings.

## Deploy the key

Deploy the key to the device, SSH host, or Windows Subsystem for Linux (WSL) distribution that the guide names.

**1. Look for existing managed settings**

Check [Claude Code's policy locations](https://code.claude.com/docs/en/managed-settings#where-each-mechanism-stores-the-policy), which differ from [Claude Desktop's](/docs/third-party/claude-desktop/configuration-format#where-claude-desktop-reads-configuration-on-a-device):

* **macOS**: `/Library/Application Support/ClaudeCode/managed-settings.json`, or a configuration profile for Claude Code
* **Windows**: `C:\Program Files\ClaudeCode\managed-settings.json`, or the `Settings` registry value under `HKLM\SOFTWARE\Policies\ClaudeCode`
* **Linux and WSL**: `/etc/claude-code/managed-settings.json`

Files in a `managed-settings.d` folder in the same directory also count. If the machine also has the profile or the registry value, Claude Code by default [ignores most keys](https://code.claude.com/docs/en/managed-settings#how-claude-code-combines-managed-sources) in the files. In that case, use the profile or the registry value, unless the guide rules those out.
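
A short script can cover part of this search. The following minimal sketch lists the policy files in the directory for the current operating system and, on Windows, looks for the `Settings` registry value. The paths come from the list above. The helper names `find_policy_files` and `has_registry_policy` are hypothetical, and the sketch assumes that every file in `managed-settings.d` is worth reporting.

```python
import platform
from pathlib import Path

# Directories from the list above, keyed by the result of platform.system().
POLICY_DIRS = {
    "Darwin": "/Library/Application Support/ClaudeCode",
    "Windows": r"C:\Program Files\ClaudeCode",
    "Linux": "/etc/claude-code",  # WSL distributions also report "Linux"
}


def find_policy_files(directory):
    """Hypothetical helper: list the managed settings files in a directory."""
    directory = Path(directory)
    found = []
    main_file = directory / "managed-settings.json"
    if main_file.is_file():
        found.append(main_file)
    drop_in_dir = directory / "managed-settings.d"
    if drop_in_dir.is_dir():
        # Assumption: report every file here, whatever its extension.
        found.extend(sorted(p for p in drop_in_dir.iterdir() if p.is_file()))
    return found


def has_registry_policy():
    """Hypothetical helper: True if the HKLM Settings value exists."""
    if platform.system() != "Windows":
        return False
    import winreg  # available only on Windows

    try:
        with winreg.OpenKey(
            winreg.HKEY_LOCAL_MACHINE, r"SOFTWARE\Policies\ClaudeCode"
        ) as key:
            winreg.QueryValueEx(key, "Settings")
        return True
    except FileNotFoundError:
        # Raised when either the key or the value is missing.
        return False


if __name__ == "__main__":
    policy_dir = POLICY_DIRS.get(platform.system())
    if policy_dir:
        for path in find_policy_files(policy_dir):
            print(path)
    print("Registry policy present:", has_registry_policy())
```

The sketch doesn't detect a macOS configuration profile, so an empty result on a Mac doesn't prove that the machine has no managed settings.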

**2. Add the key**

* **If the machine had managed settings before this change**: add the key to them. Leave `parentSettingsBehavior` as it is (set or unset). Changing it changes [how the two policies combine](/docs/third-party/claude-desktop/code#merge-the-two-policies).
* **If these are the machine's first managed settings**: add the key to them, and also set `parentSettingsBehavior` to `"merge"`.

For a machine's first settings, start from this example. To set an environment variable, replace the `HTTPS_PROXY` line with your variable. To set a key, replace the `env` block with your key:

```json managed-settings.json
{
  "parentSettingsBehavior": "merge",
  "env": {
    "HTTPS_PROXY": "http://proxy.example.com:8080"
  }
}
```
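
If you generate the settings with a script, one function can handle both cases in this step. This is a minimal sketch for an environment variable, assuming you already loaded any existing settings into a dictionary. The name `add_env_var` and the `EXAMPLE_VAR` variable are hypothetical.

```python
import copy
import json
from typing import Optional


def add_env_var(existing: Optional[dict], name: str, value: str) -> dict:
    """Hypothetical helper: return settings that include one more variable.

    Pass None only when the machine has no managed settings from any source.
    """
    if existing is None:
        # First managed settings on this machine: set "merge".
        settings = {"parentSettingsBehavior": "merge"}
    else:
        # Existing settings: copy them, so parentSettingsBehavior stays
        # as it was (set or unset) and the input isn't modified.
        settings = copy.deepcopy(existing)
    settings.setdefault("env", {})[name] = value
    return settings


proxy = "http://proxy.example.com:8080"

# First settings: same content as the example file.
first = add_env_var(None, "HTTPS_PROXY", proxy)
print(json.dumps(first, indent=2))

# Existing settings (EXAMPLE_VAR is a hypothetical variable).
updated = add_env_var({"env": {"EXAMPLE_VAR": "1"}}, "HTTPS_PROXY", proxy)
print(json.dumps(updated, indent=2))
```

The caller decides which case applies, because a missing `managed-settings.json` isn't enough to tell: the machine might still have a profile, a registry value, or files in `managed-settings.d`.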

> [!WARNING]
>
> If you create managed settings without `"merge"`, Claude Code by default ignores the [managed policy](/docs/third-party/claude-desktop/code-keys#applied-as-managed-policy) values that Claude Desktop supplies, such as the sandbox limits and the allowed MCP servers. This happens even if the settings hold only one unrelated key.

**3. Check the side effects**

Before you deploy new managed settings, check for these cases:

* **Developers sign in to the Enterprise Admin Console from Claude Code**: also [name your organization in the managed settings](/docs/third-party/claude-desktop/admin-console-claude-code-reference#keep-managed-settings-beside-the-console). Otherwise, Claude Code in the terminal and in VS Code ignores your console settings.
* **You create `managed-settings.json` on a Windows device where users run WSL sessions**: the file blocks those sessions until you [allow them](https://code.claude.com/docs/en/admin-setup#wsl-sessions-in-claude-code-desktop). To allow them, set Claude Desktop's [`disableWslSessions`](/docs/third-party/claude-desktop/configuration#disablewslsessions), an [app-behavior key](/docs/third-party/claude-desktop/mdm#update-keys-and-managed-precedence), to `false` in machine policy (`HKLM`). By default, the Windows file doesn't apply inside WSL, so your key doesn't apply to the sessions that you allow.
* **You deploy a per-user policy under `HKCU\SOFTWARE\Policies\ClaudeCode` on Windows**: the new settings replace that policy, so copy the keys that you still need into them.
* **Users applied their Claude Desktop configuration locally**: new settings on the device can [limit file downloads from SSH and WSL sessions](/docs/third-party/claude-desktop/ssh-access#downloads-when-remotefiledownloads-is-unset).
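
For the `HKCU` case, copying the keys you still need could look like the following sketch. It assumes that you can export the per-user policy as JSON text and that the new settings should win any conflict. The name `carry_over`, the `exampleKey` and `unusedKey` keys, and the `EXAMPLE_VAR` variable are hypothetical.

```python
import json


def carry_over(hkcu_json: str, new_settings: dict, keep: list) -> dict:
    """Hypothetical helper: copy chosen keys from the per-user policy."""
    old = json.loads(hkcu_json)  # assumption: the policy is JSON text
    merged = dict(new_settings)
    for key in keep:
        if key not in old:
            continue
        if key not in merged:
            merged[key] = old[key]
        elif isinstance(old[key], dict) and isinstance(merged[key], dict):
            # Combine objects such as "env" one level deep.
            # Assumption: the new value wins when both define an entry.
            merged[key] = {**old[key], **merged[key]}
    return merged


# Hypothetical per-user policy, exported as text.
hkcu_policy = '{"env": {"EXAMPLE_VAR": "1"}, "exampleKey": true, "unusedKey": 0}'
new_settings = {
    "parentSettingsBehavior": "merge",
    "env": {"HTTPS_PROXY": "http://proxy.example.com:8080"},
}
combined = carry_over(hkcu_policy, new_settings, ["env", "exampleKey"])
print(json.dumps(combined, indent=2))
```

An explicit `keep` list makes you review each key, because a value that suited one user might not suit every user of the device.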

**4. Deploy the settings and check your policy**

Deploy the settings to a test machine first, and start a new Code session there. If the session shows a message that begins `Your organization's policy isn't fully applied`, see [Policy status on the device](/docs/third-party/claude-desktop/code-policy-status) or [Policy status on the remote host](/docs/third-party/claude-desktop/ssh-policy#policy-status-on-the-remote-host). The absence of a message doesn't confirm that the whole policy applies: Claude Code can still leave out part of it.
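
Before the settings reach the test machine, a quick local check can catch simple mistakes. This minimal sketch confirms that the text parses as JSON, contains your environment variable, and sets `"merge"` when these are the machine's first settings. The name `check_settings` and its messages are hypothetical, not output from Claude Code.

```python
import json


def check_settings(text: str, env_var: str, first_settings: bool) -> list:
    """Hypothetical helper: return a list of problems (empty if none found)."""
    try:
        settings = json.loads(text)
    except json.JSONDecodeError as error:
        return [f"not valid JSON: {error}"]
    if not isinstance(settings, dict):
        return ["the top level must be a JSON object"]

    problems = []
    env = settings.get("env")
    if not isinstance(env, dict) or env_var not in env:
        problems.append(f"{env_var} is missing from env")
    # Only a machine's first managed settings need "merge" added.
    if first_settings and settings.get("parentSettingsBehavior") != "merge":
        problems.append('parentSettingsBehavior is not "merge"')
    return problems


draft = '{"env": {"HTTPS_PROXY": "http://proxy.example.com:8080"}}'
for problem in check_settings(draft, "HTTPS_PROXY", first_settings=True):
    print(problem)  # prints: parentSettingsBehavior is not "merge"
```

The check reads only the text of the settings. It can't tell you whether Claude Code applies them, so it doesn't replace the session on the test machine.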

## Server-managed and gateway settings

By default, a Code session that receives server-managed settings or a Claude apps gateway's `code` settings ignores most keys in the device's managed settings. Add your key to the server-managed or gateway settings too, unless the guide rules them out. Those settings also apply to Claude Code outside Claude Desktop, such as in the terminal.

Where you set `parentSettingsBehavior` also differs for these sessions:

* **The Claude API is your provider**: see [Server-managed settings with the Claude API](/docs/third-party/claude-desktop/code#server-managed-settings-with-the-claude-api)
* **A Claude apps gateway sends `code` settings**: see [Code settings from a Claude apps gateway](/docs/third-party/claude-desktop/code#code-settings-from-a-claude-apps-gateway)
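
The choice of where to add the key can be sketched as a small decision function. It assumes the default behavior described in this section, and it doesn't cover where to set `parentSettingsBehavior`. The name `places_to_add_key` and its parameters are hypothetical.

```python
def places_to_add_key(
    server_managed: bool,
    gateway_code: bool,
    guide_rules_out_remote: bool = False,
) -> list:
    """Hypothetical helper: list the settings that should hold the key."""
    places = ["device managed settings"]
    if guide_rules_out_remote:
        # The guide forbids the server-managed and gateway settings.
        return places
    # By default, these sessions ignore most device keys, so repeat the key.
    if server_managed:
        places.append("server-managed settings")
    if gateway_code:
        places.append("gateway code settings")
    return places


print(places_to_add_key(server_managed=True, gateway_code=False))
# ['device managed settings', 'server-managed settings']
```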