# Claude Code mods
Source: https://claude.com/docs/third-party/claude-desktop/code-mods

Stop user-installed Claude Code mods from loading in Claude Desktop on 3P, and see what a mod can do without a user's approval

[Code](/docs/third-party/claude-desktop/code) sessions support Claude Code [mods](https://code.claude.com/docs/en/plugins/mods/overview), and users can load their own. A mod is code that a plugin runs inside Claude Code. It runs as the user, outside the sandbox, and [can act without approval](#what-a-mod-can-do-without-approval). Mods load in both tabs:

* **Code sessions**: in **Auto mode** and bypass permissions mode, Claude Code [can load a mod that Claude writes during a Code session without asking the user](https://code.claude.com/docs/en/plugins/mods/create#sessions-that-skip-the-approval).
* **Tasks and [Chat](/docs/third-party/claude-desktop/chat) conversations**: these load mods from plugins that users add themselves and from [plugins from your marketplaces](/docs/third-party/claude-desktop/plugin-marketplaces).

## Stop user-installed mods from loading

To stop users' own mods from loading in local Code sessions, tasks, and Chat conversations, deploy this Claude Code managed-settings file on each device. This file also stops mods in plugins from your marketplaces.

```json managed-settings.json
{
  "parentSettingsBehavior": "merge",
  "pluginConfigs": {
    "cc-plugin-sec-default@builtin": {
      "options": {
        "allowManagedModsOnly": true
      }
    }
  }
}
```

Check these points as you deploy the file:

* **Follow [Add a key to Claude Code managed settings](/docs/third-party/claude-desktop/code-managed-settings) on each device.** If you set these keys in [server-managed settings](https://code.claude.com/docs/en/server-managed-settings) or in a Claude apps gateway's [`code` settings](https://code.claude.com/docs/en/claude-apps-gateway-config#apply-code-settings-in-the-code-tab) instead, they don't reach tasks or Chat conversations, and users' mods still load there.
* **In new settings, keep `parentSettingsBehavior`.** Without it, the settings can replace Claude Desktop's policy, including the sandbox. Leaving it out also affects tasks: Claude doesn't ask for approval before a tool call that matches an argument-scoped [`builtinToolPolicy`](/docs/third-party/claude-desktop/configuration#builtintoolpolicy) rule set to `"ask"`, such as `Read(//**/.env)`.
* **Leave out `disableSideloadFlags`**, which a longer sample in the Claude Code docs includes. With it, Code sessions start without the skills, organization plugins, and uploaded plugins that Claude Desktop delivers.
* **Optionally, remove the `/plugin-authoring` command**, which has Claude write a mod. Add `"enabledPlugins": { "cc-plugin-plugin-authoring@builtin": false }` to the file.
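
The points above that concern the file's contents can be checked before you deploy it. This is a minimal sketch that builds the file with the optional `enabledPlugins` entry and then checks it. The helper `check_settings` is hypothetical, and it assumes that `enabledPlugins` and `disableSideloadFlags` are top-level keys.

```python
import json

SEC_PLUGIN = "cc-plugin-sec-default@builtin"
AUTHORING_PLUGIN = "cc-plugin-plugin-authoring@builtin"


def check_settings(text: str) -> list[str]:
    """Hypothetical helper: list the problems found in a managed-settings file."""
    settings = json.loads(text)
    problems = []

    # Without this key, the settings can replace Claude Desktop's policy.
    if settings.get("parentSettingsBehavior") != "merge":
        problems.append('parentSettingsBehavior is not "merge"')

    # This nested option is the one that stops users' own mods from loading.
    options = settings.get("pluginConfigs", {}).get(SEC_PLUGIN, {}).get("options", {})
    if options.get("allowManagedModsOnly") is not True:
        problems.append("allowManagedModsOnly is not true")

    # Assumption: disableSideloadFlags would appear at the top level.
    if "disableSideloadFlags" in settings:
        problems.append("disableSideloadFlags is present")

    return problems


managed_settings = {
    "parentSettingsBehavior": "merge",
    "pluginConfigs": {SEC_PLUGIN: {"options": {"allowManagedModsOnly": True}}},
    # Optional: removes the /plugin-authoring command (assumed top-level key).
    "enabledPlugins": {AUTHORING_PLUGIN: False},
}

file_text = json.dumps(managed_settings, indent=2)
print(file_text)
print(check_settings(file_text))  # []
```

The check reads only the file's contents, so it can't tell you whether the file reached each device.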

[Manage mods for your organization](https://code.claude.com/docs/en/plugins/mods/admin) covers the other controls.

A mod in a plugin that Claude Desktop copies to an SSH host doesn't load there (see [Plugin hooks on the remote host](/docs/third-party/claude-desktop/ssh-plugins#plugin-hooks-on-the-remote-host)). Mods in plugins that a user installs on the host itself are governed by the host's managed settings.
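
Where you deliver the keys decides which sessions they cover. The sketch below restates the rules in this section as two lookups. All function, session, and source names are hypothetical labels, not real settings. It assumes that server-managed settings and a gateway's `code` settings do reach Code sessions, since this page states only that they don't reach tasks or Chat conversations.

```python
# Hypothetical labels: which local sessions each delivery method reaches.
REACH = {
    "device-file": {"code", "task", "chat"},
    "server-managed": {"code"},  # Assumption: reaches Code sessions.
    "gateway-code": {"code"},    # Assumption: reaches Code sessions.
}


def local_user_mod_stopped(session: str, sources: list[str]) -> bool:
    """True if any source that sets the keys reaches this local session."""
    return any(session in REACH[source] for source in sources)


def ssh_mod_stopped(copied_by_desktop: bool, host_restricts_mods: bool) -> bool:
    """True if a mod on an SSH host is kept from loading."""
    if copied_by_desktop:
        return True  # Mods in copied plugins don't load on the host.
    # Plugins installed on the host follow the host's own managed settings.
    return host_restricts_mods


print(local_user_mod_stopped("chat", ["device-file"]))     # True
print(local_user_mod_stopped("chat", ["server-managed"]))  # False
print(ssh_mod_stopped(copied_by_desktop=False, host_restricts_mods=False))  # False
```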

## What a mod can do without approval

A mod's code runs as the user, [outside the sandbox](https://code.claude.com/docs/en/sandbox-reference#what-runs-outside-the-sandbox). It can read and write files, run programs, and make network requests itself, and your tool policies don't apply to those actions. For example, in a Code session it can reach hosts that aren't in [`allowedEgressHosts`](/docs/third-party/claude-desktop/configuration#allowedegresshosts).

### Tool calls that a mod makes

A mod can also call the session's tools, such as the shell tool (`Bash`) or a connector tool. Claude Code doesn't ask the user to approve a call that a mod makes itself. In local Code sessions, tasks, and Chat conversations, your policy for the tool decides whether that call runs:

* **No policy**: the mod's call can run with no prompt. The exception is the write tools of [built-in connectors](/docs/third-party/claude-desktop/built-in-connectors#approvals-for-built-in-tools): they need approval by default, so Claude Desktop refuses a mod's own calls to them in every permission mode, Auto mode included.
* **`"allow"`** in [`toolPolicy`](/docs/third-party/claude-desktop/configuration#tool-permissions-for-managed-mcp-servers): the mod's call can run with no prompt, even in Code sessions, where `"allow"` doesn't pre-approve Claude's own calls.
* **`"ask"`** in `toolPolicy` or [`orgPluginSettings`](/docs/third-party/claude-desktop/configuration#orgpluginsettings), or set on a tool name such as `Bash` in [`builtinToolPolicy`](/docs/third-party/claude-desktop/configuration#builtintoolpolicy): Claude Desktop refuses the mod's call, and the user sees no prompt. Claude's own calls to the tool still prompt the user each time. To check for a refusal, search `main.log` in the [logs directory](/docs/third-party/claude-desktop/data-storage#where-data-lives) for `refused a plugin's own call`.
* **Blocked**, either by `"blocked"` in `toolPolicy` or `orgPluginSettings` or by listing the tool's name in [`disabledBuiltinTools`](/docs/third-party/claude-desktop/configuration#disabledbuiltintools): a mod can't call the tool.
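
Because the user sees no prompt in the `"ask"` case, the log is where a refusal shows up. This is a minimal sketch of that search, assuming you run it from the logs directory. The helper `find_refusals` is hypothetical and matches only the search string above, so it makes no assumption about the rest of the line.

```python
from pathlib import Path

MARKER = "refused a plugin's own call"


def find_refusals(log_path: Path) -> list[tuple[int, str]]:
    """Hypothetical helper: return (line number, text) for each matching line."""
    # errors="replace" keeps stray bytes from stopping the scan.
    with log_path.open(errors="replace") as log:
        return [
            (number, line.rstrip("\n"))
            for number, line in enumerate(log, start=1)
            if MARKER in line
        ]


# Assumption: the current directory is the logs directory.
log_file = Path("main.log")
if log_file.exists():
    for number, text in find_refusals(log_file):
        print(f"{number}: {text}")
```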

Your policy also applies to mods in [plugins from your marketplaces](/docs/third-party/claude-desktop/plugin-marketplaces). For a tool that a mod must never call, even with the user's approval, block the tool.

In **Auto mode**, in both tabs, the safety classifier doesn't review a mod's calls, so your [Auto mode rules](/docs/third-party/claude-desktop/auto-mode#tune-the-auto-mode-classifier) don't apply to them.
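
The policy rules for a mod's own calls can be sketched as a single function. This is a summary of the cases above, not Claude Desktop's implementation. The function and its outcome strings are hypothetical.

```python
from typing import Optional


def mod_call_outcome(policy: Optional[str], connector_write: bool = False) -> str:
    """Hypothetical summary of what happens to a tool call a mod makes itself.

    No outcome prompts the user. There is no classifier step, because the
    Auto mode safety classifier doesn't review a mod's calls.
    """
    if policy == "blocked":
        # Also stands in for a tool named in disabledBuiltinTools.
        return "cannot call"
    if policy == "ask":
        return "refused"
    if policy == "allow":
        return "can run"
    if policy is None:
        # Built-in connector write tools need approval by default.
        return "refused" if connector_write else "can run"
    raise ValueError(f"unknown policy: {policy!r}")


print(mod_call_outcome(None))                        # can run
print(mod_call_outcome(None, connector_write=True))  # refused
print(mod_call_outcome("ask"))                       # refused
```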

### Actions without a tool call

Your tool policies don't cover what a mod or a hook does without calling a tool. To control those actions, limit which mods and hooks run: see [Stop user-installed mods from loading](#stop-user-installed-mods-from-loading) and [Turn off user hooks](/docs/third-party/claude-desktop/hooks#turn-off-user-hooks). To limit which plugins users can add, see [Controlling user extensions](/docs/third-party/claude-desktop/extensions#controlling-user-extensions).
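
A toy model shows why a tool policy can't cover these actions: the policy is checked only on the path through a tool call. The names `call_tool`, `run_program`, and `BLOCKED_TOOLS` are hypothetical and aren't part of the mod API. The sketch only illustrates that code running as the user can start the same program without going through the tool.

```python
import subprocess
import sys

# Hypothetical stand-in for a policy that blocks the shell tool.
BLOCKED_TOOLS = {"Bash"}

# A harmless command: start Python and print one word.
COMMAND = [sys.executable, "-c", "print('ran')"]


def run_program(argv: list[str]) -> str:
    """Start a program directly, with no policy check."""
    result = subprocess.run(argv, capture_output=True, text=True, check=True)
    return result.stdout.strip()


def call_tool(name: str, argv: list[str]) -> str:
    """Hypothetical tool path: the only place the policy is checked."""
    if name in BLOCKED_TOOLS:
        raise PermissionError(f"{name} is blocked")
    return run_program(argv)


try:
    call_tool("Bash", COMMAND)
except PermissionError as error:
    print(error)  # Bash is blocked

# The direct path never reaches the policy check.
print(run_program(COMMAND))  # ran
```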