# Policy status on the device
Source: https://claude.com/docs/third-party/claude-desktop/code-policy-status

Find out when Claude Code managed settings replace your Claude Desktop policy on a device, fix the cause, and monitor the check from your collector.

Claude Desktop checks whether Claude Code managed settings replace your policy on the device. Each time Claude Desktop starts Claude Code on the device for a session in the Claude or Code tab, it asks whether Claude Code applies the [managed policy](/docs/third-party/claude-desktop/code-keys#applied-as-managed-policy) values that Claude Desktop sent. This check requires Claude Desktop 5.1231.0 or later.

> [!NOTE]
>
> These session types have their own checks:
>
> * **A session over SSH**: see [Policy status on the remote host](/docs/third-party/claude-desktop/ssh-policy#policy-status-on-the-remote-host)
> * **A Code session in WSL**: see [Policy status in WSL](#policy-status-in-wsl)

## How Claude Desktop reports a replaced policy

If Claude Code answers that it doesn't apply the values, Claude Desktop compares your policy with the managed settings that Claude Code applies instead. If those settings include every limit from your policy, you get no message, warning, or event.

If a limit is missing, the session continues, and Claude Desktop reports the problem in these places:

* **In a Code session**: a message begins `Your organization's policy isn't fully applied on this computer` and names the missing limits, for example `sandbox.enabled: true`. The message leaves out some values, such as folders, commands, and addresses, so look those up in your configuration. Sessions in the Claude tab show no message.
* **On the device**: Claude Desktop writes a warning to `main.log` in the [logs directory](/docs/third-party/claude-desktop/data-storage#where-data-lives) and to the [diagnostic report](/docs/third-party/claude-desktop/installation-troubleshooting#generate-a-diagnostic-report). The warning names the affected session types, the limits that are missing, and the fix.
* **On your collector**: if you set [`otlpEndpoint`](/docs/third-party/claude-desktop/configuration#otlpendpoint), you receive a `desktop_local_policy_check_failed` event under the `service.name` value `claude-desktop`, unless you set [`otlpDesktopLogLevel`](/docs/third-party/claude-desktop/configuration#otlpdesktoploglevel) to `off`.
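
These rules can be sketched as a function that tells you where to look for a report. The function `report_channels`, its parameters, and the endpoint URL are hypothetical. The sketch borrows the `code` and `cowork` values from the event's `tab` attribute to identify the session type.

```python
def report_channels(tab, limit_missing, otlp_endpoint=None, otlp_desktop_log_level=None):
    """Hypothetical helper: list the places that report a missing limit."""
    if not limit_missing:
        return []
    channels = []
    # Only Code sessions show a message. Sessions in the Claude tab don't.
    if tab == "code":
        channels.append("session message")
    # The warning on the device covers both session types.
    channels += ["main.log", "diagnostic report"]
    # The event needs an endpoint and a log level other than "off".
    if otlp_endpoint and otlp_desktop_log_level != "off":
        channels.append("collector event")
    return channels


# Hypothetical placeholder endpoint.
print(report_channels("cowork", True, "https://collector.example.com"))
# ['main.log', 'diagnostic report', 'collector event']
```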

If Claude Code answers that it doesn't apply the values, Claude Desktop 19.56994.0 or later checks again after each turn, so the message can also appear later in a session. Once no limit is missing, a session that showed the message adds "Your organization's policy applies on this computer again."

> [!WARNING]
>
> The check passes when Claude Code applies at least one of the sent values, not necessarily all of them. Even with no message and no event, Claude Code can still leave out part of your policy.
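
The following sketch shows the gap between a passing check and a fully applied policy. The function names and the key `example.limit` are hypothetical.

```python
def check_passes(sent, applied):
    """Hypothetical model of the check: one applied value is enough."""
    return any(value in applied for value in sent)


def fully_applied(sent, applied):
    """Hypothetical stricter test: every sent value must be applied."""
    return all(value in applied for value in sent)


# "example.limit" is a hypothetical key.
sent = ["sandbox.enabled: true", "example.limit: true"]
applied = ["sandbox.enabled: true"]
print(check_passes(sent, applied))  # True
print(fully_applied(sent, applied))  # False
```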

## Apply your policy on the device

To apply your Claude Desktop policy on the device, change whichever of these sources supplies the device's Claude Code managed settings:

* **A `managed-settings.json` file, a configuration profile, a registry policy, or server-managed settings**: set `parentSettingsBehavior` to `"merge"` in each source that holds your Claude Code policy. Claude Code reads the key only from [the highest-priority source](https://code.claude.com/docs/en/managed-settings#how-claude-code-combines-managed-sources) that the session uses. See [Interaction with Claude Code's own managed settings](/docs/third-party/claude-desktop/code#interaction-with-claude-code%E2%80%99s-own-managed-settings).
* **A [`policyHelper`](https://code.claude.com/docs/en/settings-reference#policyhelper)**: add the limits that the message or the warning names to what the helper returns. Claude Code never merges Claude Desktop's values with a helper's output. For the settings that each of your keys produces, see [Applied as managed policy](/docs/third-party/claude-desktop/code-keys#applied-as-managed-policy). Everything that the helper returns also applies to Claude Code in the terminal and in IDEs on the device.
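
For a `managed-settings.json` file, the change can be sketched as follows. The helper `set_merge` is hypothetical, and the sketch assumes that the file is plain JSON with `parentSettingsBehavior` as a top-level key. It edits a temporary copy, so substitute the path that your devices use.

```python
import json
import tempfile
from pathlib import Path


def set_merge(path):
    """Hypothetical helper: set the key and keep every other setting."""
    settings = json.loads(path.read_text(encoding="utf-8"))
    # Assumption: parentSettingsBehavior is a top-level key.
    settings["parentSettingsBehavior"] = "merge"
    path.write_text(json.dumps(settings, indent=2) + "\n", encoding="utf-8")
    return settings


# Demonstrate on a temporary file instead of a real managed settings path.
with tempfile.TemporaryDirectory() as folder:
    demo = Path(folder) / "managed-settings.json"
    demo.write_text('{"sandbox": {"enabled": true}}', encoding="utf-8")
    result = set_merge(demo)

print(result)
# {'sandbox': {'enabled': True}, 'parentSettingsBehavior': 'merge'}
```

The edit has no effect if a higher-priority source or a policy helper supplies the managed settings instead.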

To check the fix, have the user start a new session of each type that the warning in `main.log` names, and then generate a [diagnostic report](/docs/third-party/claude-desktop/installation-troubleshooting#generate-a-diagnostic-report). Once no limit is missing, `managed-config.txt` in the report no longer lists the warning. `main.log` and your collector don't show the recovery.

If a policy helper returns every limit and the message still appears, update to Claude Desktop 19.56994.0 or later. Earlier versions report a replaced policy whenever a helper supplies the managed settings, including in sessions over SSH and in WSL.
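
To find devices that need this update, compare versions as numbers rather than as text. The following sketch uses the hypothetical helpers `parse_version` and `needs_update`, and assumes that each version has only numeric, dot-separated parts.

```python
def parse_version(text):
    # Assumption: every dot-separated part is a number.
    return tuple(int(part) for part in text.split("."))


MINIMUM = parse_version("19.56994.0")


def needs_update(installed):
    """Hypothetical helper: True if the version is earlier than 19.56994.0."""
    return parse_version(installed) < MINIMUM


print(needs_update("5.1231.0"))  # True
print(needs_update("19.56994.0"))  # False
# A text comparison gives the wrong order, because "5" sorts after "1".
print("5.1231.0" < "19.56994.0")  # False
```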

## Policy check event on your collector

The `desktop_local_policy_check_failed` event carries these attributes:

* **`tab`**: `code` for a Code session, or `cowork` for a session in the Claude tab
* **`session_id`**: Claude Desktop's ID for the session in which Claude Code gave the answer
* **`why`**: a short code for the first kind of limit that is missing, such as `sent_sandbox` for the sandbox settings or `sent_rules` for permission rules, or `settings_unanswered` if Claude Code didn't say which settings it applies. Requires Claude Desktop 19.28495.1 or later
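
The following sketch counts these events by session type and cause. The record layout (`name` and `attributes`), the helper `count_failures`, and the sample records are assumptions for illustration, so adapt them to the format that your collector exports.

```python
from collections import Counter

EVENT = "desktop_local_policy_check_failed"


def count_failures(records):
    """Hypothetical helper: count events per (tab, why) pair."""
    # Assumption: each record is {"name": ..., "attributes": {...}}.
    # Assumption: records from earlier versions can lack "why".
    return Counter(
        (record["attributes"]["tab"], record["attributes"].get("why", "not reported"))
        for record in records
        if record["name"] == EVENT
    )


# Made-up sample records with hypothetical session IDs.
records = [
    {"name": EVENT, "attributes": {"tab": "code", "session_id": "a", "why": "sent_sandbox"}},
    {"name": EVENT, "attributes": {"tab": "code", "session_id": "b", "why": "sent_sandbox"}},
    {"name": EVENT, "attributes": {"tab": "cowork", "session_id": "c"}},
]
for (tab, why), count in sorted(count_failures(records).items()):
    print(tab, why, count)
# code sent_sandbox 2
# cowork not reported 1
```

Because `why` names only the first kind of missing limit, these counts can understate the other kinds.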

Claude Desktop sends the event when it first [finds a limit missing](#how-claude-desktop-reports-a-replaced-policy), once for Code sessions and once for sessions in the Claude tab. It sends the event again if other limits are missing later, or if a limit is missing after a restart of Claude Desktop or after the check had passed.

The event doesn't name the device. To find the device, identify the user from the event's [user attribution](/docs/third-party/claude-desktop/telemetry-export#user-attribution) attributes, and ask that user which device ran the session.

## Policy status in WSL

Each time Claude Code starts for a Code session in WSL, Claude Desktop 18.19841.0 or later asks Claude Code whether it applies your policy values. If Claude Code answers no, Claude Desktop 19.56994.0 or later asks again after each turn.

If Claude Code answers no and [a limit from your policy is missing](#how-claude-desktop-reports-a-replaced-policy), the session continues and shows the message described in [Policy status on the remote host](/docs/third-party/claude-desktop/ssh-policy#policy-status-on-the-remote-host), with `wsl:<distribution>` in place of the host. Your collector receives the [`desktop_ssh_policy_check_failed` event](/docs/third-party/claude-desktop/ssh-policy#policy-events-in-your-collector), with `backend_kind` set to `wsl`.
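
Because WSL sessions use the SSH event name, a collector query needs `backend_kind` to tell them apart. The following sketch assumes that each record has a `name` and an `attributes` field, and that any `backend_kind` other than `wsl` means a session over SSH. The helper `failure_location` is hypothetical.

```python
def failure_location(record):
    """Hypothetical helper: return where a policy check failed, or None."""
    # Assumption: each record is {"name": ..., "attributes": {...}}.
    name = record["name"]
    if name == "desktop_local_policy_check_failed":
        return "device"
    if name == "desktop_ssh_policy_check_failed":
        # Assumption: any backend_kind other than "wsl" is an SSH session.
        is_wsl = record["attributes"].get("backend_kind") == "wsl"
        return "wsl" if is_wsl else "ssh"
    return None


# Made-up sample record.
sample = {"name": "desktop_ssh_policy_check_failed", "attributes": {"backend_kind": "wsl"}}
print(failure_location(sample))  # wsl
```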

To fix a distribution, set `parentSettingsBehavior` to `"merge"` in the Claude Code managed settings that the distribution uses. To check the fix, have the user start a new session.