# Sandbox and file access in Code sessions
Source: https://claude.com/docs/third-party/claude-desktop/code-sandbox

Prepare devices for the sandbox that limits shell commands in Code sessions, and learn what runs outside it and which files Claude can read.

In [Code](/docs/third-party/claude-desktop/code) sessions, Claude Desktop limits shell commands with two sandboxes. [`allowedEgressHosts`](/docs/third-party/claude-desktop/configuration#allowedegresshosts) produces a network sandbox, and [`allowedWorkspaceFolders`](/docs/third-party/claude-desktop/configuration#allowedworkspacefolders) produces a filesystem sandbox.

> [!NOTE]
>
> Claude Code managed settings can replace the sandbox and other policy values that Claude Desktop supplies. See [Interaction with Claude Code's own managed settings](/docs/third-party/claude-desktop/code#interaction-with-claude-code%E2%80%99s-own-managed-settings).
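
As a minimal sketch, this snippet prints sample values for both keys. The host `packages.example.com`, the folder `~/projects`, and the function name are hypothetical. Check the configuration reference for the exact format of your deployment method.

```bash
# Hypothetical helper that prints sample values for both keys.
# packages.example.com and ~/projects are placeholders.
desktop_config() {
  cat <<'EOF'
{
  "allowedEgressHosts": ["api.anthropic.com", "packages.example.com"],
  "allowedWorkspaceFolders": [{"path": "~/projects"}]
}
EOF
}

desktop_config
```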

## Where the sandbox runs

Check each kind of machine that runs Code sessions:

* **macOS**: the network and filesystem sandboxes apply
* **Linux devices and Linux [SSH hosts](/docs/third-party/claude-desktop/ssh-policy#managed-configuration-on-the-remote-host)**: the sandboxes need [the `bubblewrap` and `socat` packages](#prepare-linux-devices-and-ssh-hosts). Without them, commands run unsandboxed.
* **Windows devices**: Claude Code doesn't sandbox shell commands. For WSL, see [WSL sessions under `allowedWorkspaceFolders`](#wsl-sessions-under-allowedworkspacefolders).

Your configuration can also leave both sandboxes off:

* **`allowedEgressHosts` contains `*` and `allowedWorkspaceFolders` is unset**: Claude Desktop turns on neither sandbox
* **The local configuration file is the device's only configuration**: an unset `allowedEgressHosts`, or one in which every entry is [an object](/docs/third-party/claude-desktop/web-tools#open-public-pages-or-package-sites), can leave both sandboxes off. See [Unset allowlist in Code sessions](/docs/third-party/claude-desktop/web-tools#unset-allowlist-in-code-sessions).

On Windows, on Linux without the packages, and where `allowedEgressHosts` contains `*` and `allowedWorkspaceFolders` is unset, [`blockReadsOutsideWorkingDirectories`](#reads-outside-the-working-directories) still confines Claude's file tools. In those cases, the key hides no files from shell commands, and [only some commands need approval](#reads-outside-the-working-directories).

> [!WARNING]
>
> Shell commands that run unsandboxed can reach hosts outside `allowedEgressHosts`, change files outside `allowedWorkspaceFolders`, and read files outside the working directories. To keep Code off devices where the sandbox can't run, [turn off Code](/docs/third-party/claude-desktop/code#turn-off-code) in the configuration you deploy to them.
>
> On SSH hosts, you can [refuse sessions](/docs/third-party/claude-desktop/ssh-policy#refuse-sessions-on-a-host-without-a-working-sandbox) where the sandbox from your policy can't start. For what a remote session shows when it runs without the sandbox, see [Sandbox status on the remote host](/docs/third-party/claude-desktop/ssh-policy#sandbox-status-on-the-remote-host).
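
The platform and configuration rules in this section can be sketched as one decision. The function `sandbox_state` and its arguments are hypothetical, and the sketch leaves out WSL, the local configuration file case, Claude Code managed settings, and machines where `bubblewrap` is installed but can't start.

```bash
# Hypothetical helper: predicts whether a sandbox is expected to run.
# $1: macos, linux, or windows
# $2: yes if bubblewrap and socat are installed (used on Linux only)
# $3: yes if allowedEgressHosts contains "*"
# $4: yes if allowedWorkspaceFolders is set
sandbox_state() {
  # This configuration turns on neither sandbox, on any platform.
  if [ "$3" = yes ] && [ "$4" = no ]; then
    echo "off: configuration"
    return 0
  fi
  case $1 in
    macos) echo "expected" ;;
    linux)
      if [ "$2" = yes ]; then echo "expected"; else echo "off: missing packages"; fi
      ;;
    windows) echo "off: platform" ;;
    *) echo "unknown platform: $1" >&2; return 1 ;;
  esac
}

sandbox_state linux no no yes   # prints "off: missing packages"
```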

## Prepare Linux devices and SSH hosts

The sandbox needs Claude Code's [sandbox dependencies](https://code.claude.com/docs/en/sandbox-setup#set-up-linux-and-wsl2), the `bubblewrap` and `socat` packages. The order of installation matters: once both packages are on the machine, every sandboxed shell command fails for any user for whom `bubblewrap` can't start. To avoid that, confirm that `bubblewrap` starts before you install `socat`.

**1. Install bubblewrap alone**

Install `bubblewrap` on the machine, and don't install `socat` yet.

**2. Sign in as a user who runs sessions**

Don't sign in as root, and don't switch to that user with `su` or `sudo`.

**3. Check that bubblewrap starts**

Run these commands in a terminal. The second command prints the exit status of the first.

```bash
bwrap --unshare-user --unshare-net --dev-bind / / /bin/true
echo $?
```

If your users' logins are mapped to different SELinux users, run the check once for each mapping, signed in as a login that has that mapping.

**4. Install socat if every check passes**

Act on the exit status:

* **Every run exits with status 0**: install `socat`. On Ubuntu 24.04 and later, read [AppArmor on Ubuntu](#apparmor-on-ubuntu) first.
* **Any run exits with another status**: don't install `socat` on that machine. See [Causes that keep bubblewrap from starting](#causes-that-keep-bubblewrap-from-starting).

Without `socat`, shell commands run unsandboxed unless a setting requires the sandbox.
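
Steps 3 and 4 can be sketched as a short script. The function names are hypothetical, and the script only prints a recommendation; it installs nothing.

```bash
# Hypothetical helper: runs the check from step 3 and prints its exit status.
check_bwrap() {
  if bwrap --unshare-user --unshare-net --dev-bind / / /bin/true; then
    echo 0
  else
    echo $?
  fi
}

# Hypothetical helper: takes the exit status of every run and applies step 4.
socat_decision() {
  if [ "$#" -eq 0 ]; then
    echo "no results"
    return 1
  fi
  for code in "$@"; do
    if [ "$code" -ne 0 ]; then
      echo "do not install socat"
      return 0
    fi
  done
  echo "install socat"
}

# Decision for the current login only.
socat_decision "$(check_bwrap)"
```

With several SELinux mappings, collect one status for each mapping and pass them together. For example, `socat_decision 0 0 1` prints `do not install socat`.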

### Causes that keep bubblewrap from starting

You can fix the first two causes and then run the check again:

* **User namespaces aren't allowed**, for example where `user.max_user_namespaces` is `0`: you can allow them
* **AppArmor, on Ubuntu 24.04 and later**: see [AppArmor on Ubuntu](#apparmor-on-ubuntu)
* **SELinux**: even where user namespaces are allowed, SELinux can keep `bubblewrap` from starting for a login that is mapped to a confined SELinux user, such as `user_u` or `staff_u`. Where SELinux is the cause, don't install `socat`.
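
To narrow down the cause, a read-only sketch such as this one can help. It assumes that the machine exposes the usual files under `/proc/sys`, that the AppArmor restriction shows up as `kernel.apparmor_restrict_unprivileged_userns`, and that `id -Z` prints the login's SELinux context. The function name is hypothetical, and a match is a hint, not proof of the cause.

```bash
# Hypothetical helper: prints one line for each likely cause that it finds.
# $1 overrides the /proc location, which is useful for testing.
diagnose_bwrap() {
  proc=${1:-/proc}

  # user.max_user_namespaces set to 0 disallows user namespaces.
  ns_file="$proc/sys/user/max_user_namespaces"
  if [ -r "$ns_file" ] && [ "$(cat "$ns_file")" = 0 ]; then
    echo "user namespaces: not allowed"
  fi

  # Assumption: Ubuntu's AppArmor restriction is on when this value is 1.
  aa_file="$proc/sys/kernel/apparmor_restrict_unprivileged_userns"
  if [ -r "$aa_file" ] && [ "$(cat "$aa_file")" = 1 ]; then
    echo "AppArmor: restricts user namespaces"
  fi

  # id -Z fails where SELinux is off, which leaves the context empty.
  context=$(id -Z 2>/dev/null) || context=
  case $context in
    user_u:* | staff_u:*) echo "SELinux: confined user ${context%%:*}" ;;
  esac
}

diagnose_bwrap
```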

### AppArmor on Ubuntu

On Ubuntu 24.04 and later, AppArmor can block the sandbox even when `bubblewrap` and `socat` are installed, and shell commands then fail or run unsandboxed.

* **Ubuntu 24.04**: to allow the sandbox, see [Add an AppArmor profile for bubblewrap](https://code.claude.com/docs/en/sandbox-troubleshooting#add-an-apparmor-profile-for-bubblewrap)
* **Ubuntu 26.04**: if you add that profile, Ubuntu's own AppArmor profile for bubblewrap can replace it after any reboot or AppArmor reload, and shell commands then fail again
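
This sketch shows one way to find out which case applies to a machine. It assumes that `/etc/os-release` holds the `ID` and `VERSION_ID` fields, and the function name and messages are hypothetical.

```bash
# Hypothetical helper: maps the Ubuntu release to the AppArmor guidance.
# Assumption: the file has ID= and VERSION_ID= lines. $1 overrides its path.
apparmor_note() {
  file=${1:-/etc/os-release}
  distro=$(sed -n 's/^ID=//p' "$file" | tr -d '"')
  release=$(sed -n 's/^VERSION_ID=//p' "$file" | tr -d '"')

  if [ "$distro" != ubuntu ]; then
    echo "not Ubuntu"
    return 0
  fi
  case $release in
    24.04) echo "add the AppArmor profile" ;;
    26.04) echo "an added profile can be replaced after a reboot or reload" ;;
    *)
      # 24.04 is the first 24.x release, so the major number is enough.
      if [ "${release%%.*}" -ge 24 ]; then
        echo "AppArmor can block the sandbox"
      else
        echo "older than 24.04"
      fi
      ;;
  esac
}

apparmor_note
```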

### WSL sessions under `allowedWorkspaceFolders`

In WSL, a Code session under `allowedWorkspaceFolders` has these requirements:

* **Folder**: the session starts only in or below a folder inside the distribution that an entry in the list names. Such an entry starts with `/` or `~`, and `~` means the distribution user's home directory.
* **Packages**: the session needs `bubblewrap` and `socat` in the distribution
* **Machine policy**: if a bootstrap server or the [Enterprise Admin Console](/docs/third-party/claude-desktop/admin-console) sent the list, machine policy (`HKLM`) must set [`disableWslSessions`](/docs/third-party/claude-desktop/configuration#disablewslsessions) to `false`, as on [a device with a profile or policy](/docs/third-party/claude-desktop/mdm#what-a-profile-or-policy-changes-on-a-device)

The configuration reference for [`allowedWorkspaceFolders`](/docs/third-party/claude-desktop/configuration#allowedworkspacefolders) says what the sandbox covers in WSL. Versions of Claude Desktop before 19.28495.1 refuse every WSL session while `allowedWorkspaceFolders` is set.
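
The folder requirement can be sketched as a path check. The function name and paths are hypothetical, and the sketch compares strings only, so it ignores symlinks and `..` segments, which the app might handle differently.

```bash
# Hypothetical helper: succeeds if the folder is in or below a matching entry.
# $1: the distribution user's home, $2: the session folder, the rest: list entries
# Assumption: plain string comparison, with no symlink resolution.
wsl_folder_allowed() {
  home=$1
  folder=$2
  shift 2
  for entry in "$@"; do
    case $entry in
      "~") root=$home ;;
      "~/"*) root=$home/${entry#"~/"} ;;
      /*) root=$entry ;;
      *) continue ;;   # names no folder inside the distribution
    esac
    root=${root%/}
    # The added slash keeps /x/projects from matching /x/projects-old.
    case "$folder/" in
      "$root"/*) return 0 ;;
    esac
  done
  return 1
}

if wsl_folder_allowed /home/dev /home/dev/projects/api 'C:\work' '~/projects'; then
  echo "folder requirement met"
fi
```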

## Sandbox warning in local Code sessions

In Claude Desktop 18.19841.1 and later, a local Code session shows a **Claude Code notice** when the sandbox is on but doesn't start on a macOS or Linux device. Shell commands then run without the sandbox's limits, and your [collector](/docs/third-party/claude-desktop/telemetry-export#sending-telemetry-to-your-own-collector) gets no event for it.

* **The notice ends with `Cause:`**: fix that cause on the device. For missing packages, follow [Prepare Linux devices and SSH hosts](#prepare-linux-devices-and-ssh-hosts).
* **The notice has no `Cause:`**: have the user start a new session. If the notice comes back, have them send you the error from the failed command above it.

A session without the notice can still run commands unsandboxed, for example on Windows. The notice also doesn't appear where every shell command fails because `bubblewrap` can't start. For SSH hosts, see [Sandbox status on the remote host](/docs/third-party/claude-desktop/ssh-policy#sandbox-status-on-the-remote-host).

## What runs outside the sandbox

Even where the sandbox runs, these components run outside it:

* [Hooks that run a command](https://code.claude.com/docs/en/hooks#hook-handler-fields)
* Local (stdio) MCP servers
* [Claude Code mods](/docs/third-party/claude-desktop/code-mods)
* [Other processes that Claude Code starts](https://code.claude.com/docs/en/sandbox-reference#what-runs-outside-the-sandbox)

> [!WARNING]
>
> All of these can reach hosts outside `allowedEgressHosts`, change files outside `allowedWorkspaceFolders`, and read files that `blockReadsOutsideWorkingDirectories` hides from shell commands.
>
> Where the sandbox runs, a command that matches [`sandbox.excludedCommands`](https://code.claude.com/docs/en/sandbox-setup#run-commands-outside-the-sandbox-with-excludedcommands) in the user's own Claude Code settings also runs [unsandboxed](#where-the-sandbox-runs), after Claude Code's regular permission flow.

If you [allow Code Mode where you require the sandbox](/docs/third-party/claude-desktop/code#allow-code-mode-where-you-require-the-sandbox), Claude's scripts also run outside the sandbox.

Claude Code's own inference, telemetry, and plugin update connections run outside the sandbox. If you turn on the [iOS Simulator](/docs/third-party/claude-desktop/code#ios-simulator), Claude's simulator tools do too.

![Diagram of a Code session where the sandbox runs. Shell commands run inside the sandbox, which limits the hosts they reach and the files they change. Outside the sandbox are hooks that run a command, local MCP servers, mods, other processes that Claude Code starts, excluded commands, and Claude Code's own connections.](https://mintcdn.com/claude-ai/a6BdppoXz6Wm4vdx/images/third-party/diagrams/code-sandbox-boundary.svg?fit=max\&auto=format\&n=a6BdppoXz6Wm4vdx\&q=85\&s=67fb364b98d6ac42e607cc1aa8a1152b)

Take these steps to limit which hooks, local MCP servers, and mods run:

* Follow [Turn off user hooks](/docs/third-party/claude-desktop/hooks#turn-off-user-hooks)
* Follow [Stop user-installed mods from loading](/docs/third-party/claude-desktop/code-mods#stop-user-installed-mods-from-loading)
* Set [`isLocalDevMcpEnabled`](/docs/third-party/claude-desktop/configuration#islocaldevmcpenabled) to `false`
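
As a partial sketch, these fragments cover the local MCP server and hook steps. They assume top-level JSON keys, with `isLocalDevMcpEnabled` in the Claude Desktop configuration and `allowManagedHooksOnly` in the Claude Code managed settings. The function names are hypothetical, and the sketch leaves out mods.

```bash
# Hypothetical helper. Assumption: a top-level key in the Claude Desktop configuration.
desktop_fragment() {
  echo '{ "isLocalDevMcpEnabled": false }'
}

# Hypothetical helper. Assumption: a top-level key in Claude Code managed settings.
managed_fragment() {
  echo '{ "allowManagedHooksOnly": true }'
}

desktop_fragment
managed_fragment
```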

## Network and file limits

The limits on shell commands need a [running sandbox](#where-the-sandbox-runs), except where a section says otherwise.

### Allowed network hosts

The network sandbox limits shell commands to the hosts that you list in [`allowedEgressHosts`](/docs/third-party/claude-desktop/configuration#allowedegresshosts). On a [Claude apps gateway](https://code.claude.com/docs/en/claude-apps-gateway), and before Claude Desktop 19.28495.0, use the key's [earlier name](/docs/third-party/claude-desktop/configuration#earlier-names-of-six-keys), `coworkEgressAllowedHosts`, because earlier versions of Claude Desktop ignore the newer name. A shell command or [HTTP hook](https://code.claude.com/docs/en/hooks#http-hook-fields) that calls your inference provider, `api.anthropic.com`, or your OTLP collector needs that host in the list.

The key also produces `WebFetch` allow rules for the same hosts, except for entries that [open a host to Web Fetch alone](/docs/third-party/claude-desktop/web-tools#open-public-pages-or-package-sites). These rules [don't block other hosts](/docs/third-party/claude-desktop/web-tools#how-the-egress-allowlist-applies-in-code-sessions).
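
The choice of key name can be sketched as follows. The function names are hypothetical, and the sketch assumes three-part numeric version strings.

```bash
# Hypothetical helper: succeeds if version $1 is equal to or later than $2.
# Assumption: versions have three numeric parts separated by dots.
version_at_least() {
  lowest=$(printf '%s\n%s\n' "$1" "$2" | sort -t. -k1,1n -k2,2n -k3,3n | head -n 1)
  [ "$lowest" = "$2" ]
}

# Hypothetical helper: prints the key name to use.
# $1: Claude Desktop version, $2: yes on a Claude apps gateway
egress_key() {
  if [ "$2" = yes ] || ! version_at_least "$1" 19.28495.0; then
    echo coworkEgressAllowedHosts
  else
    echo allowedEgressHosts
  fi
}

egress_key 18.57950.2 no   # prints "coworkEgressAllowedHosts"
```

If one configuration goes to several devices, pass the oldest version among them.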

### Allowed workspace folders

The folders that you list in [`allowedWorkspaceFolders`](/docs/third-party/claude-desktop/configuration#allowedworkspacefolders) are the allowed roots.

* **Session start**: the app refuses to start a Code session outside an allowed root
* **Shell commands**: commands can't create or change most files outside your allowed roots. They can still read files outside the roots, except where [`blockReadsOutsideWorkingDirectories`](#reads-outside-the-working-directories) or a [`Read(…)` rule](#file-path-rules-and-shell-commands) hides them.
* **Claude's file tools**: the app keeps them inside the roots, apart from reads of [plugin files](#plugin-files-under-allowedworkspacefolders) and, in a local session, of Claude Code's own plan files. In **Plan** mode, Claude's file tools can also write those plan files.
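
To spot-check the limit on shell commands, you could have Claude run a probe like this sketch in a session. The function and file names are hypothetical, and the example assumes that the home directory is outside your allowed roots.

```bash
# Hypothetical helper: tries to create and then remove an empty file in folder $1.
probe_write() {
  probe="$1/.sandbox-probe.$$"
  if touch "$probe" 2>/dev/null; then
    rm -f "$probe"
    echo "writable: $1"
  else
    echo "blocked: $1"
  fi
}

probe_write "$PWD"    # the session's folder
probe_write "$HOME"   # assumption: outside the allowed roots
```

A `blocked` result can also come from ordinary file permissions, so compare it with a run in a terminal outside the session.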

### Reads outside the working directories

[`blockReadsOutsideWorkingDirectories`](/docs/third-party/claude-desktop/configuration#blockreadsoutsideworkingdirectories) limits reads outside the working directories, which are the session's folder plus your allowed roots, if any. A session can read content that steers Claude into the user's files, and the block guards against that. It doesn't guard against the user.

The key requires Claude Desktop 1.46388.1 or later, and the block takes effect only in sessions that run Claude Code v2.1.257 or later. If the app can't install its current Claude Code engine, a session can run an engine older than v2.1.257 that is still on the device. That session runs without the block, and the app logs a warning.

* **Claude's file tools**: they refuse to read outside the working directories in every permission mode. In a local session, Claude also can't read a file attached or `@`-mentioned from outside the working directories, so users should move such files into the session's folder or an allowed folder first.
* **Shell commands where the sandbox from `allowedWorkspaceFolders` or `allowedEgressHosts` is running**: the key also hides the user's home directory and similar locations, such as other users' home folders and mounted volumes. A sandboxed command can't read a hidden location, even after the user approves the command.
* **Shell commands without a running sandbox**: a shell command needs approval if Claude Code recognizes it as reading outside the working directories, or can't analyze its command line.
  * **In Auto mode with the [Claude API](/docs/third-party/claude-desktop/claude-api) as your provider**: in Claude Desktop 19.39161.0 or later, the safety classifier can approve the command without asking the user. The classifier can also do so in **Plan** mode. To have Claude Code ask the user, [turn off Auto mode](/docs/third-party/claude-desktop/auto-mode#turn-auto-mode-on-or-off).
  * **Otherwise**: Claude Code asks the user first, even in bypass permissions mode.

> [!WARNING]
>
> Claude Code can't see what a running script or other program reads. Without a running sandbox, a command such as `python3 report.py` can read outside the working directories with no prompt when the session's permission mode or permission rules allow the command.
>
> An allowed root that is or contains the home directory, such as `~` or `/Users`, leaves the home directory readable, so list folders below the home directory instead.
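
Before you deploy a list, a check such as this sketch can flag roots that leave the home directory readable. The function name and the home directory `/Users/dev` are hypothetical, and the check compares strings without resolving symlinks.

```bash
# Hypothetical helper: succeeds if root $2 is or contains home directory $1.
# Assumption: plain string comparison, with no symlink resolution.
exposes_home() {
  home=$1
  root=$2
  case $root in
    "~") root=$home ;;
    "~/"*) root=$home/${root#"~/"} ;;
  esac
  root=${root%/}
  case "$home/" in
    "$root"/*) return 0 ;;
  esac
  return 1
}

# Flags "~" and "/Users", and accepts "~/projects".
for entry in '~' /Users '~/projects'; do
  if exposes_home /Users/dev "$entry"; then
    echo "exposes home: $entry"
  else
    echo "ok: $entry"
  fi
done
```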

#### What sandboxed commands can still read

Under `blockReadsOutsideWorkingDirectories`, sandboxed shell commands can still read these locations:

* System locations such as `/usr`
* The session's plugin and attachment folders, which become read-only
* The user's git configuration files (`~/.gitconfig` and the `config`, `ignore`, and `attributes` files under `~/.config/git`), which can themselves hold credentials such as tokens in remote URLs

Other files under the home folder outside the working directories are hidden from those commands, including `~/.ssh`, stored git credentials, included git configuration files, signing keys, and the target of a symlinked git configuration file. Git operations that need those files therefore fail in the session until the user re-opens the paths in their own Claude Code settings.
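
Because the git configuration files stay readable, it can be worth scanning them for credentials in URLs. This sketch uses a hypothetical function and a simple pattern that catches only the `https://user:token@host` and `https://token@host` forms, so it can miss other secrets.

```bash
# Hypothetical helper: prints file:line for each HTTP(S) URL that has text before "@".
# It prints locations only, so it doesn't echo the secret.
# Assumption: credentials appear in the user information part of the URL.
find_url_credentials() {
  for file in "$@"; do
    if [ -r "$file" ]; then
      awk '/https?:\/\/[^\/@ ]+@/ { print FILENAME ":" FNR }' "$file"
    fi
  done
}

find_url_credentials "$HOME/.gitconfig" "$HOME/.config/git/config"
```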

#### What can weaken the block

In their own Claude Code settings, the user can re-open any path, up to their whole home folder, with `sandbox.filesystem.allowRead` (shell commands) or `permissions.additionalDirectories` (file tools and shell commands). A settings file tracked in a git repository can't re-open a path.

Two Claude Code policy keys can also [weaken the block](/docs/third-party/claude-desktop/code#merge-the-two-policies).
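
To see whether a user has re-opened paths, a rough sketch can search their settings for the two key names. It assumes that the user's settings are in `~/.claude/settings.json`, and the function name is hypothetical. The search matches text only, so review each match by hand.

```bash
# Hypothetical helper: reports keys that can re-open hidden paths.
# Assumption: user settings are in ~/.claude/settings.json. $1 overrides the path.
audit_user_settings() {
  file=${1:-$HOME/.claude/settings.json}
  if [ ! -r "$file" ]; then
    echo "no readable settings file"
    return 0
  fi
  for key in allowRead additionalDirectories; do
    if grep -q "\"$key\"" "$file"; then
      echo "found: $key"
    fi
  done
}

audit_user_settings
```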

### File path rules and shell commands

A `Read(…)` rule in [`disabledBuiltinTools`](/docs/third-party/claude-desktop/configuration#disabledbuiltintools) applies to Claude's file tools, and only in part to shell commands. Where [the sandbox that Claude Desktop turns on](#where-the-sandbox-runs) runs, it hides a folder that the rule lists by its full path, such as `Read(//srv/keys/**)`. Elsewhere, some commands read a denied file without a prompt.

> [!WARNING]
>
> Don't rely on a `Read(…)` rule, `blockReadsOutsideWorkingDirectories`, or [the sandbox](https://code.claude.com/docs/en/sandbox-reference#what-runs-outside-the-sandbox) alone. Keep files that must stay secret where the user's OS account can't read them.
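
This sketch builds a full-path rule in the same form as `Read(//srv/keys/**)`, and then checks whether the current OS account can still open the folder. The function name is hypothetical. Run the check as the user who runs sessions, not as root.

```bash
# Hypothetical helper: turns absolute folder path $1 into a full-path Read rule.
# The extra leading slash follows the Read(//srv/keys/**) example.
read_rule() {
  printf 'Read(/%s/**)\n' "${1%/}"
}

folder=/srv/keys
read_rule "$folder"   # prints "Read(//srv/keys/**)"

# Read permission lists the folder, and search permission opens known file names.
if [ -r "$folder" ] || [ -x "$folder" ]; then
  echo "this account can still access $folder"
fi
```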

## Plugin files under `allowedWorkspaceFolders`

A skill can tell Claude to read reference files from its plugin's install folder. When that folder is outside the folders that [`allowedWorkspaceFolders`](/docs/third-party/claude-desktop/configuration#allowedworkspacefolders) lists, Claude's Read, Grep, and Glob tools can still read it for these plugins:

* **Local session, [`disableSideloadFlags`](https://code.claude.com/docs/en/settings-reference#disablesideloadflags) unset or `false`**: plugins and skills that Claude Desktop delivers, plugins that users install from marketplaces, and plugins that the Claude Code managed settings on the device turn on
* **Local session, `disableSideloadFlags` set to `true`**: plugins that the Claude Code managed settings on the device set to `true` under [`enabledPlugins`](https://code.claude.com/docs/en/settings-reference#enabledplugins), and plugins that users install from marketplaces, other than marketplaces in [`allowedPluginMarketplaces`](/docs/third-party/claude-desktop/configuration#allowedpluginmarketplaces) and marketplaces added from a local folder or file
* **Session over SSH**: plugins that Claude Desktop copies to the host

Claude's Write and Edit tools are still refused in these folders. For shell commands, see [Network and file limits](#network-and-file-limits).

For some plugins, these reads require a minimum version of Claude Desktop:

* **Turned on by a Claude Code managed-settings file**: 4.23118.0
* **Turned on by a macOS configuration profile for Claude Code or an `HKLM` registry policy**: 5.1231.0
* **Installed by a user from a marketplace, where `disableSideloadFlags` is `true`**: 7.37095.0
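
These minimums can be sketched as a lookup and a version comparison. The function name and the labels `managed-file`, `profile`, and `marketplace` are hypothetical, and the sketch assumes three-part numeric version strings.

```bash
# Hypothetical helper: succeeds if version $2 meets the minimum for plugin kind $1.
# Assumption: versions have three numeric parts separated by dots.
plugin_reads_supported() {
  case $1 in
    managed-file) minimum=4.23118.0 ;;
    profile) minimum=5.1231.0 ;;        # macOS profile or HKLM policy
    marketplace) minimum=7.37095.0 ;;   # where disableSideloadFlags is true
    *) return 2 ;;
  esac
  # Sort both versions numerically. The minimum sorts first when it's met.
  lowest=$(printf '%s\n%s\n' "$2" "$minimum" | sort -t. -k1,1n -k2,2n -k3,3n | head -n 1)
  [ "$lowest" = "$minimum" ]
}

if ! plugin_reads_supported marketplace 5.1231.0; then
  echo "update Claude Desktop"
fi
```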

Keep plugin folders out of `allowedWorkspaceFolders`. That list is for the folders that Claude works in, and a plugin's folder holds hooks and commands that Claude Code runs.

### Allow reads of plugin files

Claude can report `Path is outside the workspace folders allowed by your administrator` in a local session when it tries to read a plugin's files under `~/.claude/plugins/cache`. If the Claude Code managed settings on the device set `disableSideloadFlags` to `true`, update the device to Claude Desktop 7.37095.0 or later. If Claude still reports the message, turn that plugin on for the device:

1. In the managed-settings file, profile, or `HKLM` registry policy that sets `disableSideloadFlags`, add the plugin under `enabledPlugins` as `plugin-name@marketplace-name`, set to `true`. The marketplace's name is the `name` in its `marketplace.json` file. Claude Code then installs the plugin and keeps it on for everyone who receives those settings. Review the plugin first, because its hooks then run for those users even where [`allowManagedHooksOnly`](https://code.claude.com/docs/en/settings-reference#what-runs-under-allowmanagedhooksonly) is `true`.
2. If those settings don't register the plugin's marketplace yet, add it under [`extraKnownMarketplaces`](https://code.claude.com/docs/en/settings-reference#extraknownmarketplaces). For an example of both keys, and for what to add if you restrict marketplaces, see [Turn off user hooks](/docs/third-party/claude-desktop/hooks#turn-off-user-hooks). The example also sets `allowManagedHooksOnly`, which stops users' own hooks; these steps don't need it.
3. After the settings reach a device, ask the user to restart Claude Desktop and start a new session. If the first session still shows the message, start another.
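
Steps 1 and 2 might look like this sketch of a managed-settings file. The plugin `review-helper`, the marketplace `example-tools`, the repository `example-org/claude-plugins`, and the function name are hypothetical. The GitHub `source` layout is an assumption, so compare it with the `extraKnownMarketplaces` reference.

```bash
# Hypothetical helper that prints a sample managed-settings fragment.
# The plugin, marketplace, and repository names are placeholders.
# Assumption: the nested "source" object is the format for a GitHub marketplace.
plugin_settings() {
  cat <<'EOF'
{
  "disableSideloadFlags": true,
  "enabledPlugins": {
    "review-helper@example-tools": true
  },
  "extraKnownMarketplaces": {
    "example-tools": {
      "source": { "source": "github", "repo": "example-org/claude-plugins" }
    }
  }
}
EOF
}

plugin_settings
```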

## Saved SSH and cloud logins

In Claude Desktop 18.57950.2 and later, sandboxed commands can't read saved SSH and cloud logins, such as `~/.ssh` (apart from `known_hosts`, `allowed_signers`, and public keys), `~/.aws`, and `~/.config/gcloud`, in these cases:

* **Claude Code's own settings turn on the sandbox**: those settings can be the user's, a repository's, or your Claude Code managed settings
* **Your Claude Code managed settings tighten the sandbox**: they set `sandbox.failIfUnavailable`, `sandbox.network.allowManagedDomainsOnly`, or `sandbox.filesystem.allowManagedReadPathsOnly` to `true`, or `sandbox.allowUnsandboxedCommands` to `false`

A command such as `git push` over SSH then fails with an error that doesn't name the sandbox, such as `Permission denied (publickey)`. Where only Claude Desktop's own policy turns on the sandbox, sandboxed commands can still read these logins, unless `blockReadsOutsideWorkingDirectories` hides them.

To keep access, change the [Claude Code managed settings](/docs/third-party/claude-desktop/code#interaction-with-claude-code%E2%80%99s-own-managed-settings) where the session runs, on the device or on the SSH host. Set `parentSettingsBehavior` to `"merge"`, and add one of these:

* **The preset**: set `sandbox.credentials.preset` to `"none"`. The preset also opens Claude Code's own sign-in file, `~/.claude/.credentials.json`. While `blockReadsOutsideWorkingDirectories` is on, the preset opens nothing.
* **A list of paths**: in place of the preset, list the paths, such as `~/.ssh`, in `sandbox.filesystem.allowRead`
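
This sketch prints a managed-settings fragment for either option. It assumes that each dotted key name maps to nested JSON objects, and the function name and its arguments are hypothetical.

```bash
# Hypothetical helper: prints the fragment for option $1 (preset or paths).
# Assumption: dotted key names map to nested JSON objects.
keep_logins() {
  case $1 in
    preset) sandbox='"credentials": { "preset": "none" }' ;;
    paths) sandbox='"filesystem": { "allowRead": ["~/.ssh"] }' ;;
    *) return 1 ;;
  esac
  printf '{\n  "parentSettingsBehavior": "merge",\n  "sandbox": { %s }\n}\n' "$sandbox"
}

keep_logins paths
```

The list of paths is the narrower option, because it opens only the paths that you name.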

## Approval prompts for sandboxed commands

In **Manual** and **Accept edits** modes, many sandboxed shell commands ask the user first, because they go through Claude Code's regular permission flow. Claude Code's [`sandbox.autoAllowBashIfSandboxed`](https://code.claude.com/docs/en/settings-reference#sandbox-autoallowbashifsandboxed) setting is off by default. When it's `true`, most sandboxed commands run without asking.

While `blockReadsOutsideWorkingDirectories` is on and `sandbox.autoAllowBashIfSandboxed` is off, a sandboxed command that reads outside the working directories can ask for approval first, [even in bypass permissions mode](https://code.claude.com/docs/en/permission-modes#actions-no-mode-auto-approves).

Before you set `sandbox.autoAllowBashIfSandboxed` in Claude Code managed settings, read [Interaction with Claude Code's own managed settings](/docs/third-party/claude-desktop/code#interaction-with-claude-code%E2%80%99s-own-managed-settings), because those settings can replace the sandbox that Claude Desktop supplies.
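
As a minimal sketch, the setting might look like this fragment. It assumes that the dotted key name maps to a nested JSON object, the function name is hypothetical, and the fragment leaves out how your managed settings combine with the policy from Claude Desktop.

```bash
# Hypothetical helper that prints a sample settings fragment.
# Assumption: the dotted key name maps to a nested JSON object.
auto_allow_fragment() {
  cat <<'EOF'
{
  "sandbox": {
    "autoAllowBashIfSandboxed": true
  }
}
EOF
}

auto_allow_fragment
```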