# Configuration reference
Source: https://claude.com/docs/third-party/claude-desktop/configuration

Every managed-configuration key that Claude Desktop on 3P supports, and what each key controls.

Unless a label in its entry says otherwise, a key can be set in an MDM profile or the local configuration file, or returned from a bootstrap server. The **Works with** column marks another kind of deployment that the key also works with.

| Key | Name in the app | Category | Works with |
| - | - | - | - |
| [`inferenceProvider`](#inferenceprovider) | Inference provider | Connection | Admin Console |
| [`inferenceCredentialKind`](#inferencecredentialkind) | Credential kind | Connection | Admin Console |
| [`inferenceSessionLifetimeSec`](#inferencesessionlifetimesec) | Sign-in session lifetime | Connection | Admin Console |
| [`userContentRendererUrl`](#usercontentrendererurl) | Artifact preview iframe origin | Connection | Admin Console |
| [`inferenceCustomHeaders`](#inferencecustomheaders) | Custom inference headers | Connection | Admin Console |
| [`inferenceCredentialHelper`](#inferencecredentialhelper) | Helper script | Connection | Admin Console |
| [`inferenceCredentialHelperWindows`](#inferencecredentialhelperwindows) | Helper script (Windows) | Connection | Admin Console |
| [`inferenceCredentialHelperArgs`](#inferencecredentialhelperargs) | Helper script arguments | Connection | Admin Console |
| [`inferenceCredentialHelperTtlSec`](#inferencecredentialhelperttlsec) | Helper script TTL | Connection | Admin Console |
| [`inferenceCredentialHelperTimeoutSec`](#inferencecredentialhelpertimeoutsec) | Credential helper timeout | Connection | Admin Console |
| [`inferenceCredentialHelperSilentRefreshEnabled`](#inferencecredentialhelpersilentrefreshenabled) | Re-run helper for silent refresh | Connection | Admin Console |
| [`egressProxyUrl`](#egressproxyurl) | Proxy server URL | Connection | |
| [`egressProxyPacUrl`](#egressproxypacurl) | Proxy auto-config (PAC) URL | Connection | |
| [`workspaceVmIpv6Enabled`](#workspacevmipv6enabled) (before 19.28495.0: `coworkVmIpv6Enabled`) | Enable IPv6 in the workspace VM | Connection | Admin Console |
| [`inferenceGatewayBaseUrl`](#inferencegatewaybaseurl) | Gateway base URL | Connection | Admin Console |
| [`inferenceGatewayApiKey`](#inferencegatewayapikey) | Gateway API key | Connection | |
| [`inferenceGatewayAuthScheme`](#inferencegatewayauthscheme) | Gateway auth scheme | Connection | Admin Console |
| [`inferenceGatewayOidcAuthFlow`](#inferencegatewayoidcauthflow) | Gateway sign-in flow | Connection | Admin Console |
| [`inferenceGatewayOidc`](#inferencegatewayoidc) | Gateway SSO IdP (OIDC) | Connection | Admin Console |
| [`inferenceIdpAuthFlow`](#inferenceidpauthflow) | Identity provider sign-in flow | Connection | Admin Console |
| [`inferenceIdpOidc`](#inferenceidpoidc) | Identity provider (OIDC) | Connection | Admin Console |
| [`inferenceStreamIdleTimeoutSec`](#inferencestreamidletimeoutsec) | Stream idle timeout | Connection | Admin Console |
| [`inferenceGatewayAutoModeServerChecks`](#inferencegatewayautomodeserverchecks) | Server-side Auto mode checks | Connection | Admin Console |
| [`inferenceAnthropicApiKey`](#inferenceanthropicapikey) | Claude API key | Connection | |
| [`inferenceBedrockRegion`](#inferencebedrockregion) | AWS region | Connection | Admin Console |
| [`inferenceBedrockBaseUrl`](#inferencebedrockbaseurl) | Bedrock base URL | Connection | Admin Console |
| [`inferenceBedrockServiceTier`](#inferencebedrockservicetier) | Bedrock service tier | Connection | Admin Console |
| [`inferenceBedrockBearerToken`](#inferencebedrockbearertoken) | AWS bearer token | Connection | |
| [`inferenceBedrockSsoStartUrl`](#inferencebedrockssostarturl) | AWS SSO start URL | Connection | Admin Console |
| [`inferenceBedrockSsoRegion`](#inferencebedrockssoregion) | AWS SSO region | Connection | Admin Console |
| [`inferenceBedrockSsoAccountId`](#inferencebedrockssoaccountid) | AWS SSO account ID | Connection | Admin Console |
| [`inferenceBedrockSsoRoleName`](#inferencebedrockssorolename) | AWS SSO role name | Connection | Admin Console |
| [`inferenceBedrockProfile`](#inferencebedrockprofile) | AWS profile name | Connection | Admin Console |
| [`inferenceBedrockAwsDir`](#inferencebedrockawsdir) | AWS config directory | Connection | Admin Console |
| [`inferenceBedrockAwsCliPath`](#inferencebedrockawsclipath) | AWS CLI path | Connection | Admin Console |
| [`inferenceAnthropicAwsRegion`](#inferenceanthropicawsregion) | Workspace region | Connection | Admin Console |
| [`inferenceAnthropicAwsWorkspaceId`](#inferenceanthropicawsworkspaceid) | Workspace ID | Connection | Admin Console |
| [`inferenceAnthropicAwsApiKey`](#inferenceanthropicawsapikey) | AWS API key | Connection | |
| [`inferenceVertexProjectId`](#inferencevertexprojectid) | GCP project ID | Connection | Admin Console |
| [`inferenceVertexRegion`](#inferencevertexregion) | GCP region | Connection | Admin Console |
| [`inferenceVertexBaseUrl`](#inferencevertexbaseurl) | Vertex AI base URL | Connection | Admin Console |
| [`inferenceVertexOAuthClientId`](#inferencevertexoauthclientid) | Google OAuth client ID | Connection | Admin Console |
| [`inferenceVertexOAuthClientSecret`](#inferencevertexoauthclientsecret) | Google OAuth client secret | Connection | Admin Console |
| [`inferenceVertexOAuthScopes`](#inferencevertexoauthscopes) | Google OAuth scopes | Connection | Admin Console |
| [`inferenceVertexOAuthLoginHint`](#inferencevertexoauthloginhint) | Google OAuth login hint | Connection | Admin Console |
| [`inferenceVertexWorkforceAudience`](#inferencevertexworkforceaudience) | Workforce Identity audience | Connection | Admin Console |
| [`inferenceVertexWorkforceUserProject`](#inferencevertexworkforceuserproject) | Workforce Identity billing project | Connection | Admin Console |
| [`inferenceVertexWorkforceAuthFlow`](#inferencevertexworkforceauthflow) | Workforce Identity sign-in flow | Connection | Admin Console |
| [`inferenceVertexWorkforceOidc`](#inferencevertexworkforceoidc) | Workforce Identity IdP (OIDC) | Connection | Admin Console |
| [`inferenceVertexCredentialsFile`](#inferencevertexcredentialsfile) | GCP credentials file path | Connection | Admin Console |
| [`inferenceAnthropicGoogleCloudProjectId`](#inferenceanthropicgooglecloudprojectid) | Google Cloud project ID | Connection | Admin Console |
| [`inferenceAnthropicGoogleCloudWorkspaceId`](#inferenceanthropicgooglecloudworkspaceid) | Claude workspace ID | Connection | Admin Console |
| [`inferenceFoundryResource`](#inferencefoundryresource) | Azure AI Foundry resource name | Connection | Admin Console |
| [`inferenceFoundryBaseUrl`](#inferencefoundrybaseurl) | Azure AI Foundry base URL | Connection | Admin Console |
| [`inferenceFoundryApiKey`](#inferencefoundryapikey) | Azure AI Foundry API key | Connection | |
| [`inferenceFoundryTenantId`](#inferencefoundrytenantid) | Entra ID tenant ID | Connection | Admin Console |
| [`inferenceFoundryClientId`](#inferencefoundryclientid) | Entra ID client ID | Connection | Admin Console |
| [`inferenceFoundryAuthFlow`](#inferencefoundryauthflow) | Entra ID sign-in flow | Connection | Admin Console |
| [`enforceConsoleSignInOrgList`](#enforceconsolesigninorglist) | Enforce Required organization for Claude Console sign-in | Connection | |
| [`modelDiscoveryEnabled`](#modeldiscoveryenabled) | Model discovery | Connection | Admin Console |
| [`modelPrefer1mContext`](#modelprefer1mcontext) | Use 1M wherever it’s available | Connection | Admin Console |
| [`inferenceModels`](#inferencemodels) | Model list | Connection | Admin Console |
| [`deniedModels`](#deniedmodels) | Disabled models | Connection | Admin Console |
| [`defaultModelEffort`](#defaultmodeleffort) | Default model effort | Connection | Admin Console |
| [`alwaysStartWithDefaultModel`](#alwaysstartwithdefaultmodel) | Always start with the default model | Connection | Admin Console |
| [`inferenceModelPricingEnabled`](#inferencemodelpricingenabled) | Show estimated cost | Connection | Admin Console |
| [`inferenceModelPricingMultiplier`](#inferencemodelpricingmultiplier) | Price multiplier | Connection | Admin Console |
| [`inferenceModelPricing`](#inferencemodelpricing) | Model pricing | Connection | Admin Console |
| [`modelCatalogEnabled`](#modelcatalogenabled) | Model catalog metadata | Connection | |
| [`modelCatalogUrl`](#modelcatalogurl) | Model catalog URL | Connection | |
| [`coworkTabEnabled`](#coworktabenabled) | Allow tasks | Capabilities | Admin Console |
| [`isClaudeCodeForDesktopEnabled`](#isclaudecodefordesktopenabled) | Allow Code | Capabilities | Admin Console |
| [`disableDesktopLocalSessions`](#disabledesktoplocalsessions) | Disable local Code sessions | Capabilities | Admin Console |
| [`iosSimulatorEnabled`](#iossimulatorenabled) | Allow the iOS Simulator | Capabilities | Admin Console |
| [`sshHostAllowlist`](#sshhostallowlist) | SSH host allowlist | Capabilities | Admin Console |
| [`sshConfigs`](#sshconfigs) | SSH connections | Capabilities | Admin Console |
| [`sshClientPath`](#sshclientpath) | SSH client program | Capabilities | Admin Console |
| [`sshTransport`](#sshtransport) | SSH connection engine | Capabilities | Admin Console |
| [`sshHostSandboxUnavailable`](#sshhostsandboxunavailable) | When the sandbox cannot start on an SSH host | Capabilities | Admin Console |
| [`codeModeWithSandboxEnabled`](#codemodewithsandboxenabled) | Allow Code Mode where the sandbox is required | Capabilities | |
| [`remoteFileDownloads`](#remotefiledownloads) | SSH and WSL file downloads | Capabilities | Admin Console |
| [`sshHostProgramsPreinstalled`](#sshhostprogramspreinstalled) | Use preinstalled programs on SSH hosts | Capabilities | |
| [`chatTabEnabled`](#chattabenabled) | Allow Chat | Capabilities | Admin Console |
| [`desktopHome`](#desktophome) | Desktop home | Capabilities | Admin Console |
| [`disableWslSessions`](#disablewslsessions) | Block WSL sessions | Capabilities | |
| [`claudeCodeProcessWrapperEnabled`](#claudecodeprocesswrapperenabled) | Use Claude Code’s corporate launcher | Capabilities | Admin Console |
| [`allowedEgressHosts`](#allowedegresshosts) (before 19.28495.0: `coworkEgressAllowedHosts`) | Allowed egress hosts | Capabilities | Admin Console |
| [`allowedWorkspaceFolders`](#allowedworkspacefolders) | Allowed workspace folders | Capabilities | Admin Console |
| [`blockReadsOutsideWorkingDirectories`](#blockreadsoutsideworkingdirectories) | Block reads outside working directories | Capabilities | Admin Console |
| [`autoModeEnabled`](#automodeenabled) | Allow Auto mode | Capabilities | Admin Console |
| [`autoModeClassifierModel`](#automodeclassifiermodel) | Auto mode classifier model | Capabilities | Admin Console |
| [`autoModeRules`](#automoderules) | Auto mode rules | Capabilities | Admin Console |
| [`disableBypassPermissionsMode`](#disablebypasspermissionsmode) | Disable bypass permissions mode | Capabilities | Admin Console |
| [`skipApprovalsEnabled`](#skipapprovalsenabled) | Allow “Skip all approvals” mode | Capabilities | Admin Console |
| [`disableBundledSkills`](#disablebundledskills) | Disable bundled skills and workflows | Capabilities | Admin Console |
| [`skillCreationEnabled`](#skillcreationenabled) | Allow user-created skills | Capabilities | Admin Console |
| [`skillScanningEnabled`](#skillscanningenabled) | Skill and plugin security scanning | Capabilities | Admin Console |
| [`userPluginMarketplacesEnabled`](#userpluginmarketplacesenabled) | Allow user-added plugin marketplaces | Capabilities | Admin Console |
| [`userPluginUploadsEnabled`](#userpluginuploadsenabled) | Allow user-added plugins | Capabilities | Admin Console |
| [`locationMetadataEnabled`](#locationmetadataenabled) | Location metadata | Capabilities | Admin Console |
| [`scheduledTasksEnabled`](#scheduledtasksenabled) | Allow scheduled tasks | Capabilities | Admin Console |
| [`projectsEnabled`](#projectsenabled) | Allow projects | Capabilities | Admin Console |
| [`managedProjects`](#managedprojects) | Managed projects | Capabilities | Admin Console |
| [`projectCoordinatorEnabled`](#projectcoordinatorenabled) | Project coordinator | Capabilities | Admin Console |
| [`incognitoChatsEnabled`](#incognitochatsenabled) | Allow incognito chats | Capabilities | Admin Console |
| [`keepAwakeEnabled`](#keepawakeenabled) | Allow keep awake | Capabilities | Admin Console |
| [`developerModeEnabled`](#developermodeenabled) | Allow Developer Mode | Capabilities | Admin Console |
| [`quickEntryDefaultShortcut`](#quickentrydefaultshortcut) | Default Quick Entry shortcut | Capabilities | Admin Console |
| [`quickEntryScreenshotsEnabled`](#quickentryscreenshotsenabled) | Allow screenshots of the screen and other apps | Capabilities | Admin Console |
| [`quickEntryFileSharingEnabled`](#quickentryfilesharingenabled) | Allow sharing files open in other apps | Capabilities | Admin Console |
| [`workspaceVmDiskSizeGB`](#workspacevmdisksizegb) (before 19.28495.0: `coworkVmDiskSizeGB`) | Workspace VM disk size | Capabilities | Admin Console |
| [`skipWebFetchPreflight`](#skipwebfetchpreflight) | Skip WebFetch domain check | Capabilities | Admin Console |
| [`builtinToolPolicy`](#builtintoolpolicy) | Built-in tool policy | Capabilities | Admin Console |
| [`disabledBuiltinTools`](#disabledbuiltintools) | Disabled built-in tools | Capabilities | Admin Console |
| [`toolSearchEnabled`](#toolsearchenabled) | Enable tool search | Capabilities | Admin Console |
| [`organizationInstructions`](#organizationinstructions) | Organization instructions | Capabilities | Admin Console |
| [`requireCoworkFullVmSandbox`](#requirecoworkfullvmsandbox) | Require full VM sandbox | Capabilities | |
| [`disableDeploymentModeChooser`](#disabledeploymentmodechooser) | Disable Claude.ai sign-in | Capabilities | |
| [`deploymentMode`](#deploymentmode) | Deployment mode | Capabilities | |
| [`disableDeepLinkRegistration`](#disabledeeplinkregistration) | Disable claude:// deep-link handling | Capabilities | Admin Console |
| [`builtinBrowserEnabled`](#builtinbrowserenabled) | Allow the built-in browser | Capabilities | Admin Console |
| [`builtinBrowserDefaultDomainPolicy`](#builtinbrowserdefaultdomainpolicy) | Default site policy in the built-in browser | Capabilities | Admin Console |
| [`builtinBrowserAllowedDomains`](#builtinbrowseralloweddomains) | Allowed sites in the built-in browser | Capabilities | Admin Console |
| [`builtinBrowserBlockedDomains`](#builtinbrowserblockeddomains) | Blocked sites in the built-in browser | Capabilities | Admin Console |
| [`builtinBrowserDataImportEnabled`](#builtinbrowserdataimportenabled) | Import cookies from other browsers | Capabilities | |
| [`builtinBrowserSignInCodesEnabled`](#builtinbrowsersignincodesenabled) | One-time sign-in codes | Capabilities | |
| [`builtinBrowserClientCertificateHosts`](#builtinbrowserclientcertificatehosts) | Sites allowed a client certificate in the built-in browser and preview panes | Capabilities | |
| [`claudeAiImport`](#claudeaiimport) | Claude.ai data import | Capabilities | Admin Console |
| [`artifactsEnabled`](#artifactsenabled) | Allow Artifacts | Capabilities | Admin Console |
| [`artifactsDesignSystemPlugins`](#artifactsdesignsystemplugins) | Design systems | Capabilities | Admin Console |
| [`artifactsDesignSystemsEnabled`](#artifactsdesignsystemsenabled) | Allow design systems | Capabilities | Admin Console |
| [`artifactsDesignEnabled`](#artifactsdesignenabled) | Allow Design | Capabilities | Admin Console |
| [`artifactsSlidesEnabled`](#artifactsslidesenabled) | Allow Slides | Capabilities | Admin Console |
| [`liveArtifactsEnabled`](#liveartifactsenabled) | Allow Live Artifacts | Capabilities | Admin Console |
| [`artifactsClaudeEnabled`](#artifactsclaudeenabled) | Allow Claude in artifacts | Capabilities | Admin Console |
| [`artifactsConnectorsEnabled`](#artifactsconnectorsenabled) | Allow artifact connectors | Capabilities | Admin Console |
| [`artifactsDeviceAccessEnabled`](#artifactsdeviceaccessenabled) | Allow artifacts to use devices | Capabilities | Admin Console |
| [`artifactsEmbeddedVideosEnabled`](#artifactsembeddedvideosenabled) | Allow embedded videos in artifacts | Capabilities | Admin Console |
| [`managedMcpServers`](#managedmcpservers) | Managed MCP servers | Connectors | Admin Console |
| [`mcpPersistentAlwaysAllowEnabled`](#mcppersistentalwaysallowenabled) | Allow persistent tool approvals | Connectors | Admin Console |
| [`mcpWriteToolsAlwaysAllowEnabled`](#mcpwritetoolsalwaysallowenabled) | Allow persistent approvals for write tools | Connectors | Admin Console |
| [`mcpScheduledTaskApprovalLifetimeDays`](#mcpscheduledtaskapprovallifetimedays) | Scheduled-task tool approval lifetime | Connectors | Admin Console |
| [`mcpAppWidgetsEnabled`](#mcpappwidgetsenabled) | Interactive content | Connectors | Admin Console |
| [`mcpFileUploadsEnabled`](#mcpfileuploadsenabled) | Allow file uploads to managed MCP servers | Connectors | Admin Console |
| [`mcpFileDownloadsEnabled`](#mcpfiledownloadsenabled) | Allow file downloads from managed MCP servers | Connectors | Admin Console |
| [`mcpFileMentionsEnabled`](#mcpfilementionsenabled) | Let members add files with @ | Connectors | Admin Console |
| [`isLocalDevMcpEnabled`](#islocaldevmcpenabled) | Allow local MCP servers | Connectors | Admin Console |
| [`allowedPluginMcpServers`](#allowedpluginmcpservers) | Allowed plugin MCP servers | Connectors | Admin Console |
| [`deniedPluginMcpServers`](#deniedpluginmcpservers) | Blocked plugin MCP servers | Connectors | Admin Console |
| [`mcpToolTimeoutSec`](#mcptooltimeoutsec) | MCP tool call timeout | Connectors | Admin Console |
| [`microsoftAuthBroker`](#microsoftauthbroker) | Microsoft 365 native sign-in broker | Connectors | Admin Console |
| [`microsoftAuthDefaultAccount`](#microsoftauthdefaultaccount) | Microsoft 365 sign-in with the Windows account | Connectors | Admin Console |
| [`strictPluginOnlyCustomization`](#strictpluginonlycustomization) | Block MCP servers from users’ and repositories’ Claude Code files | Connectors | Admin Console |
| [`isDesktopExtensionEnabled`](#isdesktopextensionenabled) | Allow desktop extensions | Connectors | Admin Console |
| [`isDesktopExtensionSignatureRequired`](#isdesktopextensionsignaturerequired) | Require signed extensions | Connectors | Admin Console |
| [`deploymentOrganizationUuid`](#deploymentorganizationuuid) | Organization UUID | Telemetry & updates | Admin Console |
| [`disableEssentialTelemetry`](#disableessentialtelemetry) | Block essential telemetry | Telemetry & updates | Admin Console |
| [`disableNonessentialTelemetry`](#disablenonessentialtelemetry) | Block nonessential telemetry | Telemetry & updates | Admin Console |
| [`disableNonessentialServices`](#disablenonessentialservices) | Block nonessential services | Telemetry & updates | Admin Console |
| [`otlpEndpoint`](#otlpendpoint) | OTLP endpoint | Telemetry & updates | Admin Console |
| [`otlpProtocol`](#otlpprotocol) | OTLP protocol | Telemetry & updates | Admin Console |
| [`otlpHeaders`](#otlpheaders) | OTLP headers | Telemetry & updates | Admin Console |
| [`otlpAuthMode`](#otlpauthmode) | Collector authentication | Telemetry & updates | Admin Console |
| [`otlpHeadersHelper`](#otlpheadershelper) | OTLP headers helper script | Telemetry & updates | Admin Console |
| [`otlpResourceAttributes`](#otlpresourceattributes) | Resource attributes | Telemetry & updates | Admin Console |
| [`usageTags`](#usagetags) | Tags | Telemetry & updates | Admin Console |
| [`otlpDesktopLogLevel`](#otlpdesktoploglevel) | Desktop telemetry export level | Telemetry & updates | Admin Console |
| [`rateChatsEnabled`](#ratechatsenabled) | Rate chats | Telemetry & updates | Admin Console |
| [`otlpContentCapture`](#otlpcontentcapture) | Content capture | Telemetry & updates | Admin Console |
| [`otlpTracesEnabled`](#otlptracesenabled) | Export traces | Telemetry & updates | Admin Console |
| [`otlpAttrMaxChars`](#otlpattrmaxchars) | Telemetry attribute length limit | Telemetry & updates | Admin Console |
| [`disableAutoUpdates`](#disableautoupdates) | Block auto-updates | Telemetry & updates | Admin Console |
| [`installedUpdateEnforcementEnabled`](#installedupdateenforcementenabled) | Restart to apply installed updates | Telemetry & updates | Admin Console |
| [`installedUpdateEnforcementHours`](#installedupdateenforcementhours) | Installed-update enforcement window | Telemetry & updates | Admin Console |
| [`autoUpdaterEnforcementHours`](#autoupdaterenforcementhours) | Auto-update enforcement window | Telemetry & updates | Admin Console |
| [`autoUpdaterIdleRestartHours`](#autoupdateridlerestarthours) | Auto-update hold while Claude is in front | Telemetry & updates | Admin Console |
| [`updateViaUpdatesHost`](#updateviaupdateshost) | Check for updates on releases.claude.com | Telemetry & updates | Admin Console |
| [`releaseChannel`](#releasechannel) | Release channel | Telemetry & updates | Admin Console |
| [`relaunchEnforcementHours`](#relaunchenforcementhours) | Configuration relaunch window | Telemetry & updates | Admin Console |
| [`configRecheckIntervalMinutes`](#configrecheckintervalminutes) | Configuration re-check interval | Telemetry & updates | Admin Console |
| [`disableLocalConfigCache`](#disablelocalconfigcache) | Keep only your organization ID and restrictions on disk | Telemetry & updates | Admin Console |
| [`chatSessionRetentionDays`](#chatsessionretentiondays) | Chat retention period | Limits | Admin Console |
| [`taskSessionRetentionDays`](#tasksessionretentiondays) (before 19.28495.0: `coworkSessionRetentionDays`) | Task retention period | Limits | Admin Console |
| [`codeSessionRetentionDays`](#codesessionretentiondays) | Code retention period | Limits | Admin Console |
| [`codeSessionRetentionIncludeSshAndWsl`](#codesessionretentionincludesshandwsl) | Delete idle SSH and WSL Code sessions | Limits | Admin Console |
| [`inferenceMaxTokensPerWindow`](#inferencemaxtokensperwindow) | Max tokens per window | Limits | Admin Console |
| [`inferenceTokenWindowHours`](#inferencetokenwindowhours) | Token cap window | Limits | Admin Console |
| [`inferenceTokenWarningPercent`](#inferencetokenwarningpercent) | Token limit warning | Limits | Admin Console |
| [`endUserAttribution`](#enduserattribution) | End-user attribution | Appearance | Admin Console |
| [`deploymentDisplayName`](#deploymentdisplayname) | Deployment display name | Appearance | Admin Console |
| [`deploymentDisplaySubtitle`](#deploymentdisplaysubtitle) | Deployment display subtitle | Appearance | |
| [`deploymentLogo`](#deploymentlogo) | Deployment logo | Appearance | |
| [`disableConfigDeprecationWarnings`](#disableconfigdeprecationwarnings) | Hide configuration deprecation warnings | Appearance | Admin Console |
| [`organizationAnnouncement`](#organizationannouncement) | Organization announcement | Appearance | Admin Console |
| [`banner`](#banner) | Organization banner | Appearance | Admin Console |
| [`sessionStatusLine`](#sessionstatusline) | Status line | Appearance | Admin Console |
| [`disableFeatureDiscovery`](#disablefeaturediscovery) | Hide feature announcements | Appearance | Admin Console |
| [`allowedPluginMarketplaces`](#allowedpluginmarketplaces) | Plugin marketplaces | Plugins | Admin Console |
| [`orgPluginSettings`](#orgpluginsettings) | Organization plugin settings | Plugins | Admin Console |
| [`bootstrapEnabled`](#bootstrapenabled) | Use bootstrap config | Source | |
| [`bootstrapUrl`](#bootstrapurl) | Bootstrap config URL | Source | |
| [`bootstrapOidc`](#bootstrapoidc) | Bootstrap OIDC parameters | Source | |
| [`bootstrapHeaders`](#bootstrapheaders) | Bootstrap request headers | Source | |
| [`bootstrapHeadersHelper`](#bootstrapheadershelper) | Bootstrap headers helper script | Source | |
| [`trustBootstrapDelivery`](#trustbootstrapdelivery) | Trust bootstrap-delivered settings | Source | |

## Connection

### `inferenceProvider`

enum · Since 1.2581.0

**Inference provider.** Selects the inference backend. Setting this key activates third-party mode.

One of: `gateway`, `anthropic`, `anthropicAws`, `bedrock`, `mantle`, `vertex`, `anthropicGoogleCloud`, `foundry`

> [accordion] More detail
>
> When this key is set, the app opens in third-party mode unless the user chose to sign in to Claude.ai at the login screen. Setting `deploymentMode` to `3p`, or setting `disableDeploymentModeChooser`, removes that choice.
>
> When this key is unset, the app opens in standard mode unless another key, such as `bootstrapUrl`, asks for third-party mode.
>
> A misspelt value in a machine-wide MDM profile still asks for third-party mode, which then shows a configuration error. A misspelt value in the local configuration file, or in Windows policy under `HKCU`, is read as unset.
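
Because a misspelt value can be read as unset without an error, it may be worth checking the key before you distribute a configuration. This is a minimal sketch that loads the configuration as a flat JSON object. The function name `provider_problem` and the gateway URL are hypothetical.

```python
import json
from typing import Optional

# Allowed values, copied from the list for this key.
PROVIDERS = (
    "gateway", "anthropic", "anthropicAws", "bedrock",
    "mantle", "vertex", "anthropicGoogleCloud", "foundry",
)


def provider_problem(config: dict) -> Optional[str]:
    """Hypothetical pre-deployment check. Returns a message, or None if valid."""
    value = config.get("inferenceProvider")
    if value is None:
        return None  # Unset is valid: the app may open in standard mode.
    if value not in PROVIDERS:
        return f"unknown inferenceProvider: {value!r}"
    return None


# A flat JSON object of keys. The URL is a placeholder.
config = json.loads(
    '{"inferenceProvider": "gateway",'
    ' "inferenceGatewayBaseUrl": "https://llm.example.com"}'
)
print(provider_problem(config) or "ok")
```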

***

### `inferenceCredentialKind`

enum · Since 1.8555.0

**Credential kind.** Selects the credential source. When set, only that source is used (no fallback).

One of: `static`, `helper-script`, `interactive`, `vendor-profile`, `workforce`, `external-idp`

> [!WARNING]
>
> **Deprecated**
>
> * `inferenceCredentialKind: "interactive"` together with `inferenceGatewayOidc` (gateway). Use `external-idp` once every desktop in the fleet is on a release that reads it. The original combination keeps working (`interactive` with `inferenceGatewayOidc` is read as `external-idp`), and no end date has been set.
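
To find profiles that still use the deprecated combination, a check along these lines may be enough. It is a sketch that assumes a flat dictionary of keys and reads "(gateway)" as `inferenceProvider` set to `gateway`. The function name is hypothetical.

```python
def uses_deprecated_credential_kind(config: dict) -> bool:
    """Hypothetical check for "interactive" plus inferenceGatewayOidc."""
    return (
        # Assumption: the deprecation applies only to the gateway provider.
        config.get("inferenceProvider") == "gateway"
        and config.get("inferenceCredentialKind") == "interactive"
        and "inferenceGatewayOidc" in config
    )


# The OIDC value is left empty because only its presence matters here.
legacy = {
    "inferenceProvider": "gateway",
    "inferenceCredentialKind": "interactive",
    "inferenceGatewayOidc": {},
}
print(uses_deprecated_credential_kind(legacy))
```

The check only reports. It does not rewrite the value, because the switch to `external-idp` should wait until every desktop can read it.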

***

### `inferenceSessionLifetimeSec`

integer · Range: 1 or more · Since 1.14271.0

**Sign-in session lifetime.** Seconds your identity provider keeps a sign-in valid. The app shows a re-authenticate banner before the sign-in expires.

***

### `userContentRendererUrl`

string · Since 1.24012.0

**Artifact preview iframe origin.** HTTPS origin of the server that artifact and file previews load from. Unset: [www.claudeusercontent.com](http://www.claudeusercontent.com).

***

### `inferenceCustomHeaders`

object: name → value · Since 1.8089.0

**Custom inference headers.** Extra headers sent with every model request. Routing and tenant headers only: do not put credentials here.

> [accordion] More detail
>
> This key is stored and distributed as plain configuration. For tokens, and for values that differ per user, have `inferenceCredentialHelper` print JSON with a `headers` field. Neither this key nor the helper script can give a chat, task, or Code session its own header value, but a tag in `usageTags` can. On a conflict, the helper script's header takes priority.
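
The conflict rule can be modeled as a merge in which the helper script's headers are applied last. This is a sketch of the documented priority, not the app's code. The header names and values are hypothetical.

```python
import json


def effective_headers(custom: dict, from_helper: dict) -> dict:
    """Hypothetical model of the merge: helper headers win on a conflict."""
    merged = dict(custom)
    merged.update(from_helper)
    return merged


# Hypothetical inferenceCustomHeaders value: routing and tenant data only.
custom_headers = {"X-Tenant": "acme", "X-Route": "default"}

# Hypothetical standard output of the helper script.
helper_output = json.loads(
    '{"token": "example-token", "headers": {"X-Route": "eu-west"}}'
)

print(effective_headers(custom_headers, helper_output["headers"]))
# {'X-Tenant': 'acme', 'X-Route': 'eu-west'}
```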

***

### `inferenceCredentialHelper`

string

Consent required (A value that a bootstrap server delivers applies only after the user approves it, unless machine-scoped device management set that server's address. The `trustBootstrapDelivery` key overrides that default. A value set in an MDM profile, the local configuration file or the Enterprise Admin Console needs no approval.)

Since 1.2581.0

**Helper script.** Absolute path to an executable that prints the credential, optionally with headers to add to every model request.

> [accordion] More detail
>
> The helper script must exit with code `0`. Its standard output must hold only one of these, with no banners, prompts or log lines:
>
> * the token by itself
> * `{"token": "...", "headers": {"Name": "Value"}}`, to also send headers with each request
>
> The app sets `CLAUDE_HELPER_CONTEXT` so that the script can decide whether to prompt the user. [Write a credential helper](https://claude.com/docs/third-party/claude-desktop/credential-helper) lists its values.
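
A minimal helper script that follows this output contract might look like the sketch below. `fetch_token`, the `EXAMPLE_GATEWAY_TOKEN` variable and the `X-User` header are hypothetical placeholders.

```python
#!/usr/bin/env python3
import json
import os
from typing import Optional


def fetch_token() -> str:
    # Hypothetical placeholder: replace with a call to your secret store or IdP.
    return os.environ.get("EXAMPLE_GATEWAY_TOKEN", "example-token")


def render(token: str, headers: Optional[dict] = None) -> str:
    """Return the bare token, or the JSON form when there are headers."""
    if headers:
        return json.dumps({"token": token, "headers": headers})
    return token


if __name__ == "__main__":
    # Hypothetical per-user header. This is the only write to standard output.
    print(render(fetch_token(), {"X-User": os.environ.get("USER", "unknown")}))
```

Python exits with code `0` when the script finishes normally and with a nonzero code on an uncaught exception, so a failed token fetch does not look like success.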

***

### `inferenceCredentialHelperWindows`

string

Consent required (see [`inferenceCredentialHelper`](#inferencecredentialhelper))

Since 2.2553.0

**Helper script (Windows).** Full path to the script that Windows devices run instead of `inferenceCredentialHelper`. Unset: `inferenceCredentialHelper` runs on every platform.

***

### `inferenceCredentialHelperArgs`

string\[]

Consent required (see [`inferenceCredentialHelper`](#inferencecredentialhelper))

Since 2.110.0

**Helper script arguments.** Arguments passed to the helper script, one per entry, in order. Leave unset to run it with none.

> [accordion] More detail
>
> Do not put secrets in arguments: the diagnostic report and other processes on the device can see them.
>
> A Windows `.cmd` or `.bat` helper script receives each argument in double quotes. Read it with `%~1` to strip them.
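
The sketch below shows how the path and argument keys could combine into the command that runs on each platform. The paths, the `--audience` flag and the function name are hypothetical.

```python
# Hypothetical paths and arguments. No secrets appear in the argument list.
config = {
    "inferenceCredentialKind": "helper-script",
    "inferenceCredentialHelper": "/usr/local/bin/get-token",
    "inferenceCredentialHelperWindows": "C:\\Tools\\get-token.cmd",
    "inferenceCredentialHelperArgs": ["--audience", "llm gateway"],
}


def helper_command(config: dict, windows: bool) -> list:
    """Hypothetical model of which script runs, and with which arguments."""
    path = config["inferenceCredentialHelper"]
    if windows:
        # Falls back to the cross-platform script when the Windows key is unset.
        path = config.get("inferenceCredentialHelperWindows", path)
    # Each entry is passed as one argument, in order.
    return [path, *config.get("inferenceCredentialHelperArgs", [])]


print(helper_command(config, windows=False))
# ['/usr/local/bin/get-token', '--audience', 'llm gateway']
```

Each entry is one argument, so `llm gateway` stays whole. In the `.cmd` script, `%~2` would read it without the surrounding quotes.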

***

### `inferenceCredentialHelperTtlSec`

integer · Default: 3600

Consent required (see [`inferenceCredentialHelper`](#inferencecredentialhelper))

Range: 1 or more · Since 1.2581.0

**Helper script TTL.** Seconds the helper script’s output is cached. When it expires, the script runs again. Unset: 3600.
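
The caching behavior can be pictured as a time-to-live cache around the script. This is an illustrative model, not the app's implementation. The class name is hypothetical. The app checks the cached credential's expiry before each turn and re-runs the script when the credential has expired or is about to expire.

```python
import time
from typing import Callable, Optional


class HelperCache:
    """Hypothetical model of inferenceCredentialHelperTtlSec."""

    def __init__(
        self,
        run_helper: Callable[[], str],
        ttl_sec: int = 3600,  # The documented default.
        clock: Callable[[], float] = time.monotonic,
    ) -> None:
        self._run_helper = run_helper
        self._ttl_sec = ttl_sec
        self._clock = clock
        self._output: Optional[str] = None
        self._expires_at = 0.0

    def get(self) -> str:
        now = self._clock()
        # Called before each turn: re-run the script once the output has expired.
        if self._output is None or now >= self._expires_at:
            self._output = self._run_helper()
            self._expires_at = now + self._ttl_sec
        return self._output


cache = HelperCache(lambda: "example-token")
print(cache.get())
```

With a TTL of 120 seconds or less, the app skips the per-turn check, so keep the value above 120.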

***

### `inferenceCredentialHelperTimeoutSec`

integer · Default: 60

Consent required (see [`inferenceCredentialHelper`](#inferencecredentialhelper))

Range: 1–600 · Since 1.8089.0

**Credential helper timeout.** Seconds to wait for the helper script to finish. Raise this if it opens a browser for sign-in. Unset: 60.
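
Before deploying a helper script, you can run it under the same time limit and check its exit code and output format. This sketch is a local test harness, not the app's logic. The name `try_helper` is hypothetical, and treating output that starts with `{` as the JSON form is an assumption.

```python
import json
import subprocess
import sys


def try_helper(command: list, timeout_sec: int = 60) -> tuple:
    """Hypothetical preflight check. Returns (token, headers)."""
    # Raises TimeoutExpired past the limit and CalledProcessError on a
    # nonzero exit code.
    result = subprocess.run(
        command, capture_output=True, text=True, timeout=timeout_sec, check=True
    )
    output = result.stdout.strip()
    # Assumption: a leading brace marks the JSON form.
    if output.startswith("{"):
        parsed = json.loads(output)
        return parsed["token"], parsed.get("headers", {})
    if len(output.splitlines()) != 1:
        raise ValueError("expected only the token on standard output")
    return output, {}


# Stand-in for a real helper: a one-line script that prints a placeholder token.
token, headers = try_helper([sys.executable, "-c", "print('example-token')"])
print(token, headers)
```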

***

### `inferenceCredentialHelperSilentRefreshEnabled`

boolean · Default: true

Consent required (see [`inferenceCredentialHelper`](#inferencecredentialhelper))

Since 1.10628.0

**Re-run helper for silent refresh.** When the credential expires mid-session, run the helper script again to recover silently. Turn this off if the script cannot run without user input.

***

### `egressProxyUrl`

string

MDM only (You can set the key only in an MDM profile or the local configuration file. Claude Desktop ignores it in a bootstrap server's response. Where a key's description says MDM profile only, you cannot set the key in the local configuration file either.)

Since 1.44121.1

**Proxy server URL.** Send the app’s and the agent’s traffic through this HTTP proxy instead of the operating system’s proxy settings.

[Guide for this setting](/docs/third-party/claude-desktop/network-proxy)

[Admin Console](#the-works-with-column): Not available.

> [accordion] More detail
>
> This sets a route. It is not a network access control. If the proxy is unreachable, requests fail instead of connecting directly.
>
> **Not proxied:** the workspace VM on Linux, EDR sensors, credential and header helper scripts, update downloads, the OS identity broker and the system browser.
>
> SOCKS proxies and embedded credentials (`user:pass@`) are rejected.
>
> When the MDM profile contains only app-behavior keys, the app ignores user or server values that could undo this key. If you use any of those values, set them in MDM. [See which](https://claude.com/docs/third-party/claude-desktop/mdm#update-keys-and-managed-precedence).
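
The two documented rejections, SOCKS proxies and embedded credentials, are easy to catch before the profile ships. This is a minimal sketch: the function name and proxy hosts are hypothetical, and the app may apply further rules.

```python
from typing import Optional
from urllib.parse import urlsplit


def proxy_url_problem(url: str) -> Optional[str]:
    """Hypothetical check for an egressProxyUrl value. None means no finding."""
    parts = urlsplit(url)
    if parts.scheme.startswith("socks"):  # socks, socks4, socks5, socks5h
        return "SOCKS proxies are rejected"
    if "@" in parts.netloc:  # user:pass@host
        return "embedded credentials are rejected"
    return None


# Placeholder host.
print(proxy_url_problem("http://proxy.example.com:8080") or "ok")
```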

***

### `egressProxyPacUrl`

string

MDM only (see [`egressProxyUrl`](#egressproxyurl))

Since 1.44121.1

**Proxy auto-config (PAC) URL.** URL of a PAC file that chooses the proxy for each request. Takes precedence over `egressProxyUrl` when both are set.

[Guide for this setting](/docs/third-party/claude-desktop/network-proxy)

[Admin Console](#the-works-with-column): Not available.

> [accordion] More detail
>
> If the PAC file can't be fetched, the app connects directly. On macOS and Windows, Claude's VM gets a copy of the file at each start. If that copy fails, the VM connects directly until the next start. If that's unacceptable, block direct connections.
>
> For your inference endpoint, return an HTTP proxy as `PROXY host:port`. A result of `DIRECT`, or of only `SOCKS` entries, means no proxy. If `DIRECT` follows a proxy that is down, new Code sessions skip the proxy entirely until it's back. They can also skip it for individual hosts that return `DIRECT`: plugin marketplaces, `api.`, `codeload.`, `uploads.` and `gist.github.com`. To skip it for `github.com` and its other subdomains, the PAC file must return `DIRECT` for `github.com` and for all four of those GitHub hosts.
>
> Traffic that bypasses `egressProxyUrl`, such as EDR sensors, also bypasses the PAC file.
>
> When the MDM profile contains only app-behavior keys, the app ignores user or server values that could undo this key. If you use any of those values, set them in MDM. [See which](https://claude.com/docs/third-party/claude-desktop/mdm#update-keys-and-managed-precedence).
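
As a rough illustration, this sketch generates a PAC file that sends GitHub traffic direct and everything else, including the inference endpoint, through an HTTP proxy. `build_pac` is a hypothetical helper and the proxy address is a placeholder. It assumes the `api.`, `codeload.` and `uploads.` prefixes refer to subdomains of `github.com`.

```python
import json

# Assumption: the prefixes listed above are subdomains of github.com.
DIRECT_HOSTS = [
    "github.com",
    "api.github.com",
    "codeload.github.com",
    "uploads.github.com",
    "gist.github.com",
]


def build_pac(proxy: str, direct_hosts: list) -> str:
    """Hypothetical helper: return the text of a PAC file."""
    return (
        "function FindProxyForURL(url, host) {\n"
        f"  var direct = {json.dumps(direct_hosts)};\n"
        "  for (var i = 0; i < direct.length; i++) {\n"
        '    if (host == direct[i]) return "DIRECT";\n'
        "  }\n"
        # No DIRECT entry follows the proxy in this fallback result.
        f"  return {json.dumps(proxy)};\n"
        "}\n"
    )


# proxy.example.com:8080 is a placeholder address.
pac = build_pac("PROXY proxy.example.com:8080", DIRECT_HOSTS)
print(pac)
```

The final result has no `DIRECT` after the proxy, because a trailing `DIRECT` lets new Code sessions skip a proxy that is down.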

***

### `workspaceVmIpv6Enabled`

boolean

Since 1.52386.0

Before Claude Desktop 19.28495.0, this key's name is `coworkVmIpv6Enabled`. Later versions read both names.

**Enable IPv6 in the workspace VM.** Give the workspace VM an IPv6 address so Claude’s tools can reach IPv6-only hosts through the device. macOS and Windows only.

> [accordion] More detail
>
> IPv6 works in the VM only where the device's own IPv6 works.
>
> This is not a network access control. `allowedEgressHosts` still decides which hosts tools can reach, by name, over either protocol. It does not accept IPv6 addresses. Make sure your network filters the allowed hosts over IPv6 the way you intend.

***

### Gateway

#### `inferenceGatewayBaseUrl`

string

Consent required (A value that a bootstrap server delivers applies only after the user approves it, unless machine-scoped device management set that server's address. The trustBootstrapDelivery key overrides that default. A value set in an MDM profile, the local configuration file or the Enterprise Admin Console needs no approval.)

Origin-pinned (A URL that a bootstrap server delivers must share the origin of bootstrapUrl, or Claude Desktop drops it. The limit is lifted when bootstrapOidc is set, and it does not apply to a value set in an MDM profile, the local configuration file or the Enterprise Admin Console.)

Since 1.2581.0

**Gateway base URL.** Full URL of the inference gateway endpoint.
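
The origin-pinning rule for this key can be sketched as follows, assuming "origin" has its usual web meaning of scheme, host and port. The function names are hypothetical and the URLs are placeholders.

```python
from urllib.parse import urlsplit

DEFAULT_PORTS = {"http": 80, "https": 443}


def origin(url: str) -> tuple:
    """Assumption: an origin is the (scheme, host, port) triple."""
    parts = urlsplit(url)
    port = parts.port or DEFAULT_PORTS.get(parts.scheme)
    return (parts.scheme, parts.hostname, port)


def keeps_delivered_url(url: str, bootstrap_url: str, bootstrap_oidc_set: bool = False) -> bool:
    """Hypothetical model of whether a bootstrap-delivered URL survives pinning."""
    # Setting bootstrapOidc lifts the limit; otherwise the origins must match.
    return bootstrap_oidc_set or origin(url) == origin(bootstrap_url)


# Placeholder URLs.
bootstrap = "https://llm.example.com/bootstrap"
print(keeps_delivered_url("https://llm.example.com/gateway", bootstrap))  # True
print(keeps_delivered_url("https://gateway.example.com", bootstrap))  # False
```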

***

#### `inferenceGatewayApiKey`

string

Since 1.2581.0

**Gateway API key.** API key for the configured inference gateway.

[Admin Console](#the-works-with-column): Not available.

***

#### `inferenceGatewayAuthScheme`

enum

Default: `bearer`

Since 1.3036.0

**Gateway auth scheme.** How the gateway credential is sent on the wire (`Authorization: Bearer` or the `x-api-key` header).

One of: `bearer` (default), `x-api-key`

> [!WARNING]
>
> **Deprecated**
>
> * `inferenceGatewayAuthScheme: "sso"` is deprecated; use `inferenceCredentialKind: "interactive"` instead. The original value will keep working, and no end date has been set.
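
A minimal sketch of the header your gateway should expect for each current value. `auth_header` is a hypothetical helper and the credential is a placeholder.

```python
def auth_header(credential: str, scheme: str = "bearer") -> dict:
    """Hypothetical mapping from inferenceGatewayAuthScheme to a request header."""
    if scheme == "bearer":  # the default
        return {"Authorization": f"Bearer {credential}"}
    if scheme == "x-api-key":
        return {"x-api-key": credential}
    raise ValueError(f"unsupported scheme: {scheme}")


# "example-key" is a placeholder credential.
print(auth_header("example-key"))  # {'Authorization': 'Bearer example-key'}
print(auth_header("example-key", "x-api-key"))  # {'x-api-key': 'example-key'}
```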

***

#### `inferenceGatewayOidcAuthFlow`

enum

Since 1.25927.0

**Gateway sign-in flow.** How the IdP sign-in runs: system browser (default) or the OS Microsoft Entra broker.

One of: `browser`, `broker`

> [!WARNING]
>
> **Deprecated**
>
> * Use `inferenceIdpAuthFlow` together with `inferenceIdpOidc` once every desktop in the fleet is on a release that reads them. The original key will keep working, and no end date has been set.

> [accordion] More detail
>
> * **`browser`:** register the redirect URI `http://127.0.0.1:<port>/callback` with your identity provider (for Entra, `http://127.0.0.1/callback`).
> * **`broker`:** uses Web Account Manager on Windows or Company Portal on macOS, and does not work on Linux. It can satisfy Conditional Access device and token-protection policies.
>
> `broker` needs Microsoft Entra ID, with the `issuer` in `inferenceGatewayOidc` set to `https://login.microsoftonline.com/{tenant-id}/v2.0`. Add the redirect URIs from [Register the Entra ID application](https://claude.com/docs/third-party/claude-desktop/entra-broker#register-the-entra-id-application).

***

#### `inferenceGatewayOidc`

object

Consent required (A value that a bootstrap server delivers applies only after the user approves it, unless machine-scoped device management set that server's address. The trustBootstrapDelivery key overrides that default. A value set in an MDM profile, the local configuration file or the Enterprise Admin Console needs no approval.)

Since 1.6889.0

**Gateway SSO IdP (OIDC).** External IdP for gateway sign-in. The user’s token from this issuer is sent to the gateway as the Bearer credential.

> [!WARNING]
>
> **Deprecated**
>
> * Use `inferenceIdpOidc` with `inferenceCredentialKind: "external-idp"` once every desktop in the fleet is on a release that reads them. The original key will keep working, and no end date has been set.

[Guide for this setting](/docs/third-party/claude-desktop/gateway#single-sign-on-with-your-identity-provider)

> [accordion] More detail
>
> Used with `inferenceCredentialKind` set to `interactive`. Leave it unset for a gateway that runs its own sign-in and serves `<baseUrl>/.well-known/oauth-authorization-server`.
>
> Your gateway must check the token's audience (`aud`). Otherwise it accepts any token from your tenant.
>
> Register the redirect URI given under `inferenceGatewayOidcAuthFlow`.

> [accordion] Child attributes (12)
>
> **clientId** `string` *required*
>
> OAuth client ID of the desktop app registration at your identity provider (public client, PKCE).
>
> **issuer** `string`
>
> HTTPS issuer with OIDC discovery. Set this, or set the authorization and token URLs instead.
>
> > [accordion] More detail
> >
> > Enter your identity provider's discovery URL without `/.well-known/openid-configuration`. End it with a slash if the `issuer` value in the discovery document ends with a slash.
>
> **authorizationUrl** `string`
>
> HTTPS authorization endpoint. Used with the token URL when no issuer is set.
>
> **tokenUrl** `string`
>
> HTTPS token endpoint. Used with the authorization URL when no issuer is set.
>
> **bearerTokenType** `enum` (default: id_token)
>
> Which token to send as the bearer. Use `access_token` for a gateway, proxy, or server that validates tokens as an OAuth resource server.
>
> One of: `id_token` (default), `access_token`
>
> > [accordion] More detail
> >
> > An ID token's audience (`aud`) is `clientId`. An access token's audience must be your gateway, proxy, or server.
> >
> > With Entra ID, the scopes decide the audience, so add the API scope of your gateway, proxy, or server to `scopes`, such as `api://<server-app-id>/.default`.
>
> **scopes** `string`
>
> Space-separated scopes. In access-token mode, add the API scope of your gateway, proxy, or server. The app also adds `offline_access` unless `appendOfflineAccess` is turned off.
>
> > [accordion] More detail
> >
> > When unset, the browser sign-in requests `openid profile email offline_access`.
> >
> > In ID-token mode, `offline_access` is not added to scopes that you set. Include it yourself, or users sign in again each time the token expires.
>
> **appendOfflineAccess** `boolean` (default: true)
>
> In access-token mode, add `offline_access` to `scopes` so the identity provider returns a refresh token for silent refresh.
>
> > [accordion] More detail
> >
> > Turn off only if your authorization server rejects `offline_access` as an unknown scope. Then add the server’s own refresh-token scope to `scopes`.
>
> **resource** `string`
>
> Access-token audience of the gateway or proxy: an HTTPS URL or an AD FS relying-party identifier. Leave unset for Entra ID.
>
> > [accordion] More detail
> >
> > Use it only with `bearerTokenType` set to `access_token`, and only if your identity provider supports RFC 8707. After you change it, users must sign in again.
> >
> > For AD FS, enter one of the relying-party trust's identifiers. A value with no scheme is sent as `https://<value>`, so a plain name or GUID does not match. Add an `https://…` or `urn:…` identifier to the trust and enter that.
>
> **redirectPort** `integer`
>
> Fixed loopback port for the sign-in redirect. Leave unset to use a free port each time.
>
> > [accordion] More detail
> >
> > Leave unset for Entra ID, which accepts any loopback port. Set it for an identity provider that requires an exact port match, such as Okta. Register `http://127.0.0.1:<port>/callback` there, or `http://localhost:<port>/callback` if `redirectHost` is `localhost`.
>
> **redirectHost** `enum`
>
> Use `localhost` only if your IdP’s registered redirect URI specifies it.
>
> One of: `127.0.0.1`, `localhost`
>
> **additionalRedirectReferrerHosts** `string`
>
> Space-separated hostnames also accepted as the referrer of the sign-in callback, besides the authorization URL’s host.
>
> > [accordion] More detail
> >
> > If the app rejects the sign-in callback because of its referrer, the app log names the rejected host. Add that hostname here.
>
> **browserFallback** `boolean`
>
> With the broker sign-in flow, continue in the system browser if the OS broker is missing or reports a fault.
>
> > [accordion] More detail
> >
> > Register the redirect URIs of both flows, and leave `resource` unset. After a fallback, the app stores any refresh token that the identity provider returns. A Conditional Access policy that checks the device can refuse the browser sign-in.
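
The move away from the deprecated gateway keys can be sketched as a rename plus a change of credential kind. This assumes the child attributes carry over unchanged, since both keys list the same twelve. `migrate` is a hypothetical helper and the client ID and issuer are placeholders.

```python
# Deprecated key -> replacement key.
RENAMES = {
    "inferenceGatewayOidc": "inferenceIdpOidc",
    "inferenceGatewayOidcAuthFlow": "inferenceIdpAuthFlow",
}


def migrate(config: dict) -> dict:
    """Hypothetical helper: return a copy of config that uses the newer keys."""
    # A gateway that runs its own sign-in has no OIDC key, so nothing changes.
    if "inferenceGatewayOidc" not in config:
        return dict(config)
    # Assumption: child attributes are copied over as they are.
    migrated = {RENAMES.get(key, key): value for key, value in config.items()}
    migrated["inferenceCredentialKind"] = "external-idp"
    return migrated


old = {
    "inferenceCredentialKind": "interactive",
    "inferenceGatewayOidcAuthFlow": "browser",
    "inferenceGatewayOidc": {
        "clientId": "example-client-id",  # placeholder
        "issuer": "https://idp.example.com",  # placeholder
    },
}
print(migrate(old))
```

Apply a change like this only after every desktop in the fleet reads the newer keys.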

***

#### `inferenceIdpAuthFlow`

enum

Since 2.7032.0

**Identity provider sign-in flow.** How the identity-provider sign-in runs: system browser (default) or the OS Microsoft Entra broker.

One of: `browser`, `broker`

> [accordion] More detail
>
> * **`browser`:** register the redirect URI `http://127.0.0.1:<port>/callback` with your identity provider (for Entra, `http://127.0.0.1/callback`).
> * **`broker`:** uses Web Account Manager on Windows or Company Portal on macOS, and does not work on Linux. It can satisfy Conditional Access device and token-protection policies.
>
> `broker` needs Microsoft Entra ID, with the `issuer` in `inferenceIdpOidc` set to `https://login.microsoftonline.com/{tenant-id}/v2.0`. Add the redirect URIs from [Register the Entra ID application](https://claude.com/docs/third-party/claude-desktop/entra-broker#register-the-entra-id-application).
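
A minimal sketch of a `broker` setup, printed as JSON. The tenant and client IDs are placeholders. Other keys your deployment needs are left out.

```python
import json

TENANT_ID = "00000000-0000-0000-0000-000000000000"  # placeholder
CLIENT_ID = "11111111-1111-1111-1111-111111111111"  # placeholder

config = {
    "inferenceCredentialKind": "external-idp",
    "inferenceIdpAuthFlow": "broker",
    "inferenceIdpOidc": {
        "clientId": CLIENT_ID,
        # broker needs the Entra ID v2.0 issuer for your tenant.
        "issuer": f"https://login.microsoftonline.com/{TENANT_ID}/v2.0",
        # Optional: use the browser if the broker is missing or faults.
        # Register both flows' redirect URIs and leave resource unset.
        "browserFallback": True,
    },
}

print(json.dumps(config, indent=2))
```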

***

#### `inferenceIdpOidc`

object

Consent required (A value that a bootstrap server delivers applies only after the user approves it, unless machine-scoped device management set that server's address. The trustBootstrapDelivery key overrides that default. A value set in an MDM profile, the local configuration file or the Enterprise Admin Console needs no approval.)

Since 2.7032.0

**Identity provider (OIDC).** Your organization’s OpenID Connect identity provider. The user’s token is sent as the Bearer credential to your gateway, proxy, or server.

> [accordion] More detail
>
> Used when `inferenceCredentialKind` is `external-idp`. Register the redirect URI given under `inferenceIdpAuthFlow` with your identity provider.
>
> Your gateway, proxy, or server must check the token's audience (`aud`). Otherwise it accepts any token from your tenant.
>
> On Bedrock, set `inferenceBedrockBaseUrl` to a proxy that checks the token, because Amazon Bedrock itself does not accept it. Also list your models in `inferenceModels`.
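
The audience check on the receiving side might look like this sketch. It assumes a JWT library has already verified the token's signature, issuer and expiry and returned its claims. `audience_ok` is a hypothetical helper and the audience values are placeholders.

```python
def audience_ok(claims: dict, expected: str) -> bool:
    """Hypothetical check. Assumes claims come from an already verified JWT."""
    aud = claims.get("aud", [])
    # A JWT aud claim can be a single string or a list of strings.
    audiences = [aud] if isinstance(aud, str) else aud
    return expected in audiences


# For an ID token, expect clientId. For an access token, expect your server's audience.
CLIENT_ID = "example-client-id"  # placeholder
print(audience_ok({"aud": CLIENT_ID}, CLIENT_ID))  # True
print(audience_ok({"aud": "another-app-in-the-tenant"}, CLIENT_ID))  # False
```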

> [accordion] Child attributes (12)
>
> **clientId** `string` *required*
>
> OAuth client ID of the desktop app registration at your identity provider (public client, PKCE).
>
> **issuer** `string`
>
> HTTPS issuer with OIDC discovery. Set this, or set the authorization and token URLs instead.
>
> > [accordion] More detail
> >
> > Enter your identity provider's discovery URL without `/.well-known/openid-configuration`. End it with a slash if the `issuer` value in the discovery document ends with a slash.
>
> **authorizationUrl** `string`
>
> HTTPS authorization endpoint. Used with the token URL when no issuer is set.
>
> **tokenUrl** `string`
>
> HTTPS token endpoint. Used with the authorization URL when no issuer is set.
>
> **bearerTokenType** `enum` (default: id_token)
>
> Which token to send as the bearer. Use `access_token` for a gateway, proxy, or server that validates tokens as an OAuth resource server.
>
> One of: `id_token` (default), `access_token`
>
> > [accordion] More detail
> >
> > An ID token's audience (`aud`) is `clientId`. An access token's audience must be your gateway, proxy, or server.
> >
> > With Entra ID, the scopes decide the audience, so add the API scope of your gateway, proxy, or server to `scopes`, such as `api://<server-app-id>/.default`.
>
> **scopes** `string`
>
> Space-separated scopes. In access-token mode, add the API scope of your gateway, proxy, or server. The app also adds `offline_access` unless `appendOfflineAccess` is turned off.
>
> > [accordion] More detail
> >
> > When unset, the browser sign-in requests `openid profile email offline_access`.
> >
> > In ID-token mode, `offline_access` is not added to scopes that you set. Include it yourself, or users sign in again each time the token expires.
>
> **appendOfflineAccess** `boolean` (default: true)
>
> In access-token mode, add `offline_access` to `scopes` so the identity provider returns a refresh token for silent refresh.
>
> > [accordion] More detail
> >
> > Turn off only if your authorization server rejects `offline_access` as an unknown scope. Then add the server’s own refresh-token scope to `scopes`.
>
> **resource** `string`
>
> Access-token audience of the gateway or proxy: an HTTPS URL or an AD FS relying-party identifier. Leave unset for Entra ID.
>
> > [accordion] More detail
> >
> > Use it only with `bearerTokenType` set to `access_token`, and only if your identity provider supports RFC 8707. After you change it, users must sign in again.
> >
> > For AD FS, enter one of the relying-party trust's identifiers. A value with no scheme is sent as `https://<value>`, so a plain name or GUID does not match. Add an `https://…` or `urn:…` identifier to the trust and enter that.
>
> **redirectPort** `integer`
>
> Fixed loopback port for the sign-in redirect. Leave unset to use a free port each time.
>
> > [accordion] More detail
> >
> > Leave unset for Entra ID, which accepts any loopback port. Set it for an identity provider that requires an exact port match, such as Okta. Register `http://127.0.0.1:<port>/callback` there, or `http://localhost:<port>/callback` if `redirectHost` is `localhost`.
>
> **redirectHost** `enum`
>
> Use `localhost` only if your IdP’s registered redirect URI specifies it.
>
> One of: `127.0.0.1`, `localhost`
>
> **additionalRedirectReferrerHosts** `string`
>
> Space-separated hostnames also accepted as the referrer of the sign-in callback, besides the authorization URL’s host.
>
> > [accordion] More detail
> >
> > If the app rejects the sign-in callback because of its referrer, the app log names the rejected host. Add that hostname here.
>
> **browserFallback** `boolean`
>
> With the broker sign-in flow, continue in the system browser if the OS broker is missing or reports a fault.
>
> > [accordion] More detail
> >
> > Register the redirect URIs of both flows, and leave `resource` unset. After a fallback, the app stores any refresh token that the identity provider returns. A Conditional Access policy that checks the device can refuse the browser sign-in.
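
The way `scopes`, `bearerTokenType` and `appendOfflineAccess` interact in a browser sign-in can be modeled roughly as follows. This is a sketch of the rules above, not the app's code: `requested_scopes` is a hypothetical helper, and it assumes the default scopes apply as-is whenever `scopes` is unset.

```python
DEFAULT_SCOPES = "openid profile email offline_access"


def requested_scopes(oidc: dict) -> str:
    """Hypothetical model of the scopes a browser sign-in requests."""
    scopes = oidc.get("scopes")
    if not scopes:
        # Assumption: the defaults are used unchanged in either token mode.
        return DEFAULT_SCOPES
    items = scopes.split()
    access_mode = oidc.get("bearerTokenType", "id_token") == "access_token"
    # Only access-token mode appends offline_access, and only if not turned off.
    if access_mode and oidc.get("appendOfflineAccess", True) and "offline_access" not in items:
        items.append("offline_access")
    return " ".join(items)


# ID-token mode: nothing is added, so list offline_access yourself.
print(requested_scopes({"scopes": "openid email"}))  # openid email
# Access-token mode with a placeholder API scope.
print(requested_scopes({"bearerTokenType": "access_token", "scopes": "api://example/.default"}))
# api://example/.default offline_access
```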

***

#### `inferenceStreamIdleTimeoutSec`

integer

Range: 300–1,800

Since 1.44121.1

**Stream idle timeout.** Extra seconds to wait for model output on a streaming response that is sending only keep-alive pings. Gateway provider only. Default 300.

> [accordion] More detail
>
> While pings arrive (SSE `ping` events or `:` comment lines), sessions wait at least about five minutes, then this many seconds more. With no pings, each attempt fails a minute or so after this many seconds of silence. An attempt with no response headers fails after 15 minutes at most. On the Code tab, 16 minutes of silence ends the session, so a value above 900 has no further effect on that tab.
>
> While this key is set, it takes priority over `CLAUDE_STREAM_IDLE_TIMEOUT_MS` in Claude Code's managed settings for sessions the app starts.
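
A rough estimate of the resulting waits, assuming "about five minutes" is 300 seconds and "a minute or so" is 60 seconds. The function names are hypothetical and real timings vary.

```python
PING_BASE_SEC = 300  # assumption: "about five minutes"
SILENCE_GRACE_SEC = 60  # assumption: "a minute or so"
CODE_TAB_LIMIT_SEC = 16 * 60  # 16 minutes of silence ends a Code tab session


def wait_with_pings(timeout_sec: int = 300) -> int:
    """Approximate minimum wait while only keep-alive pings arrive."""
    return PING_BASE_SEC + timeout_sec


def wait_without_pings(timeout_sec: int = 300, code_tab: bool = False) -> int:
    """Approximate seconds of total silence before the wait ends."""
    wait = timeout_sec + SILENCE_GRACE_SEC
    return min(wait, CODE_TAB_LIMIT_SEC) if code_tab else wait


print(wait_with_pings())  # 600
print(wait_without_pings())  # 360
print(wait_without_pings(900, code_tab=True))  # 960
print(wait_without_pings(1800, code_tab=True))  # 960
```

Under these assumptions, 900 seconds plus the grace minute already reaches the 16-minute limit, which matches the 900-second ceiling on the Code tab.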

***

#### `inferenceGatewayAutoModeServerChecks`

boolean

Since 4.16336.0

**Server-side Auto mode checks.** Sends session details so your provider can check risky actions. Deprecated for Auto mode: turning it off will eventually apply only to shell commands outside Auto mode.

[Guide for this setting](/docs/third-party/claude-desktop/gateway#auto-mode-checks)

> [accordion] More detail
>
> While this setting is off, Manual mode shell commands in the Claude tab get no check. A built-in check reviews other risky actions until Anthropic ends it. After that, apps ignore the off value for those actions. This setting is deprecated in favor of **Allow Auto mode**: turn that off to keep session details from your provider in Code.
>
> While this setting is on, Auto mode requests and Manual mode requests in the Claude tab carry an `anthropic-beta` value and `safeguards`, which holds session details such as rules, folder paths and a user name. Once the built-in check ends, other modes can also send them for browser actions wherever Auto mode is allowed.
>
> Your gateway must forward the `anthropic-beta` value and `safeguards` unchanged, and return `safeguard_results` and tool-use IDs unchanged. Without the built-in check, a dropped result can block safe actions. If messages fail, turn off both this setting and **Allow Auto mode**, and have users restart.

***

### Anthropic

#### `inferenceAnthropicApiKey`

string

Since 1.8089.0

**Claude API key.** Key for the Claude API. To sign in with your browser or use a helper script instead, change **Credential kind** (`inferenceCredentialKind`).

[Admin Console](#the-works-with-column): Not available.

***

### Bedrock

#### `inferenceBedrockRegion`

string

Since 1.2581.0

**AWS region.** AWS region for the Bedrock runtime endpoint.

***

#### `inferenceBedrockBaseUrl`

string

Consent required (A value that a bootstrap server delivers applies only after the user approves it, unless machine-scoped device management set that server's address. The trustBootstrapDelivery key overrides that default. A value set in an MDM profile, the local configuration file or the Enterprise Admin Console needs no approval.)

Origin-pinned (A URL that a bootstrap server delivers must share the origin of bootstrapUrl, or Claude Desktop drops it. The limit is lifted when bootstrapOidc is set, and it does not apply to a value set in an MDM profile, the local configuration file or the Enterprise Admin Console.)

Since 1.2581.0

**Bedrock base URL.** For VPC endpoints or gateway proxies. Enter `https://` and the host, plus any path it needs. Amazon’s Bedrock Mantle hosts need `/anthropic`.

***

#### `inferenceBedrockServiceTier`

enum

Since 1.5186.0

**Bedrock service tier.** Sent as the `X-Amzn-Bedrock-Service-Tier` header. Leave unset for on-demand.

One of: `flex`, `priority`

***

#### `inferenceBedrockBearerToken`

string

Since 1.2581.0

**AWS bearer token.** Static bearer token for inference. For providers that support profile or helper-script credentials, prefer those.

[Admin Console](#the-works-with-column): Not available.

***

#### `inferenceBedrockSsoStartUrl`

string

Consent required (A value that a bootstrap server delivers applies only after the user approves it, unless machine-scoped device management set that server's address. The trustBootstrapDelivery key overrides that default. A value set in an MDM profile, the local configuration file or the Enterprise Admin Console needs no approval.)

Since 1.6259.0

**AWS SSO start URL.** Enables in-app AWS sign-in (no AWS CLI needed). Set with the three SSO fields below.

***

#### `inferenceBedrockSsoRegion`

string

Consent required (A value that a bootstrap server delivers applies only after the user approves it, unless machine-scoped device management set that server's address. The trustBootstrapDelivery key overrides that default. A value set in an MDM profile, the local configuration file or the Enterprise Admin Console needs no approval.)

Since 1.6259.0

**AWS SSO region.** IAM Identity Center home region.

***

#### `inferenceBedrockSsoAccountId`

string

Consent required (A value that a bootstrap server delivers applies only after the user approves it, unless machine-scoped device management set that server's address. The trustBootstrapDelivery key overrides that default. A value set in an MDM profile, the local configuration file or the Enterprise Admin Console needs no approval.)

Since 1.6259.0

**AWS SSO account ID.** 12-digit AWS account ID assigned to users in IAM Identity Center.

***

#### `inferenceBedrockSsoRoleName`

string

Consent required (A value that a bootstrap server delivers applies only after the user approves it, unless machine-scoped device management set that server's address. The trustBootstrapDelivery key overrides that default. A value set in an MDM profile, the local configuration file or the Enterprise Admin Console needs no approval.)

Since 1.6259.0

**AWS SSO role name.** IAM Identity Center permission set that lets users run Claude in the account above.

> [accordion] More detail
>
> The permission set needs:
>
> * **Bedrock:** `bedrock:InvokeModel*`
> * **Claude Platform on AWS:** `aws-external-anthropic:CreateInference`, `sts:GetWebIdentityToken` and `sts:TagGetWebIdentityToken`
>
> Code sessions over SSH to a Linux or macOS host sign in with an AWS profile on that host that uses this account and role. Each user sets one up there with `aws configure sso --use-device-code`, which needs no browser on the host.
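
A minimal sketch of the four SSO keys set together, with an IAM policy that grants the Bedrock permission. The start URL, regions, account ID and role name are placeholders, and `"Resource": "*"` is an assumption you would likely narrow to specific models.

```python
import json

# All values are placeholders.
config = {
    "inferenceBedrockRegion": "us-west-2",  # Bedrock runtime region
    "inferenceBedrockSsoStartUrl": "https://example.awsapps.com/start",
    "inferenceBedrockSsoRegion": "us-east-1",  # IAM Identity Center home region
    "inferenceBedrockSsoAccountId": "123456789012",  # a 12-digit string
    "inferenceBedrockSsoRoleName": "ExampleClaudeInference",  # permission set name
}

# Policy to attach to the permission set for Bedrock.
policy = {
    "Version": "2012-10-17",
    "Statement": [
        {
            "Effect": "Allow",
            "Action": "bedrock:InvokeModel*",
            "Resource": "*",  # assumption: narrow this for production
        }
    ],
}

print(json.dumps(config, indent=2))
print(json.dumps(policy, indent=2))
```

Keeping the account ID as a string preserves any leading zeros.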

***

#### `inferenceBedrockProfile`

string

Consent required (A value that a bootstrap server delivers applies only after the user approves it, unless machine-scoped device management set that server's address. The trustBootstrapDelivery key overrides that default. A value set in an MDM profile, the local configuration file or the Enterprise Admin Console needs no approval.)

Since 1.2581.0

**AWS profile name.** AWS named profile to use for inference credentials.

> [accordion] More detail
>
> Code sessions over SSH to a Linux or macOS host sign in with that host's profile of this name.
>
> * **Set up:** each user needs the profile on each host.
> * **Permissions:** give it inference access only. Claude's `aws` commands there use it too.
> * **Launcher:** with `claudeCodeProcessWrapperEnabled` on, the host's launcher takes precedence.
> * **Unset, or files outside the home:** see `inferenceBedrockAwsDir`.

***

#### `inferenceBedrockAwsDir`

string

Consent required (A value that a bootstrap server delivers applies only after the user approves it, unless machine-scoped device management set that server's address. The trustBootstrapDelivery key overrides that default. A value set in an MDM profile, the local configuration file or the Enterprise Admin Console needs no approval.)

Since 1.2581.0

**AWS config directory.** Folder with the AWS config and credentials files. Defaults to `~/.aws` when no bearer token is set.

[Guide for this setting](/docs/third-party/claude-desktop/ssh-remote-sessions#amazon-bedrock-with-a-named-profile)

> [accordion] More detail
>
> Code sessions over SSH read the AWS files from the same folder under the user's home folder on the host. If the folder is not inside the home folder on this computer, those sessions need a launcher. With `inferenceBedrockProfile` unset, the `default` profile is used, but never from `~/.aws`; that case needs a launcher too. Use regular files, not links, in a folder of their own. Keep any `credential_process` program in a location where the user cannot write.
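
The folder mapping for SSH sessions can be sketched as follows, assuming POSIX-style paths on both machines. `remote_aws_dir` is a hypothetical helper and the user and folder names are placeholders.

```python
from pathlib import PurePosixPath
from typing import Optional


def remote_aws_dir(local_dir: str, local_home: str, host_home: str,
                   profile: Optional[str] = None) -> Optional[str]:
    """Hypothetical model: the folder read on the host, or None if a launcher is needed."""
    # Assumption: POSIX-style absolute paths on both machines.
    try:
        relative = PurePosixPath(local_dir).relative_to(local_home)
    except ValueError:
        return None  # outside the local home folder
    if profile is None and relative == PurePosixPath(".aws"):
        return None  # the default profile is never read from ~/.aws
    return str(PurePosixPath(host_home) / relative)


# Placeholder paths.
print(remote_aws_dir("/Users/sam/.aws-claude", "/Users/sam", "/home/sam"))  # /home/sam/.aws-claude
print(remote_aws_dir("/Users/sam/.aws", "/Users/sam", "/home/sam"))  # None
```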

***

#### `inferenceBedrockAwsCliPath`

string

Consent required (A value that a bootstrap server delivers applies only after the user approves it, unless machine-scoped device management set that server's address. The trustBootstrapDelivery key overrides that default. A value set in an MDM profile, the local configuration file or the Enterprise Admin Console needs no approval.)

Since 1.13576.0

**AWS CLI path.** Absolute path to the `aws` executable. Leave unset to find it on `PATH`.

***

### Claude Platform on AWS

#### `inferenceAnthropicAwsRegion`

string

Since 19.9903.0

**Workspace region.** AWS region that the workspace belongs to.

***

#### `inferenceAnthropicAwsWorkspaceId`

string

Consent required (A value that a bootstrap server delivers applies only after the user approves it, unless machine-scoped device management set that server's address. The trustBootstrapDelivery key overrides that default. A value set in an MDM profile, the local configuration file or the Enterprise Admin Console needs no approval.)

Since 19.9903.0

**Workspace ID.** Workspace that usage is billed to. Find its ID in the AWS Console, under Claude Platform on AWS > Workspaces.

***

#### `inferenceAnthropicAwsApiKey`

string

Since 19.9903.0

**AWS API key.** Key generated in the AWS Console, under Claude Platform on AWS. Claude Console keys do not work here.

[Admin Console](#the-works-with-column): Not available.

***

### Vertex

#### `inferenceVertexProjectId`

string

Consent required (A value that a bootstrap server delivers applies only after the user approves it, unless machine-scoped device management set that server's address. The trustBootstrapDelivery key overrides that default. A value set in an MDM profile, the local configuration file or the Enterprise Admin Console needs no approval.)

Since 1.2581.0

**GCP project ID.** Google Cloud project ID for Vertex AI inference.

***

#### `inferenceVertexRegion`

string

Since 1.2581.0

**GCP region.** GCP region where your Vertex AI Claude models are deployed.

***

#### `inferenceVertexBaseUrl`

string

Consent required (A value that a bootstrap server delivers applies only after the user approves it, unless machine-scoped device management set that server's address. The trustBootstrapDelivery key overrides that default. A value set in an MDM profile, the local configuration file or the Enterprise Admin Console needs no approval.)

Origin-pinned (A URL that a bootstrap server delivers must share the origin of bootstrapUrl, or Claude Desktop drops it. The limit is lifted when bootstrapOidc is set, and it does not apply to a value set in an MDM profile, the local configuration file or the Enterprise Admin Console.)

Since 1.2581.0

**Vertex AI base URL.** Private Service Connect endpoint, if you use one.

***

#### `inferenceVertexOAuthClientId`

string

Consent required (A value that a bootstrap server delivers applies only after the user approves it, unless machine-scoped device management set that server's address. The trustBootstrapDelivery key overrides that default. A value set in an MDM profile, the local configuration file or the Enterprise Admin Console needs no approval.)

Since 1.2581.0

**Google OAuth client ID.** Desktop-app OAuth client ID. Enables Sign in with Google instead of a credentials file.

> [accordion] More detail
>
> With Claude Models on Google Cloud and its default scopes, Code sessions over SSH use this sign-in. On Vertex AI, or with wider scopes, the sign-in token stays on this computer, so each user runs `gcloud auth application-default login --no-launch-browser` on each Linux or macOS host.

***

#### `inferenceVertexOAuthClientSecret`

string

Since 1.2581.0

**Google OAuth client secret.** Secret for the Desktop-app OAuth client above. Google does not treat such secrets as confidential, so the Admin Console can set it.

***

#### `inferenceVertexOAuthScopes`

string

Since 1.2581.0

**Google OAuth scopes.** Override the Google OAuth scopes (space-separated). The default uses `claude.api`, or `cloud-platform` on Vertex AI.

***

#### `inferenceVertexOAuthLoginHint`

string

Since 1.12603.0

**Google OAuth login hint.** Pre-fill Google's account chooser and forward to your federated IdP. `{username}` expands to the OS login name.
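
One value can serve a whole fleet when account names match OS login names. A minimal sketch of the expansion, assuming plain text substitution; `expand_hint` is a hypothetical helper and the domain and login name are placeholders.

```python
def expand_hint(hint: str, os_login: str) -> str:
    """Hypothetical model. Assumes plain substitution of the OS login name."""
    return hint.replace("{username}", os_login)


# example.com and sam are placeholders.
config = {"inferenceVertexOAuthLoginHint": "{username}@example.com"}
print(expand_hint(config["inferenceVertexOAuthLoginHint"], "sam"))  # sam@example.com
```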

***

#### `inferenceVertexWorkforceAudience`

string

Consent required (A value that a bootstrap server delivers applies only after the user approves it, unless machine-scoped device management set that server's address. The trustBootstrapDelivery key overrides that default. A value set in an MDM profile, the local configuration file or the Enterprise Admin Console needs no approval.)

Since 1.10628.0

**Workforce Identity audience.** Workforce-pool provider audience. When set, sign-in uses your own IdP plus a GCP STS exchange instead of a Google identity.

***

#### `inferenceVertexWorkforceUserProject`

string

Consent required (A value that a bootstrap server delivers applies only after the user approves it, unless machine-scoped device management set that server's address. The trustBootstrapDelivery key overrides that default. A value set in an MDM profile, the local configuration file or the Enterprise Admin Console needs no approval.)

Since 1.10628.0

**Workforce Identity billing project.** GCP project for STS billing and quota. Defaults to the Vertex project ID above.

***

#### `inferenceVertexWorkforceAuthFlow`

enum

Since 1.25927.0

**Workforce Identity sign-in flow.** How the IdP sign-in runs: system browser (default) or the OS Microsoft Entra broker.

One of: `browser`, `broker`

> [accordion] More detail
>
> * **`browser`:** register the redirect URI `http://127.0.0.1:<port>/callback` with your identity provider (for Entra, `http://127.0.0.1/callback`).
> * **`broker`:** uses Web Account Manager on Windows or Company Portal on macOS, and does not work on Linux. It can satisfy Conditional Access device and token-protection policies.
>
> `broker` needs Microsoft Entra ID, with the `issuer` in `inferenceVertexWorkforceOidc` set to `https://login.microsoftonline.com/{tenant-id}/v2.0`. Add the redirect URIs from [Register the Entra ID application](https://claude.com/docs/third-party/claude-desktop/entra-broker#register-the-entra-id-application).

***

#### `inferenceVertexWorkforceOidc`

object

Consent required (A value that a bootstrap server delivers applies only after the user approves it, unless machine-scoped device management set that server's address. The trustBootstrapDelivery key overrides that default. A value set in an MDM profile, the local configuration file or the Enterprise Admin Console needs no approval.)

Since 1.10628.0

**Workforce Identity IdP (OIDC).** Your organization’s OpenID Connect identity provider. Users sign in there, and the app exchanges their ID token at GCP STS.

> [accordion] Child attributes (9)
>
> **clientId** `string` *required*
>
> OAuth client ID of the desktop app registration at your identity provider (public client, PKCE).
>
> **issuer** `string`
>
> HTTPS issuer with OIDC discovery. Set this, or set the authorization and token URLs instead.
>
> > [accordion] More detail
> >
> > Enter your identity provider's discovery URL without `/.well-known/openid-configuration`. End it with a slash if the `issuer` value in the discovery document ends with a slash.
>
> **authorizationUrl** `string`
>
> HTTPS authorization endpoint. Used with the token URL when no issuer is set.
>
> **tokenUrl** `string`
>
> HTTPS token endpoint. Used with the authorization URL when no issuer is set.
>
> **scopes** `string`
>
> Space-separated scopes. Defaults to `openid profile email offline_access`.
>
> **redirectPort** `integer`
>
> Fixed loopback port for the sign-in redirect. Leave unset to use a free port each time.
>
> > [accordion] More detail
> >
> > Leave unset for Entra ID, which accepts any loopback port. Set it for an identity provider that requires an exact port match, such as Okta. Register `http://127.0.0.1:<port>/callback` there, or `http://localhost:<port>/callback` if `redirectHost` is `localhost`.
>
> **redirectHost** `enum`
>
> Use `localhost` only if your IdP’s registered redirect URI specifies it.
>
> One of: `127.0.0.1`, `localhost`
>
> **omitOfflineAccess** `boolean`
>
> Turn on only if your identity provider rejects `offline_access` on this client. Users then sign in again each time the token expires.
>
> **additionalRedirectReferrerHosts** `string`
>
> Space-separated hostnames also accepted as the referrer of the sign-in callback, besides the authorization URL’s host.
>
> > [accordion] More detail
> >
> > If the app rejects the sign-in callback because of its referrer, the app log names the rejected host. Add that hostname here.
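
A minimal sketch of this key's value for an identity provider that requires an exact port match. The client ID, issuer host, and port are hypothetical placeholders.

```json theme={null}
{
  "clientId": "hypothetical-desktop-client-id",
  "issuer": "https://idp.example.com/oauth2/default",
  "scopes": "openid profile email offline_access",
  "redirectPort": 53682
}
```

With `redirectHost` left unset, the redirect URI to register would be `http://127.0.0.1:53682/callback`.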

***

#### `inferenceVertexCredentialsFile`

string

Consent required (A value that a bootstrap server delivers applies only after the user approves it, unless machine-scoped device management set that server's address. The trustBootstrapDelivery key overrides that default. A value set in an MDM profile, the local configuration file or the Enterprise Admin Console needs no approval.)

Since 1.2581.0

**GCP credentials file path.** Full path to a service-account JSON file. Unset: Application Default Credentials.

> [accordion] More detail
>
> Code sessions over SSH to a Linux or macOS host use the file at the same path relative to the user's home folder on that host. If the file is not inside the home folder on this computer, those sessions need a launcher. When this key is unset, they use the file that `gcloud auth application-default login` leaves on the host.

***

### Claude Models on Google Cloud (Anthropic managed)

#### `inferenceAnthropicGoogleCloudProjectId`

string

Consent required (A value that a bootstrap server delivers applies only after the user approves it, unless machine-scoped device management set that server's address. The trustBootstrapDelivery key overrides that default. A value set in an MDM profile, the local configuration file or the Enterprise Admin Console needs no approval.)

Since 19.9903.0

**Google Cloud project ID.** Google Cloud project that is subscribed to the service.

***

#### `inferenceAnthropicGoogleCloudWorkspaceId`

string

Consent required (A value that a bootstrap server delivers applies only after the user approves it, unless machine-scoped device management set that server's address. The trustBootstrapDelivery key overrides that default. A value set in an MDM profile, the local configuration file or the Enterprise Admin Console needs no approval.)

Since 19.9903.0

**Claude workspace ID.** Workspace that usage is billed to. Find its ID in the Claude Console, under Settings > Workspaces.

***

### Foundry

#### `inferenceFoundryResource`

string

Consent required (A value that a bootstrap server delivers applies only after the user approves it, unless machine-scoped device management set that server's address. The trustBootstrapDelivery key overrides that default. A value set in an MDM profile, the local configuration file or the Enterprise Admin Console needs no approval.)

Since 1.2581.0

**Azure AI Foundry resource name.** Azure AI Foundry resource name used to construct the endpoint URL.

***

#### `inferenceFoundryBaseUrl`

string

Consent required (A value that a bootstrap server delivers applies only after the user approves it, unless machine-scoped device management set that server's address. The trustBootstrapDelivery key overrides that default. A value set in an MDM profile, the local configuration file or the Enterprise Admin Console needs no approval.)

Origin-pinned (A URL that a bootstrap server delivers must share the origin of bootstrapUrl, or Claude Desktop drops it. The limit is lifted when bootstrapOidc is set, and it does not apply to a value set in an MDM profile, the local configuration file or the Enterprise Admin Console.)

Since 2.110.0

**Azure AI Foundry base URL.** Full base URL for a gateway or proxy in front of Foundry, path included (replaces `https://RESOURCE.services.ai.azure.com/anthropic`).

> [accordion] More detail
>
> Point it only at a gateway or proxy that you run. Requests carry the credential that the app would send to Foundry: the user's Entra ID token, the API key or the helper script's output.
>
> Use the value that you would give Claude Code as `ANTHROPIC_FOUNDRY_BASE_URL`. `inferenceFoundryResource` is still required and should name the resource behind the gateway.
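
A minimal sketch of routing Foundry traffic through your own gateway, assuming the keys sit at the top level of a JSON configuration. The resource name and gateway URL are hypothetical.

```json theme={null}
{
  "inferenceFoundryResource": "hypothetical-foundry-resource",
  "inferenceFoundryBaseUrl": "https://gateway.example.com/anthropic"
}
```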

***

#### `inferenceFoundryApiKey`

string

Since 1.2581.0

**Azure AI Foundry API key.** API key for Azure AI Foundry inference.

[Admin Console](#the-works-with-column): Not available.

***

#### `inferenceFoundryTenantId`

string

Consent required (A value that a bootstrap server delivers applies only after the user approves it, unless machine-scoped device management set that server's address. The trustBootstrapDelivery key overrides that default. A value set in an MDM profile, the local configuration file or the Enterprise Admin Console needs no approval.)

Since 1.9255.0

**Entra ID tenant ID.** Directory (tenant) ID of the Entra ID app registration that has the Cognitive Services scope.

***

#### `inferenceFoundryClientId`

string

Consent required (A value that a bootstrap server delivers applies only after the user approves it, unless machine-scoped device management set that server's address. The trustBootstrapDelivery key overrides that default. A value set in an MDM profile, the local configuration file or the Enterprise Admin Console needs no approval.)

Since 1.9255.0

**Entra ID client ID.** Application (client) ID of the Entra ID app registration. Device-code sign-in requires the app to allow public client flows.

***

#### `inferenceFoundryAuthFlow`

enum

Since 1.19367.0

**Entra ID sign-in flow.** How Entra sign-in runs: device code (default), system browser, or the OS identity broker.

One of: `device-code`, `browser`, `broker`

> [accordion] More detail
>
> * **`device-code`:** shows a code to enter at microsoft.com/devicelogin. The app registration must have **Allow public client flows** enabled.
> * **`browser`:** register `http://127.0.0.1/callback` under **Mobile and desktop applications**. It works with **Allow public client flows** disabled. Conditional Access policies that block device-code sign-in do not affect it.
> * **`broker`:** uses Web Account Manager on Windows or Company Portal on macOS, and does not work on Linux. It can satisfy Conditional Access device and token-protection policies. Add the redirect URIs from [Register the Entra ID application](https://claude.com/docs/third-party/claude-desktop/entra-broker#register-the-entra-id-application).
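
A sketch of Entra ID sign-in through the system browser, which can suit a tenant whose Conditional Access policies block device-code sign-in. It assumes top-level JSON keys. The resource name is hypothetical and both IDs are placeholders.

```json theme={null}
{
  "inferenceFoundryResource": "hypothetical-foundry-resource",
  "inferenceFoundryTenantId": "00000000-0000-0000-0000-000000000000",
  "inferenceFoundryClientId": "11111111-1111-1111-1111-111111111111",
  "inferenceFoundryAuthFlow": "browser"
}
```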

***

### Authentication

#### `enforceConsoleSignInOrgList`

boolean

MDM only (You can set the key only in an MDM profile or the local configuration file. Claude Desktop ignores it in a bootstrap server's response. Where a key's description says MDM profile only, you cannot set the key in the local configuration file either.)

Since 5.11492.0

**Enforce Required organization for Claude Console sign-in.** Only organizations listed in the Required organization setting can sign in with Claude Console. Off or unset: other organizations can still sign in, with a warning.

[Admin Console](#the-works-with-column): Not available.

> [accordion] More detail
>
> MDM profile only. Applies where the profile sets `forceLoginOrgUUID` and uses Claude Console sign-in with the Anthropic (Claude API) provider.
>
> When off or unset, an unlisted organization’s sign-in works, with a configuration warning in `main.log`. When on, chats, tasks, and Code do not start on that sign-in, and the app renews the saved sign-in with Anthropic at each launch. If the renewal fails, no session starts.
>
> Before you turn it on, add your Claude Console organization’s ID to the list. Your Claude organization’s ID does not cover it. People with a key saved by an earlier version must then sign in again.
>
> An unreadable value counts as on, and a `[]` or unreadable list then allows no organization. Update all devices first: an earlier version ignores this key, and on Linux can reject the whole file.
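
A sketch of the two keys together, written as JSON for readability even though this key belongs in an MDM profile. `forceLoginOrgUUID` takes a JSON array of IDs, and the IDs shown are placeholders for your Claude organization’s ID and your Claude Console organization’s ID.

```json theme={null}
{
  "forceLoginOrgUUID": [
    "00000000-0000-0000-0000-000000000000",
    "11111111-1111-1111-1111-111111111111"
  ],
  "enforceConsoleSignInOrgList": true
}
```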

***

### Models

#### `modelDiscoveryEnabled`

boolean

Since 1.8089.0

**Model discovery.** Auto-populate the model picker from the provider at launch.

> [accordion] More detail
>
> Turn this off if your network cannot reach your inference provider's model-list endpoint.
>
> * **Off:** `inferenceModels` is required and must use full model IDs. Tier aliases such as `sonnet` need discovery.
> * **Unset:** on. With a gateway or the Claude API (including on AWS or Google Cloud), the app skips discovery when `inferenceModels` is set without tier aliases.
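
A minimal sketch for a network that cannot reach the model-list endpoint, assuming top-level JSON keys and a provider that accepts these model IDs as written.

```json theme={null}
{
  "modelDiscoveryEnabled": false,
  "inferenceModels": ["claude-sonnet-5", "claude-opus-4-8"]
}
```

An entry of `"sonnet"` would not work here, because tier aliases need discovery.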

***

#### `modelPrefer1mContext`

boolean

Since 1.28929.0

**Use 1M wherever it’s available.** Every model that offers 1M context shows only its 1M option in the model picker.

> [accordion] More detail
>
> A listed model offers 1M when its `inferenceModels` entry sets `supports1m`. Without a list, a model offers 1M when your gateway's model list marks it.

***

#### `inferenceModels`

object\[]

Since 1.2581.0

**Model list.** Models to show in the picker. They replace any that the app discovers. The first entry is the default.

> [accordion] More detail
>
> Each entry is a model ID or an object:
>
> ```json theme={null}
> [
>   {"name": "claude-sonnet-5",
>    "supports1m": true},
>   "claude-opus-4-8"
> ]
> ```
>
> Use your provider's exact model ID:
>
> * **Vertex:** the publisher ID (`claude-sonnet-5`).
> * **Bedrock:** the inference-profile ID (`us.anthropic.claude-sonnet-5`).
> * **Foundry:** the deployment name.
> * **Gateway:** the ID its `/v1/models` endpoint returns.
>
> Until its built-in check ends, Auto mode on a gateway needs `claude-sonnet-5` here, or an Opus or older Sonnet entry tagged with `anthropicFamilyTier`.

> [accordion] Child attributes (9)
>
> **name** `string` *required*
>
> The provider’s exact ID, such as `us.anthropic.claude-sonnet-5` on Bedrock, `claude-sonnet-5` on Vertex AI, or your deployment name on Foundry.
>
> **labelOverride** `string`
>
> Shown in the model picker. Leave blank to auto-format from the ID.
>
> **supports1m** `boolean`
>
> Adds a 1M-context variant of this model to the picker. Set only if the deployment accepts 1M-token context for it.
>
> **prefer1m** `boolean`
>
> Shows one option for this model and requests 1M from your provider. Does nothing unless the entry offers 1M.
>
> **supportsFastMode** `boolean`
>
> Significantly faster output at the same model quality in Code, billed at a higher rate. Set only if your provider offers it for this model.
>
> > [accordion] More detail
> >
> > Users get fast mode only with the Claude API, Vertex AI, or a gateway. A model ID that ends in a date, or that cannot be matched to a Claude model that has fast mode, does not get it.
> >
> > If several entries name the same Claude model, set it on all of them. Otherwise none of them gets fast mode. On Vertex AI, it works for Claude Fable 5.2, with `inferenceVertexRegion` set to `global`, `us`, or `eu`.
>
> **anthropicFamilyTier** `enum`
>
> The Claude tier this model stands in for. A tier alias such as `opus` then uses this model.
>
> One of: `sonnet`, `opus`, `haiku`, `fable`, `mythos`
>
> **isFamilyDefault** `boolean`
>
> When several models share a tier alias, marks this one as the model the alias resolves to. Otherwise it resolves to the first one listed.
>
> **behavesAs** `string`
>
> The Claude model behind an ID that the app cannot identify, such as a gateway alias. The ID gets that model’s effort levels and limits.
>
> > [accordion] More detail
> >
> > Enter a Claude model ID such as `claude-sonnet-5`. Region prefixes, dates and upper case are fine. A family name without `claude-`, such as `sonnet-5`, is ignored. The model picker also ignores a model that Claude Desktop does not know.
> >
> > If `name` contains a Claude model name with its version, as in `acme-claude-sonnet-4`, Claude Code uses that model and ignores this value. Enter that same model here. If that ID serves a different model, rename it so that it contains no version.
>
> **maxEffort** `enum`
>
> Highest effort level offered for this model. Claude Desktop hides higher levels and never requests them. An unrecognized value means low.
>
> One of: `low`, `medium`, `high`, `xhigh`, `max`
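
A sketch of how the child attributes might combine for a gateway. The alias `hypothetical-team-default` and its label are made up, and the example assumes that alias serves Claude Sonnet 5 and that the second entry accepts 1M-token context.

```json theme={null}
[
  {
    "name": "hypothetical-team-default",
    "labelOverride": "Team default (example)",
    "behavesAs": "claude-sonnet-5",
    "anthropicFamilyTier": "sonnet",
    "isFamilyDefault": true,
    "maxEffort": "high"
  },
  {
    "name": "claude-sonnet-5",
    "anthropicFamilyTier": "sonnet",
    "supports1m": true
  }
]
```

The alias contains no Claude model name with a version, so `behavesAs` should apply, and `isFamilyDefault` makes the `sonnet` alias resolve to it.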

***

#### `deniedModels`

string\[]

Since 20.10192.0

**Disabled models.** Models that are off in Claude Desktop, even if your model list has them. All others stay available, including new ones.

> [accordion] More detail
>
> * `opus`, `sonnet`, `haiku`, or `fable`: that whole family.
> * `claude-opus-5-5`: that version, with any date or provider prefix.
> * `claude-opus-5`: every 5.x version.
> * Any other text: the model or deployment with exactly that name.
>
> A deployment with a name of its own also goes by its `behavesAs`.
>
> Not covered: the Microsoft 365 add-in, Claude Code in a terminal, and sub-agents where an SSH host starts Claude Code through its own launcher.
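
A minimal sketch with three kinds of entry, assuming top-level JSON keys. The last name is a hypothetical deployment.

```json theme={null}
{
  "deniedModels": [
    "haiku",
    "claude-opus-5-5",
    "hypothetical-legacy-deployment"
  ]
}
```

This should turn off the whole Haiku family, that one Opus version under any date or provider prefix, and the deployment with exactly that name.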

***

#### `defaultModelEffort`

enum

Since 2.110.0

**Default model effort.** Effort level the default model (the first listed model) starts at, instead of Anthropic’s recommended level.

One of: `low`, `medium`, `high`, `xhigh`, `max`

> [accordion] More detail
>
> * A user's own effort choice for that model still applies, unless `alwaysStartWithDefaultModel` is on.
> * A level that the model does not offer becomes the nearest lower level, or its lowest if none is lower.
> * In Code, the `CLAUDE_CODE_EFFORT_LEVEL` environment variable or `effortLevel` in Claude Code's settings takes priority.
>
> Without `inferenceModels`, the default model is the first one in the picker.
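
A sketch that starts every new conversation on the first listed model at `medium` effort, assuming top-level JSON keys and a provider that serves these model IDs.

```json theme={null}
{
  "inferenceModels": ["claude-sonnet-5", "claude-opus-4-8"],
  "defaultModelEffort": "medium",
  "alwaysStartWithDefaultModel": true
}
```

Without the last key, a user's own effort choice for `claude-sonnet-5` would still apply.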

***

#### `alwaysStartWithDefaultModel`

boolean

Since 2.110.0

**Always start with the default model.** Each new conversation or task starts on the default model and effort, not the user’s last choice. Users can then change both.

> [accordion] More detail
>
> When off, users keep their last choice until another model becomes the first entry of `inferenceModels`. When users next open Claude, the new first model replaces their picks, and they can pick again. Some picks stay:
>
> * If the new model is in the same family as the previous first entry, such as a newer Claude Sonnet, picks from other families stay.
> * In Code, a folder keeps the model that was last picked there.
> * A pick can also stay if the two names differ in more than the model, such as in an `eu.` prefix.

***

#### `inferenceModelPricingEnabled`

boolean

Since 1.37937.0

**Show estimated cost.** Show an estimated cost on the Usage page, at Anthropic list price unless you set a multiplier or per-model rates.

> [accordion] More detail
>
> The estimate is in USD. `inferenceModelPricingMultiplier` and `inferenceModelPricing` adjust it, and are ignored while this is off.
>
> Model IDs that cannot be matched to a Claude model, such as an opaque gateway alias, are left out until `inferenceModelPricing` gives them a rate.
>
> A `modelPricing` value in Claude Code's managed settings takes priority over all three keys.

***

#### `inferenceModelPricingMultiplier`

number

Range: 0–1

Since 1.37937.0

**Price multiplier.** Scales every estimated cost (0.85 = 85% of the price); between 0 and 1.

***

#### `inferenceModelPricing`

object\[]

Since 1.37937.0

**Model pricing.** Per-model rates replacing Anthropic list price in the Usage page’s estimate.

> [accordion] Child attributes (5)
>
> **name** `string` *required*
>
> A model ID from `inferenceModels`, or another ID or alias your provider serves. A built-in Claude ID also covers its dated and provider forms.
>
> **inputPerMtok** `number` *required*
>
> USD per million input tokens.
>
> **outputPerMtok** `number` *required*
>
> USD per million output tokens.
>
> **cacheReadPerMtok** `number` *required*
>
> USD per million prompt-cache read tokens.
>
> **cacheWritePerMtok** `number` *required*
>
> USD per million prompt-cache write tokens (5-minute and 1-hour writes alike).
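
A sketch of the three pricing keys together, giving an opaque gateway alias a rate so that it appears in the estimate. The alias and all four rates are hypothetical, not real prices, and top-level JSON keys are assumed.

```json theme={null}
{
  "inferenceModelPricingEnabled": true,
  "inferenceModelPricingMultiplier": 0.85,
  "inferenceModelPricing": [
    {
      "name": "hypothetical-gateway-alias",
      "inputPerMtok": 2.0,
      "outputPerMtok": 10.0,
      "cacheReadPerMtok": 0.2,
      "cacheWritePerMtok": 2.5
    }
  ]
}
```

Assuming the multiplier also scales custom rates, 1 million input tokens and 0.2 million output tokens with no caching would come to (1 × 2.0 + 0.2 × 10.0) × 0.85 = 3.40 USD.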

***

#### `modelCatalogEnabled`

boolean

Since 2.110.0

**Model catalog metadata.** Fetch Anthropic’s model catalog for model picker names, descriptions and effort options. When off, the app uses only its bundled copy.

[Admin Console](#the-works-with-column): Not available.

> [accordion] More detail
>
> On unless set to `false`. The app fetches Anthropic's signed catalog from `downloads.claude.ai`, or from `modelCatalogUrl` if that is set. The catalog never changes which models people can use. On the Claude API (including on AWS or Google Cloud), the catalog names the default model when `inferenceModels` is unset. When this key is off, the bundled copy names it.
>
> When off, the app makes no catalog request. A newer model may then show no effort options until the app is updated.

***

#### `modelCatalogUrl`

string

Since 2.110.0

**Model catalog URL.** Get the model catalog from a mirror inside your network instead of `downloads.claude.ai`.

[Admin Console](#the-works-with-column): Not available.

> [accordion] More detail
>
> Mirror two Anthropic files unchanged: `https://downloads.claude.ai/model-catalog/v1/catalog.json` and its signature file. The app looks for the signature at this URL with `.raw-sig.json` added to the path.
>
> * The app refuses an edited or re-signed copy and keeps its last good one.
> * Use `https://`. The app does not follow redirects.
> * An invalid value turns the catalog fetch off. The app does not fall back to `downloads.claude.ai`.
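
A minimal sketch that points at an internal mirror, assuming top-level JSON keys. The host `mirror.example.com` is hypothetical.

```json theme={null}
{
  "modelCatalogUrl": "https://mirror.example.com/model-catalog/v1/catalog.json"
}
```

With this value, the mirror would need to serve the signature at `https://mirror.example.com/model-catalog/v1/catalog.json.raw-sig.json`, without a redirect.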

***

## Capabilities

### Task surface

#### `coworkTabEnabled`

boolean

Default: true

Since 1.9659.0

**Allow tasks.** Let Claude work on longer tasks like research, analysis, and documents.

> [!WARNING]
>
> **Deprecated**
>
> * `coworkTabEnabled` (accepted until December 17, 2026); use `desktopHome`. If it is still present after that date, releases that follow 4.4212 and its hot fixes will ignore it, and earlier releases will keep reading it. On the releases that ignore it, people who had only Code will get the Claude tab too, unless `desktopHome` is set to `off`. On those releases, a device profile that holds nothing but settings past their deprecation date will have no effect, as if it were not installed.

***

### Code surface

#### `isClaudeCodeForDesktopEnabled`

boolean

Default: true

Since 1.2581.0

**Allow Code.** Enable Code. Claude writes and runs code.

***

#### `disableDesktopLocalSessions`

boolean

Since 2.42304.0

**Disable local Code sessions.** Turn off Code sessions that run on the device, WSL included, so Code offers only remote environments such as SSH.

[Guide for this setting](/docs/third-party/claude-desktop/ssh-remote-sessions)

> [accordion] More detail
>
> Set `sshHostAllowlist` too. While it allows no host, Code has nowhere to start a session. SSH to `localhost` counts as local. Other names for this device are blocked only by leaving them out of `sshHostAllowlist`.
>
> Chats and tasks still run on the device. A running session ends at its next message or later, and cannot be resumed. Claude Code started from a terminal ignores this key. Code routines set to run on the device are held while the key is set.
>
> `false` does not undo a `true` in Claude Code's managed setting of the same name. Where a bootstrap server or the Admin Console delivers configuration, set this key in it. That configuration replaces the MDM profile's value, even if it omits this key.
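
A minimal sketch of a remote-only setup, assuming top-level JSON keys. The domain is hypothetical.

```json theme={null}
{
  "disableDesktopLocalSessions": true,
  "sshHostAllowlist": ["*.dev.example.com"]
}
```

Pick a pattern that does not match the device's own names, since only `localhost` counts as local.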

***

#### `iosSimulatorEnabled`

boolean

Since 19.9903.0

**Allow the iOS Simulator.** Show the iOS Simulator in Code, on macOS 15 or later with Xcode. Claude’s simulator tools build and run apps outside Code’s sandbox.

> [accordion] More detail
>
> `allowedEgressHosts`, `allowedWorkspaceFolders` and `blockReadsOutsideWorkingDirectories` do not limit these tools. Builds run the project's scripts. The simulator uses the Mac's network and can open home folder files.
>
> Builds and launches ask for permission. In Auto mode, which is the default unless `autoModeEnabled` is `false`, a safety check decides instead. Bypass mode never asks, and taps and typing do not ask once allowed. Screenshots and app debugging data go to your model provider.

***

#### `sshHostAllowlist`

string\[]

Since 1.40609.0

**SSH host allowlist.** Turns on SSH sessions for these hosts. Unset: off, unless the device’s Claude Code managed settings list hosts. `*` allows any host.

[Guide for this setting](/docs/third-party/claude-desktop/ssh-remote-sessions)

> [accordion] More detail
>
> The app may forward the session's inference credential to the SSH host, but not an AWS sign-in or a Google credentials file. Setting `otlpEndpoint` adds your collector endpoint and headers to what it forwards.
>
> * **Entries:** a hostname or a wildcard (`*.corp.example.com` also matches `corp.example.com`).
> * **Aliases:** list the `HostName` from `~/.ssh/config`, not the alias. Add jump hosts too.
> * **Removing a host:** ends its sessions and terminals within minutes.
>
> This does not limit network access. A host's own Claude Code managed settings replace the app's rules, unless they set `parentSettingsBehavior` to `"merge"`.

***

#### `sshConfigs`

object\[]

Consent required (A value that a bootstrap server delivers applies only after the user approves it, unless machine-scoped device management set that server's address. The trustBootstrapDelivery key overrides that default. A value set in an MDM profile, the local configuration file or the Enterprise Admin Console needs no approval.)

Since 2.42304.0

**SSH connections.** SSH connections offered to everyone in Code’s environment menu. In Code, users can select them but not edit or remove them.

[Guide for this setting](/docs/third-party/claude-desktop/ssh-remote-sessions)

> [accordion] More detail
>
> Every connection is still checked against `sshHostAllowlist`. While that list allows no host, Code offers none of these.
>
> For a connection from this list, the app does not first ask the user to confirm the host. SSH's own host-key checks still apply, so a first connection to a host missing from the user's `known_hosts` may ask the user or fail. Users can still add connections of their own.
>
> While `disableDesktopLocalSessions` is on, new sessions default to the first SSH connection in the user's list, which can be one of these.

> [accordion] Child attributes (6)
>
> **id** `string` *required*
>
> Identifier of your choice, unique in the list. A user’s entry with the same ID in Claude Code’s user settings replaces yours.
>
> **name** `string` *required*
>
> Shown in Code’s environment menu.
>
> **sshHost** `string` *required*
>
> `host`, `user@host`, or a host alias from the user’s `~/.ssh/config`.
>
> **sshPort** `integer`
>
> A number from 1 to 65535.
>
> **sshIdentityFile** `string`
>
> Path of a private key file on the user’s device.
>
> **startDirectory** `string`
>
> Folder on the host where sessions start. Begins with `/` or `~/`.
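
A sketch of one shared connection together with the allowlist entry it needs, assuming top-level JSON keys. The ID, name, host, and folder are hypothetical.

```json theme={null}
{
  "sshHostAllowlist": ["build.example.com"],
  "sshConfigs": [
    {
      "id": "hypothetical-build-host",
      "name": "Build host (example)",
      "sshHost": "build.example.com",
      "sshPort": 22,
      "startDirectory": "~/projects"
    }
  ]
}
```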

***

#### `sshClientPath`

string

Consent required (A value that a bootstrap server delivers applies only after the user approves it, unless machine-scoped device management set that server's address. The trustBootstrapDelivery key overrides that default. A value set in an MDM profile, the local configuration file or the Enterprise Admin Console needs no approval.)

Since 1.46388.1

**SSH client program.** Absolute path to the OpenSSH ssh program the app runs for SSH sessions. Unset: the first ssh on the user’s PATH.

[Guide for this setting](/docs/third-party/claude-desktop/ssh-remote-sessions)

> [accordion] More detail
>
> The app never runs another `ssh` in its place. If the program is missing, SSH sessions fail, so deliver this key only to devices that have it. Where a bootstrap server or the Admin Console delivers configuration, set this key there too: the MDM profile's value alone has no effect.
>
> It must be OpenSSH 7.6 or newer, and on Windows an `.exe`. Windows normally needs Microsoft OpenSSH 9.4 or newer. Without it, the built-in library connects if `sshTransport` is unset or `auto`. Under `system-openssh`, a Windows path may start with `%LOCALAPPDATA%\`. Device management must set such a path as a plain string. Admin Console organizations cannot use one.
>
> Choose a path that users cannot write to. Anyone who can replace the program can see SSH passwords and get around this key and `sshHostAllowlist`.

***

#### `sshTransport`

enum

Since 1.52386.0

**SSH connection engine.** How Code connects over SSH: with the OpenSSH ssh program on the device, or with the app’s built-in SSH library. Unset: the app’s default.

One of: `auto`, `system-openssh`, `builtin`

[Guide for this setting](/docs/third-party/claude-desktop/ssh-remote-sessions)

> [accordion] More detail
>
> With `system-openssh`, your OpenSSH client's own Kerberos, certificate and `ssh_config` support applies. See `sshClientPath` for which program runs.
>
> * The program must be OpenSSH 7.6 or newer, and on Windows normally Win32-OpenSSH 9.4 or newer.
> * If `sshClientPath` is unset and Windows has no usable client, the app uses its built-in library instead.
>
> Unset or `auto` normally means OpenSSH. On Windows devices, a host already reached with the built-in library stays on it. For one engine on every host, set `system-openssh` or `builtin`.
>
> A bootstrap server or the Admin Console that leaves this key out still overrides device management's value. So set it everywhere you manage settings.
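
A sketch that uses one OpenSSH program for every host, assuming top-level JSON keys. The path is hypothetical and stands for an OpenSSH 7.6 or newer install that users cannot write to.

```json theme={null}
{
  "sshTransport": "system-openssh",
  "sshClientPath": "/opt/example-openssh/bin/ssh"
}
```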

***

#### `sshHostSandboxUnavailable`

enum

Since 6.28899.2

**When the sandbox cannot start on an SSH host.** Choose whether sessions run without the sandbox or don’t run. By default, they run with a warning.

One of: `warn`, `refuse`

[Guide for this setting](/docs/third-party/claude-desktop/ssh-remote-sessions#refuse-sessions-on-a-host-without-a-working-sandbox)

> [accordion] More detail
>
> `refuse` stops new SSH sessions where the sandbox cannot start, and all new SSH sessions on Windows hosts.
>
> In an administrator’s configuration, it applies unless `allowedEgressHosts` holds `*` and `allowedWorkspaceFolders` is unset. Unreadable values count as `refuse`.
>
> It has no effect where a host’s launcher locates Claude Code. Where a host’s managed settings replace yours, it applies only if settings there turn a sandbox on. For both, see the guide: host settings can require one, but also apply outside SSH sessions.
>
> It does not protect against the host’s account, repository settings, hooks, MCP servers, `!` commands, or approved terminal commands.
>
> If a server or the Admin Console delivers configuration, set it there, not in MDM.
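
A minimal sketch in which `refuse` should take effect, because the egress list does not hold `*`.

```json theme={null}
{
  "sshHostSandboxUnavailable": "refuse",
  "allowedEgressHosts": [
    { "host": "$packageManagers", "surfaces": ["claude", "code"] }
  ]
}
```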

***

#### `codeModeWithSandboxEnabled`

boolean

Since 19.39161.0

**Allow Code Mode where the sandbox is required.** Let people turn on Code Mode (experimental) in Code sessions that use the sandbox. Claude’s scripts then run outside the sandbox.

[Admin Console](#the-works-with-column): Not available.

> [accordion] More detail
>
> If a web page or file misleads Claude, a script could act with the user's full access and reach hosts outside `allowedEgressHosts`.
>
> Claude Code's managed settings, on the device or an SSH host, can require a sandbox too. In each file or profile that does, set `allowCodeMode` to `true` under `sandbox`.
>
> Code Mode stays off if you set `allowedWorkspaceFolders`, limit built-in tools, or connect through a gateway, a proxy, or the Claude API.
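
A sketch of the matching fragment for a Claude Code managed-settings file that requires a sandbox, set alongside `"codeModeWithSandboxEnabled": true` in the Claude Desktop configuration. It assumes a JSON file and leaves out the file's other `sandbox` settings.

```json theme={null}
{
  "sandbox": {
    "allowCodeMode": true
  }
}
```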

***

#### `remoteFileDownloads`

enum

Since 5.1231.0

**SSH and WSL file downloads.** Files users can download from an SSH host or WSL in Code. Unset: documents, images, and small text files. With no admin policy, unset allows every type except blocked ones.

One of: `all`, `limited`, `none`

[Guide for this setting](/docs/third-party/claude-desktop/ssh-remote-sessions)

> [accordion] More detail
>
> `all` lets users take files off a host in bulk, even where devices block `ssh`, and the app does not log it. With no admin policy, unset means `all`, so set `limited` in a script-installed file.
>
> `none` is not a security boundary: users can still open files.
>
> In an MDM profile:
>
> * Update all devices first: older versions can lose settings.
> * If MDM sets your connection keys, set it beside them. On Windows and macOS, machine policy hides per-user policy.
> * Alone or beside app-behavior keys, it wins over the console. Otherwise a server or console that omits it wins.
> * Alone, this key marks the device as managed. WSL sessions need a machine-wide `disableWslSessions` of `false`. Shell commands can lose network until the user lists hosts in Setup. `allowedEgressHosts` here would replace the user's configuration.

***

#### `sshHostProgramsPreinstalled`

boolean

MDM only (You can set the key only in an MDM profile or the local configuration file. Claude Desktop ignores it in a bootstrap server's response. Where a key's description says MDM profile only, you cannot set the key in the local configuration file either.)

Since 6.6395.0

**Use preinstalled programs on SSH hosts.** On SSH hosts, run Claude’s helper, and Claude Code unless a launcher locates it, only from a folder that you fill. Device management only.

[Guide for this setting](/docs/third-party/claude-desktop/ssh-remote-sessions#preinstall-the-remote-server-and-claude-code-on-ssh-hosts)

[Admin Console](#the-works-with-column): Not available.

> [accordion] More detail
>
> The app takes its helper, and Claude Code unless a host's launcher locates it, only from root-owned `/usr/libexec/claude-desktop-ssh`, and uploads neither. It refuses macOS, Windows and unprepared hosts. It does not stop code run as the user.
>
> Hold updates until hosts have each release's programs, or devices cannot connect. Setting this key in Windows machine policy hides all user policy. Turning it on or off interrupts work. If no device policy can be read, the app may still upload the programs.

***

### Chat surface

#### `chatTabEnabled`

boolean

Since 1.13576.0

**Allow Chat.** Enable Chat. Quick questions and drafting.

> [!WARNING]
>
> **Deprecated**
>
> * `chatTabEnabled` (accepted until December 17, 2026); use `desktopHome`. If it is still present after that date, releases that follow 4.4212 and its hot fixes will ignore it, and earlier releases will keep reading it. On the releases that ignore it, people who had only Code will get the Claude tab too, unless `desktopHome` is set to `off`. On those releases, a device profile that holds nothing but settings past their deprecation date will have no effect, as if it were not installed.

***

#### `desktopHome`

enum

Since 1.52386.0

**Desktop home.** Unified Claude: chats and tasks in one view. It replaces Allow Chat, Advanced file analysis, and Allow tasks.

One of: `standard`, `off`

> [accordion] More detail
>
> `standard` turns on Unified Claude. `off` turns it off, which leaves only Code, or nothing where Code is off. `isClaudeCodeForDesktopEnabled` still decides Code. Under `standard`, if you use `chatSessionRetentionDays`, set the task retention period as well: it covers new conversations that are tasks.
>
> **Unset:** the app reads `standard`.
>
> A non-empty value that the app does not recognize, such as `Standard`, is read as `off`.
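
A minimal sketch of a Code-only setup that does not rely on the deprecated `chatTabEnabled` and `coworkTabEnabled` keys, assuming top-level JSON keys.

```json theme={null}
{
  "desktopHome": "off",
  "isClaudeCodeForDesktopEnabled": true
}
```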

***

### Workspace

#### `disableWslSessions`

boolean

MDM only (You can set the key only in an MDM profile or the local configuration file. Claude Desktop ignores it in a bootstrap server's response. Where a key's description says MDM profile only, you cannot set the key in the local configuration file either.)

Since 1.19367.0

**Block WSL sessions.** Block Code sessions inside WSL, where Windows endpoint policy does not reach. MDM profile only. Unset: blocked on managed devices.

[Admin Console](#the-works-with-column): Not available.

> [accordion] More detail
>
> MDM profile only. Only a machine-wide `false` (`HKLM`) allows WSL sessions on a device with any managed configuration.
>
> Under `allowedWorkspaceFolders`, a WSL session needs bubblewrap and socat in the distro, and its shell commands can read the Windows drives under `/mnt`. Claude Code's server-managed settings, among others, can remove its sandbox and `blockReadsOutsideWorkingDirectories`: see the Path help of `allowedWorkspaceFolders`.

***

#### `claudeCodeProcessWrapperEnabled`

boolean

Since 2.7032.0

**Use Claude Code’s corporate launcher.** Start Claude Code through the launcher named in Claude Code’s managed settings (`processWrapper`).

[Guide for this setting](/docs/third-party/claude-desktop/code#interaction-with-claude-code%E2%80%99s-own-managed-settings)

> [accordion] More detail
>
> The launcher comes from the device's managed settings, not server-managed settings. SSH to Linux or macOS uses the host's managed-settings files.
>
> * **Credentials:** have the launcher supply a credential, such as `ANTHROPIC_AUTH_TOKEN`, and have it keep `ANTHROPIC_BASE_URL` or set your gateway's. Otherwise replies can fail.
> * **Not used:** for sessions on a Windows device or in WSL, tasks, connection tests, or title generation.
>
> To keep users from changing this key, set it in your MDM profile and on any bootstrap server named there. A profile with more than app-behavior keys also needs `disableDeploymentModeChooser`.

***

#### `allowedEgressHosts`

object\[]

Since 1.2581.0

Before Claude Desktop 19.28495.0, this key's name is `coworkEgressAllowedHosts`. Later versions read both names.

**Allowed egress hosts.** Hosts that chats, tasks, and Code’s sandbox can reach. Empty: none. Unset: usually none. A plugin’s command-line tools can still reach the hosts that the plugin lists.

[Guide for this setting](/docs/third-party/claude-desktop/web-tools#web-fetch)

> [accordion] More detail
>
> Not covered: web search, models, MCP servers, and EDR.
>
> * **Entries:** a host, a wildcard (`*.corp.com`, subdomains only), `$packageManagers` or `*` for all.
> * **Limited:** `{"host": "*", "tools": ["WebFetch"]}` opens public pages to web fetch. If the list has no plain entry, everything else behaves as if the key were unset, unless you add `none.invalid`. Older apps and terminal Claude Code see such a list as empty or unset.
> * **Built-in browser:** limited by an empty list or any plain entry but `*`.
> * **Charts:** listed library sites.
> * **Connectors’ apps:** listed sites.
> * **Code:** any list but `*` locks any shell sandbox on. Leaving the key unset does too, unless only a local file sets up the app and `blockReadsOutsideWorkingDirectories` is off. Claude Code managed settings usually win unless they set `parentSettingsBehavior` to `merge`.

> [accordion] Child attributes (3)
>
> **host** `string` *required*
>
> Host, `*`, or `$packageManagers` for GitHub and common package sites such as npm and PyPI.
>
> > [accordion] More detail
> >
> > A host or a wildcard can end in `:port`, which Code ignores.
> >
> > `$packageManagers` includes `github.com`, so a command that can reach it can also send data there, with any account.
>
> **surfaces** `enum[]`
>
> Where it applies: `claude` or `code`, the two parts of the app. Left out, both.
>
> Any of: `claude`, `code`
>
> **tools** `enum[]`
>
> Set to `WebFetch` to open the host to web fetch alone. Left out, commands can reach it too.
>
> Any of: `WebFetch`
>
> > [accordion] More detail
> >
> > With `*`, web fetch in tasks and chats opens any public web page. It refuses private addresses, but behind a proxy, the proxy can decide.
> >
> > Claude asks before it opens a page that the user did not name, no search found, and no page of the same site linked to. In **Auto**, a safety check judges it, and in **Skip all approvals** nobody is asked. Pages of a host that another entry names open without a question.
> >
> > In Code, web fetch is not limited to this list.
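
A minimal sketch of a list that mixes plain and limited entries, built in Python and printed as JSON. The `.example` hosts are hypothetical. Your MDM tool may encode the list differently.

```python
import json

config = {
    "allowedEgressHosts": [
        # Plain entries are written as strings.
        "$packageManagers",  # GitHub and common package sites such as npm and PyPI
        "*.corp.example",  # hypothetical wildcard: subdomains only
        # Hypothetical host whose entry applies only in the Code part of the app.
        {"host": "api.vendor.example", "surfaces": ["code"]},
        # Public pages for web fetch alone; commands do not get this access.
        {"host": "*", "tools": ["WebFetch"]},
    ]
}

print(json.dumps(config, indent=2))
```

Because this list has plain entries, it does not need `none.invalid`.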

***

#### `allowedWorkspaceFolders`

object\[]

Since 1.2581.0

**Allowed workspace folders.** Folders that Claude can use. Code’s shell commands are only partly limited. Unset: all folders.

> [accordion] More detail
>
> Claude can read and write in each listed folder unless its `mode` is `ro`. An empty list allows none.
>
> * **Paths:** `~` and these expand per user: `%OneDrive%`, `%OneDriveCommercial%`, `%OneDriveConsumer%`, `%APPDATA%`, `%LOCALAPPDATA%`, `%USERNAME%`, `%XDG_DOCUMENTS_DIR%`. Any other variable, or an unset one, adds no folder.
> * **Code shell commands:** this key turns on Claude Code's sandbox on macOS, and on Linux and WSL2 where bubblewrap and socat work. There, most writes outside the list are refused, but most reads are not. Elsewhere, Windows included, only file tools follow the list. Claude Code managed settings usually win unless they set `parentSettingsBehavior` to `merge`.
>
> Do not list a home folder: it holds SSH keys and shell start-up files.

> [accordion] Child attributes (3)
>
> **path** `string` *required*
>
> Absolute folder path. May start with `~` or one of the listed `%VAR%` tokens, expanded per user. Subfolders are included.
>
> > [accordion] More detail
> >
> > Desktop checks this list inside the distro for a WSL session that starts under it. `~` also means the distro user's home. The session needs both bubblewrap and socat there to start.
> >
> > Shell commands can read the Windows drives under `/mnt`. To hide them, apart from listed `/mnt` folders, set `blockReadsOutsideWorkingDirectories`. Users can re-open them.
> >
> > Claude Code's server-managed settings, managed settings in the distro, or a Windows policy with `wslInheritsWindowsSettings` replace Desktop's session settings. A session can then run with no sandbox, with or without bubblewrap and socat. Shell commands can read the drives and write outside the list, with no prompt in Auto or bypass mode. If the source in force sets `parentSettingsBehavior` to `merge`, Desktop's session settings stay, but that source can still undo them.
>
> **isDefaultSelected** `boolean`
>
> Shows as a folder chip on the new-task page and skips the trust prompt. Users can remove it.
>
> **mode** `enum`
>
> With `ro`, Claude can view the folder but not change it. In Code this mostly limits file tools, not shell commands.
>
> One of: `rw`, `ro`
>
> > [accordion] More detail
> >
> > * **Code on the device:** Claude's file tools cannot change the folder. Shell commands can.
> > * **Code over SSH or in WSL:** the same, but shell commands are partly limited where Claude Code's sandbox runs there. Nothing is enforced on Windows hosts.
> >
> > In Code, a device or SSH host with Claude Code managed settings limits only file tools, unless they set `parentSettingsBehavior` to `merge`. Where a folder must not change, use operating system permissions. A read-only folder that holds Claude's own data, such as the home folder, is enforced in tasks only.
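
A minimal sketch of one writable and one read-only folder, with a check for two mistakes that this entry warns about: a variable that does not expand, and a home folder. The folder names and the `problems` helper are hypothetical, and the helper spots a home folder only when it is written as `~`.

```python
import json
import re

# The variables that expand per user. Any other variable adds no folder.
KNOWN_VARS = {
    "OneDrive", "OneDriveCommercial", "OneDriveConsumer",
    "APPDATA", "LOCALAPPDATA", "USERNAME", "XDG_DOCUMENTS_DIR",
}


def problems(entry):
    """Hypothetical helper: list likely mistakes in one folder entry."""
    path = entry["path"]
    found = [
        f"unknown variable %{name}%"
        for name in re.findall(r"%([^%]+)%", path)
        if name not in KNOWN_VARS
    ]
    if path.rstrip("/\\") == "~":
        found.append("home folder")
    return found


config = {
    "allowedWorkspaceFolders": [
        # Hypothetical folder names.
        {"path": "~/Projects", "isDefaultSelected": True},
        {"path": "%OneDriveCommercial%/Policies", "mode": "ro"},
    ]
}

for folder in config["allowedWorkspaceFolders"]:
    print(folder["path"], problems(folder))
print(json.dumps(config, indent=2))
```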

***

#### `blockReadsOutsideWorkingDirectories`

boolean

Since 1.46388.1

**Block reads outside working directories.** Keep Claude’s file tools from reading outside a Code session’s working directories. Shell commands are only partly limited.

> [accordion] More detail
>
> * **File tools** refuse most reads outside the session folder and any `allowedWorkspaceFolders`, in every mode.
> * **Shell commands:** where Claude Code's sandbox runs (see `allowedWorkspaceFolders`), most reads in user folders are refused. Elsewhere, Claude Code asks if it spots such a read, unless Auto mode's check runs on Anthropic's API and decides. Claude Code cannot see what a script or program reads.
> * **Users** can re-open folders, even home, in their Claude Code settings.
>
> Git configuration stays readable and can hold credentials.
>
> Claude Code managed settings usually win unless they set `parentSettingsBehavior` to `merge`.
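
On a device that also has Claude Code managed settings, two separate configurations are involved. This sketch shows both. The folder name is hypothetical, and placing `parentSettingsBehavior` at the top level of the managed settings is an assumption.

```python
import json

# Claude Desktop's configuration.
desktop_config = {
    "allowedWorkspaceFolders": [{"path": "~/Projects"}],  # hypothetical folder
    "blockReadsOutsideWorkingDirectories": True,
}

# Claude Code's managed settings, kept apart from Desktop's configuration.
# Top-level placement of this key is an assumption.
claude_code_managed_settings = {"parentSettingsBehavior": "merge"}

print(json.dumps(desktop_config, indent=2))
print(json.dumps(claude_code_managed_settings, indent=2))
```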

***

#### `autoModeEnabled`

boolean

Since 1.10628.0

**Allow Auto mode.** Offer Auto mode, where Claude decides which actions need approval. Unset: in Code only. True adds the Claude tab.

> [accordion] More detail
>
> Unless `false`, new Code sessions normally start in Auto mode.
>
> To check risky actions, Auto mode sends session details, such as folder paths and a user name, to your provider. [A gateway must forward the check and its result](https://claude.com/docs/third-party/claude-desktop/gateway#auto-mode-checks).
>
> Once Anthropic ends the built-in check, other modes can also send those details for browser actions, where Auto mode is allowed. In Auto mode, if a needed check then gets no result, Code asks the user or refuses the action. The Claude tab and scheduled tasks refuse it. Even if this key is `false`, your provider checks the Claude tab's shell commands in Manual mode, except on older Bedrock models and gateways with server-side checks off.
>
> Until the built-in check ends, it steps in. Your gateway must accept its model, by default `claude-sonnet-5`.

***

#### `autoModeClassifierModel`

string

Since 5.11492.0

**Auto mode classifier model.** The model that Claude Code’s built-in safety check uses until Anthropic ends that check. If unset, Claude Code chooses the model.

> [accordion] More detail
>
> Once the built-in safety check ends, up-to-date versions of the app don't use this model to review actions. Remove this setting then, once everyone has updated.
>
> Use your provider's ID for an Anthropic model. If you set `inferenceModels`, list it there and in any group's model list. If your provider refuses it, the check blocks every action it reviews.
>
> Don't use Claude Opus 5, Sonnet 5.5 or Opus 5.5: their IDs are ignored. Weaker models may allow what the default would block.
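
A minimal sketch that keeps the classifier model and `inferenceModels` in step. It assumes that your provider accepts the ID `claude-sonnet-5` as written and that `inferenceModels` entries can be plain ID strings. Check both against your provider and that key's entry.

```python
import json

classifier = "claude-sonnet-5"  # assumption: your provider may use another ID

config = {
    "autoModeEnabled": True,
    "autoModeClassifierModel": classifier,
    "inferenceModels": [classifier],  # assumption: entries are plain ID strings
}

# When inferenceModels is set, it has to list the classifier model too.
models = config.get("inferenceModels")
if models is not None and config["autoModeClassifierModel"] not in models:
    raise ValueError("list the classifier model in inferenceModels")

print(json.dumps(config, indent=2))
```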

***

#### `autoModeRules`

object

Consent required (A value that a bootstrap server delivers applies only after the user approves it, unless machine-scoped device management set that server's address. The `trustBootstrapDelivery` key overrides that default. A value set in an MDM profile, the local configuration file or the Enterprise Admin Console needs no approval.)

Since 6.28899.2

**Auto mode rules.** Tell Auto mode what your organization trusts, and add rules for what it blocks and allows.

> [accordion] More detail
>
> Written as the value of [`autoMode`](https://code.claude.com/docs/en/auto-mode-config) in Claude Code's settings, in at most 16,384 characters.
>
> * **`$defaults`:** start each list with it to keep the built-in rules. A list without it can replace them.
> * **Other lists:** these rules join the app's own, the user's, and those in the device's Claude Code managed settings. An `allow` line can overrule a `soft_deny` line, but never a `hard_deny` line.
> * **Not a boundary:** a model applies these rules. To block a tool for certain, use `disabledBuiltinTools`.
> * **A malformed value,** such as an unknown member, turns Auto mode off on the user's device until you correct it.

> [accordion] Child attributes (5)
>
> **allow** `string[]`
>
> Exceptions to the soft deny rules.
>
> **soft_deny** `string[]`
>
> Actions that Auto mode blocks unless the user asked for them.
>
> **hard_deny** `string[]`
>
> Actions that Auto mode blocks even when the user asked for them.
>
> **environment** `string[]`
>
> The hosts, repositories, and services that Auto mode trusts.
>
> **classifyAllShell** `boolean`
>
> In Auto mode, suspend permission rules that allow Bash or PowerShell commands, so more of Claude’s commands wait for the check.
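
Because a malformed value turns Auto mode off, it can help to check the object before you deploy it. In this sketch, the rule text, the host, and the `check_rules` helper are hypothetical.

```python
import json

LIST_MEMBERS = {"allow", "soft_deny", "hard_deny", "environment"}
KNOWN_MEMBERS = LIST_MEMBERS | {"classifyAllShell"}


def check_rules(rules):
    """Hypothetical helper: return a list of problems, empty if none are found."""
    found = [f"unknown member: {name}" for name in rules if name not in KNOWN_MEMBERS]
    for name in sorted(LIST_MEMBERS & rules.keys()):
        if rules[name][:1] != ["$defaults"]:
            found.append(f"{name} can replace the built-in rules")
    return found


# Hypothetical rule text and host.
rules = {
    "environment": ["$defaults", "Source control: git.corp.example"],
    "soft_deny": ["$defaults", "Running database migrations"],
    "hard_deny": ["$defaults", "Sending customer data to outside hosts"],
    "classifyAllShell": True,
}

print(check_rules(rules))
print(json.dumps({"autoModeRules": rules}, indent=2))
```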

***

#### `disableBypassPermissionsMode`

boolean

Since 1.46388.1

**Disable bypass permissions mode.** Remove the bypass permissions mode from Code sessions and tasks, so Claude always follows the permission policy. Off by default.

***

#### `skipApprovalsEnabled`

boolean

Since 20.3155.0

**Allow “Skip all approvals” mode.** Let Claude work in tasks without asking for approval. This can put organizational data at risk. Off by default.

> [accordion] More detail
>
> In this mode, Claude uses tools, edits files, and fetches web pages in tasks without asking. In Claude in Chrome, it stops asking about most websites only if `autoModeEnabled` is `true` and the model supports Auto mode.
>
> Blocked tools stay blocked, and tools that you set to `ask` still ask. `disableBypassPermissionsMode`, or a ban on bypass mode in Claude Code's managed settings, turns this off. To end it in open tasks, write `false`. Code sessions do not use this key.
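
The precedence between these settings can be sketched as a small function. The function and its `managed_ban` parameter are hypothetical. They model the rules as described here, not the app's own code.

```python
def skip_approvals_available(config, managed_ban=False):
    """Hypothetical model: is "Skip all approvals" offered in tasks?

    managed_ban stands for a ban on bypass mode in Claude Code's managed settings.
    """
    # Either ban turns the mode off, whatever skipApprovalsEnabled says.
    if managed_ban or config.get("disableBypassPermissionsMode") is True:
        return False
    # Off by default: only an explicit true turns it on.
    return config.get("skipApprovalsEnabled") is True
```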

***

#### `disableBundledSkills`

boolean

Since 1.15962.0

**Disable bundled skills and workflows.** Disable Claude Code’s bundled skills and workflows (deep-research and similar). Use where `WebFetch` and `WebSearch` aren’t available.

***

#### `skillCreationEnabled`

boolean

Since 1.25927.0

**Allow user-created skills.** Let users create and upload their own skills, and let Claude save skills. Skill files added outside the app are not blocked.

> [accordion] More detail
>
> Skills already on the device stay usable. Plugins from your organization and bundled skills are not affected. To turn off bundled skills, use `disableBundledSkills`.

***

#### `skillScanningEnabled`

boolean

Since 3.1623.0

**Skill and plugin security scanning.** Run a security scan on each skill or plugin a user creates or uploads before it can be used. Any that fail the security scan are blocked.

[Guide for this setting](/docs/third-party/claude-desktop/skill-scanning)

> [accordion] More detail
>
> How well the scan catches unsafe skills and plugins depends on your model. A skill or plugin judged possibly unsafe becomes usable, with a caution. Scan tokens count toward the user's usage and token limit.
>
> The app does not scan:
>
> * plugins from marketplaces
> * anything saved before you turn this on
> * files changed any other way, such as by a Code session
> * skills in `.claude/skills` folders
> * files named as PDFs, Office files, databases, lock files, or most media types
> * most programs and archives, and files such as `.docm`, which bring a caution
>
> With `otlpEndpoint` set and `otlpDesktopLogLevel` not `off`, your collector gets one record for each finished scan. The record holds the name, a scan ID, the verdict, and the model's summary, which may quote the files.

***

#### `userPluginMarketplacesEnabled`

boolean

Since 1.37937.0

**Allow user-added plugin marketplaces.** Let users add plugin marketplaces. When off, the app hides the ones your organization did not add and normally does not load their plugins.

> [accordion] More detail
>
> Turning it back on restores those marketplaces. Turning it off normally also stops plugins in skills folders, with their hooks and servers, and `/plugin-authoring`.
>
> * It does not limit Claude Code in a terminal.
> * Claude Code managed settings usually win unless they set `parentSettingsBehavior` to `merge`. Restrict marketplaces there too.
>
> Applies only while the app runs in third-party mode. A user who chooses Claude.ai at sign-in can leave that mode. To prevent that, see `deploymentMode`.

***

#### `userPluginUploadsEnabled`

boolean

Since 1.37937.0

**Allow user-added plugins.** Allow users to add their own plugins. When off, the app hides every option for adding one and refuses uploads.

> [accordion] More detail
>
> Plugins that are already installed, or placed on disk outside the app, are not removed or blocked.
>
> Applies only while the app runs in third-party mode. A user who chooses Claude.ai at sign-in can leave that mode. To prevent that, see `deploymentMode`.
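
A minimal sketch that turns off both user plugin sources and keeps the app in third-party mode so that the two keys stay in force. It assumes that the same configuration also names a connection, which is left out here, and that it is delivered by MDM, because a bootstrap server cannot set `deploymentMode`.

```python
import json

# Assumption: the same MDM profile also names a connection (omitted here).
config = {
    "userPluginMarketplacesEnabled": False,  # hide user-added marketplaces
    "userPluginUploadsEnabled": False,  # refuse user-added plugins
    "deploymentMode": "3p",  # no Claude.ai sign-in while a connection is named
}

print(json.dumps(config, indent=2))
```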

***

#### `locationMetadataEnabled`

boolean

Since 20.10192.0

**Location metadata.** Allow Claude to use coarse location metadata (time zone) to improve product experiences. When off, users can’t turn it on.

> [accordion] More detail
>
> On unless `false`. While it is on, each user can turn it off for themselves in **Settings → Privacy**. Claude is given no city or region in either case.
>
> When off, Claude isn’t told the user’s time zone. A task or Code session on the user’s computer still goes by that computer’s clock. In a chat, the commands that Claude runs go by UTC.

***

#### `scheduledTasksEnabled`

boolean

Since 2.110.0

**Allow scheduled tasks.** When off, scheduled tasks stop running, and neither users nor Claude can create new ones.

> [accordion] More detail
>
> Existing tasks are kept, not deleted, and run again when this is turned back on. While off, they no longer keep their project's chats and tasks from being deleted under a retention period. Sessions also start without Claude Code's own scheduling tools, such as the `/loop` command.

***

#### `projectsEnabled`

boolean

Since 4.4212.0

**Allow projects.** Let users group chats and tasks into projects. When off, projects are hidden, not deleted.

> [accordion] More detail
>
> Projects come back when you turn this on again. Until then, their tasks and chats are listed ungrouped, and **Free up space** deletes old ones with the files that Claude saved in them.
>
> A task open in a project keeps working. On the user's own computer, the chat that starts a project's tasks takes no messages. A scheduled task in a project keeps running, even if the project was paused. To stop all scheduled tasks, turn off `scheduledTasksEnabled`.

***

#### `managedProjects`

object\[]

Since 20.10192.0

**Managed projects.** Ready-made projects. Each user gets their own copy.

> [accordion] More detail
>
> Claude gets a project's instructions in each task in it. Users can change, archive, or delete their copy. Your later changes reach only the copies that users haven't changed. When you remove a project here, users keep their copy.
>
> In **Ask your org**, Claude answers questions about your organization from the connectors that the user has on, as in claude.ai's project of that name.

> [accordion] Child attributes (4)
>
> **id** `string` *required*
>
> Identifier of your choice, unique in the list: lowercase letters, digits and hyphens. A new ID makes a new project.
>
> **name** `string` *required*
>
> Shown in the user’s list of projects.
>
> **description** `string`
>
> A short text that users see with the project.
>
> **instructions** `string`
>
> Instructions for Claude in this project.
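
A minimal sketch of one managed project, with a check of the `id` rules. The project's ID and text and the `valid_ids` helper are hypothetical.

```python
import json
import re


def valid_ids(projects):
    """Hypothetical helper: are all IDs well formed and unique in the list?"""
    ids = [project["id"] for project in projects]
    well_formed = all(re.fullmatch(r"[a-z0-9-]+", value) for value in ids)
    return well_formed and len(set(ids)) == len(ids)


config = {
    "managedProjects": [
        {
            # Hypothetical project. Keep the ID stable: a new ID makes a new project.
            "id": "release-notes",
            "name": "Release notes",
            "description": "Draft release notes from merged changes.",
            "instructions": "Group changes by feature and keep each item to one line.",
        }
    ]
}

if not valid_ids(config["managedProjects"]):
    raise ValueError("fix the project IDs")
print(json.dumps(config, indent=2))
```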

***

#### `projectCoordinatorEnabled`

boolean

Since 18.57950.1

**Project coordinator.** Let Claude coordinate your organization’s projects, working across threads, files, and repositories.

> [accordion] More detail
>
> `projectsEnabled` must be on too.
>
> With `autoModeEnabled`, project chats and their threads normally run in Auto mode, unless a user picks another.
>
> When you turn this off, people keep their projects and tasks, and can read project chats but not send messages there. **Free up space** then deletes a thread's files with the thread. Scheduled tasks keep running, even in paused projects. To stop them, turn off `scheduledTasksEnabled`.

***

#### `incognitoChatsEnabled`

boolean

Since 20.10192.0

**Allow incognito chats.** Let users start incognito chats, which stay out of their history, memory, and search.

> [accordion] More detail
>
> Off unless set to `true`.
>
> Your model provider gets what any chat sends. Your telemetry collector gets nothing from incognito chats. An incognito chat on the user’s computer leaves you no record. It is deleted when Claude quits or restarts (after a crash, when that user starts Claude again), or after 30 unused days (`chatSessionRetentionDays` if set).
>
> Turning this off stops new ones. Existing ones are still deleted.

***

#### `keepAwakeEnabled`

boolean

Since 2.7032.0

**Allow keep awake.** Let Claude keep the device awake. When off, Claude never prevents sleep and hides its keep-awake switches.

***

#### `developerModeEnabled`

boolean

Since 2.37337.1

**Allow Developer Mode.** Let users turn on Developer Mode. When off, the app’s developer tools and the option to install an unpacked extension are unavailable.

> [accordion] More detail
>
> Unpacked extensions that are already installed keep working. An extension folder that someone copies into the app's extensions folder is not blocked. Packaged (`.mcpb`) extensions follow `isDesktopExtensionEnabled`, not this key.

***

#### `quickEntryDefaultShortcut`

string

Since 3.1623.0

**Default Quick Entry shortcut.** Set the shortcut that opens Quick Entry, such as `Ctrl+Alt+K`, for users who haven’t set their own in Settings. Use `off` for no shortcut.

> [accordion] More detail
>
> Unset keeps the built-in shortcut: double-tap Option on macOS, `Ctrl+Alt+Space` elsewhere.
>
> * **Combination:** pair `Ctrl`, `Cmd` or `Super` with `Alt` or `Shift`, plus one key other than `Insert`, `Capslock` or `F5`. Names are case-sensitive.
> * `off`: the string, not `false`.
> * `double-tap-option`: macOS only.
>
> Claude ignores a value that it does not accept, as if unset. Other apps do not receive the shortcut while Claude runs, so choose one that users do not need elsewhere.
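
Because Claude ignores a value that it does not accept, a rough check before deployment can catch a typo. The `looks_valid` helper is hypothetical. It assumes that the modifiers come first, joined by `+`, and it does not check that the final key name is one the app knows.

```python
PRIMARY = {"Ctrl", "Cmd", "Super"}
SECONDARY = {"Alt", "Shift"}
EXCLUDED_KEYS = {"Insert", "Capslock", "F5"}


def looks_valid(value, macos=False):
    """Hypothetical helper: a rough check, not the app's own parser."""
    if not isinstance(value, str):
        return False  # for example, the boolean false in place of "off"
    if value == "off":
        return True
    if value == "double-tap-option":
        return macos
    # Assumption: modifiers first, then one key, joined by "+".
    *modifiers, key = value.split("+")
    mods = set(modifiers)
    return (
        bool(key)
        and mods <= PRIMARY | SECONDARY  # names are case-sensitive
        and bool(mods & PRIMARY)
        and bool(mods & SECONDARY)
        and key not in EXCLUDED_KEYS | PRIMARY | SECONDARY
    )
```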

***

#### `quickEntryScreenshotsEnabled`

boolean

Since 3.6556.1

**Allow screenshots of the screen and other apps.** Let users screenshot their screen or other apps’ windows in Quick Entry on macOS. When off, Quick Entry never asks for Screen Recording access.

> [accordion] More detail
>
> When off, another app's window that a user mentions with @ in a chat also comes without its picture.
>
> Not covered: screenshots that users take with the operating system's own tools and paste in, and pictures that Claude takes of its own content. A local MCP server or desktop extension can still capture the screen (`isLocalDevMcpEnabled`, `isDesktopExtensionEnabled`).

***

#### `quickEntryFileSharingEnabled`

boolean

Since 3.6556.1

**Allow sharing files open in other apps.** Let users attach the file open in another app’s window in Quick Entry on macOS. When off, Quick Entry never asks for Accessibility access.

> [accordion] More detail
>
> Turning this off takes effect even where the Accessibility permission is already granted. Another app's window that a user mentions with @ in a chat then also comes without its file. Not covered: Claude's other uses of that permission, and files that users attach themselves.

***

#### `workspaceVmDiskSizeGB`

integer

Range: 10–100

Since 19.9903.0

Before Claude Desktop 19.28495.0, this key's name is `coworkVmDiskSizeGB`. Later versions read both names.

**Workspace VM disk size.** The size of each user’s disk for Claude’s working files, from 10 to 100 GB. Lowering it does not shrink a disk. Unset: 10.

> [accordion] More detail
>
> An existing disk keeps its files and grows the next time the VM starts with at least 5 GB free on the device.
>
> Allow for the full size on devices and in backups. Deleting files may not free space on the device. On Windows with under 20 GB free, restarting Claude a few times can free that space. With under 5 GB free, the app may clear idle tasks’ caches and old temporary files.
>
> To stop enlarging disks, set 10. Removing the key also turns off space reclaiming.
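
The grow-only rule for an existing disk can be sketched as follows. The function and its parameters are hypothetical and model only the rules stated here.

```python
def disk_size_after_start(current_gb, free_gb, configured_gb=None):
    """Hypothetical model: size of an existing disk after the next VM start."""
    target_gb = 10 if configured_gb is None else configured_gb  # unset: 10
    if free_gb < 5:
        return current_gb  # too little free space on the device to grow
    return max(current_gb, target_gb)  # a lower value never shrinks the disk
```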

***

#### `skipWebFetchPreflight`

boolean

Since 1.37937.0

**Skip WebFetch domain check.** Skip Claude Code’s WebFetch domain lookup against `api.anthropic.com` in Code sessions. Off by default; turn on when that host is blocked.

> [accordion] More detail
>
> Before fetching a page, Claude Code's WebFetch tool asks `api.anthropic.com` whether the domain is on Anthropic's content blocklist.
>
> * **Off:** where the host is reachable, every fetched hostname is sent to Anthropic. Where it is blocked, every WebFetch in Code sessions fails.
> * **On:** Code sessions fetch without the lookup and never contact that host for it.
>
> Where `disabledBuiltinTools` lists the tool name `WebFetch`, no lookup is made, whatever this key says.

***

#### `builtinToolPolicy`

object: name → value

Since 1.8089.0

**Built-in tool policy.** Approval per tool, or per rule such as `Bash(curl *)`. “Always ask”: each matching call needs user approval. To block a tool, use `disabledBuiltinTools`.

> [accordion] More detail
>
> Entries use the tool names, rules, and limits of `disabledBuiltinTools`.
>
> `ask` also turns off users' saved “always allow” choices for that tool. After two hours, a scheduled task in the Claude tab skips unapproved calls.
>
> With `ask` on `Write` and `Edit` alone, Claude's shell commands can change files without a prompt, so set `Bash` to `ask`.
>
> **Rules such as `Bash(curl *)`:** Claude Code managed settings usually win unless they set `parentSettingsBehavior` to `merge`. A tool name like `Bash` still applies. Update all devices first: older versions drop these rules, so the tool runs without a prompt.
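
A minimal sketch of a policy that asks before file changes, assuming that each value is the string `ask`. It uses tool names, not rules, so it does not depend on every device running a version that reads rules.

```python
import json

# Assumption: each value is the string "ask".
config = {
    "builtinToolPolicy": {
        "Write": "ask",
        "Edit": "ask",
        # Without this entry, shell commands can change files with no prompt.
        "Bash": "ask",
    }
}

print(json.dumps(config, indent=2))
```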

***

#### `disabledBuiltinTools`

object\[]

Since 1.2581.0

**Disabled built-in tools.** Built-in tools, or rules such as `Read(//etc/**)`, blocked for Claude. Shell commands do not fully follow file-path rules.

> [accordion] More detail
>
> Each entry is a [tool name](https://code.claude.com/docs/en/tools-reference) or a [permission rule](https://code.claude.com/docs/en/permissions#permission-rule-syntax). Start full paths with `//`. A relative rule covers only a Code project folder. `Bash(…)` rules apply only in Code, not to `PowerShell`. Command rules aren't a security boundary.
>
> `mcp__visualize__show_widget` draws charts. `mcp__memory` is memory outside Code.
>
> The list doesn't stop all plugin code or hooks. A hook's connector call is stopped only in Code.
>
> Only Code's sandbox (`allowedWorkspaceFolders`) hides a denied folder from its shell: deny the full path.

> [accordion] Child attributes (2)
>
> **tool** `string` *required*
>
> The tool or rule, as in the list.
>
> **surfaces** `enum[]`
>
> Where it is blocked: `claude` or `code`, the two parts of the app. Left out, both.
>
> Any of: `claude`, `code`
>
> > [accordion] More detail
> >
> > Only `WebSearch` and `WebFetch` can have surfaces. Another tool is blocked everywhere. Older versions ignore an entry with surfaces and leave its tool on. If every entry of the list has surfaces, they turn every tool off, so keep one plain entry, such as `mcp__none__none`, which no tool has.
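
A minimal sketch that blocks the web tools on one surface and keeps a plain entry in the list for older versions. The `with_plain_entry` helper is hypothetical.

```python
import json


def with_plain_entry(entries):
    """Hypothetical helper: add a plain entry if every entry has surfaces."""
    if entries and all(isinstance(e, dict) and e.get("surfaces") for e in entries):
        # No tool has this name.
        return [*entries, "mcp__none__none"]
    return entries


config = {
    "disabledBuiltinTools": with_plain_entry([
        # Only WebSearch and WebFetch can have surfaces.
        {"tool": "WebSearch", "surfaces": ["claude"]},
        {"tool": "WebFetch", "surfaces": ["claude"]},
    ])
}

print(json.dumps(config, indent=2))
```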

***

#### `toolSearchEnabled`

boolean

Since 1.21459.0

**Enable tool search.** Load MCP tool definitions only when Claude needs them, which saves context (tool search). Unset: on for most gateways.

[Guide for this setting](/docs/third-party/claude-desktop/gateway#mcp-tool-search)

> [accordion] More detail
>
> On a gateway, it is on unless set to `false`. It is also on for Vertex AI, Bedrock, and Bedrock Mantle with a base URL at Amazon’s or Google’s own host. With any other base URL on those three, and on Foundry, it is off unless set to `true`. With a base URL, and on Foundry, it also switches Claude Code’s other betas.
>
> Claude sends a beta: `advanced-tool-use-2025-11-20` on Foundry, and `tool-search-tool-2025-10-19` elsewhere. If that is refused with HTTP 400 or 422, Claude retries without tool search.
>
> On the Claude API, and on Vertex AI, Bedrock, and Bedrock Mantle with no base URL, this key has no effect. PrivateLink and Private Service Connect names count as Amazon’s or Google’s own hosts.
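
These defaults can be sketched as one function. The function and the `base_url` labels are hypothetical, and the provider names are `inferenceProvider` values. `false` turns tool search off at Amazon’s or Google’s own host, as it does on a gateway.

```python
# inferenceProvider values.
CLOUD = {"vertex", "bedrock", "mantle"}


def tool_search_state(provider, base_url=None, value=None):
    """Return True (on), False (off), or None (the key has no effect).

    base_url is None, "own" (Amazon's or Google's host), or "other".
    value is the configured toolSearchEnabled, or None when unset.
    """
    if provider == "anthropic" or (provider in CLOUD and base_url is None):
        return None
    if provider == "gateway" or (provider in CLOUD and base_url == "own"):
        # On by default. false turns it off.
        return value is not False
    # Any other base URL, or Foundry: off unless set to true.
    return value is True
```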

***

#### `organizationInstructions`

string

Since 1.37937.0

**Organization instructions.** Appended to Claude’s system prompt. Guidance the model follows, not an enforced control. Up to 3,000 characters.

> [accordion] More detail
>
> Claude is told that these instructions take priority over a user's personal preferences.
>
> A value over 3,000 characters is ignored with a configuration error, not shortened. The Group Policy (ADMX) and Intune text box holds a single line. JSON, `.mobileconfig` and `.reg` files keep line breaks.
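
A minimal sketch of a multi-line value with a length check, since a value over the limit is ignored as a whole. The instruction text is hypothetical.

```python
import json

# Hypothetical instructions. JSON keeps each line break as the escape \n.
instructions = "\n".join([
    "Write dates as YYYY-MM-DD.",
    "Do not paste customer names into tickets.",
])

# The limit is 3,000 characters.
if len(instructions) > 3000:
    raise ValueError("too long: the app would ignore the whole value")

print(json.dumps({"organizationInstructions": instructions}))
```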

***

#### `requireCoworkFullVmSandbox`

boolean

Default: false

Deprecated (On third-party deployments Claude Desktop no longer reads the key and ignores any value set for it. Remove it from your configuration.)

Since 1.2581.0

**Require full VM sandbox.** Runs tools inside an isolated VM instead of the host. Stronger isolation; slower file access and no host-process tools.

[Admin Console](#the-works-with-column): Not available.

***

### Authentication

#### `disableDeploymentModeChooser`

boolean

Default: false

Since 1.3834.0

**Disable Claude.ai sign-in.** Users see only this provider at the login screen. The option to sign in to Claude.ai is hidden.

[Admin Console](#the-works-with-column): Not available.

> [accordion] More detail
>
> In an MDM profile, this key also keeps that profile in charge. Without it, a user can sign in to Claude.ai with an organization that configures Claude Desktop in the Admin Console. The device then mostly follows that organization's configuration, at later launches too.
>
> * A value sent only by the bootstrap server does not do this.
> * `forceLoginOrgUUID` in the profile limits the move to the organizations it lists.
> * Added to a profile that sets only app-behavior keys such as `disableAutoUpdates`, it makes that profile the device's whole configuration.

***

#### `deploymentMode`

enum

MDM only (You can set the key only in an MDM profile or the local configuration file. Claude Desktop ignores it in a bootstrap server's response. Where a key's description says MDM profile only, you cannot set the key in the local configuration file either.)

Since 4.16336.0

**Deployment mode.** Whether Claude Desktop runs only on your third-party setup, only signed in to Claude.ai, or as each person chooses at sign-in.

One of: `any`, `3p`, `1p`

[Admin Console](#the-works-with-column): Not available.

> [accordion] More detail
>
> Replaces `disableDeploymentModeChooser`: use `3p` in place of its `true`. `3p` or `1p` wins over that key. A bootstrap server can change `disableDeploymentModeChooser`, but not this key. Earlier versions do not read this key.
>
> * `3p`: keeps the app on the connection this configuration names, with no Claude.ai sign-in. With no connection, Claude.ai sign-in opens. To block Claude.ai sign-in, name a connection.
> * `1p`: always Claude.ai sign-in, even where a connection is named. No Claude API account sign-in and no setup of the user's own.
> * `any`: the same as unset.
>
> In an MDM profile, `3p` or `1p` blocks a move to an Admin Console organization. It also makes that profile the device's whole configuration, even one of app-behavior keys only. In a user's own saved configuration, the user can change it.
>
> A misspelled value counts as `3p`.
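
The way the values resolve at sign-in can be sketched as follows. The function, its `has_connection` parameter, and the returned labels are hypothetical. On a device without a bootstrap server, `disableDeploymentModeChooser` set to `true` in a managed source acts like `3p` unless `deploymentMode` is `1p`.

```python
def sign_in_path(config, has_connection):
    """Hypothetical model of which sign-in a user gets."""
    mode = config.get("deploymentMode", "any")  # "any" is the same as unset
    if mode not in ("any", "3p", "1p"):
        mode = "3p"  # a misspelled value counts as 3p
    if mode == "any" and config.get("disableDeploymentModeChooser") is True:
        mode = "3p"  # managed source, no bootstrap server: true acts like 3p
    if mode == "1p":
        return "claude.ai"  # even where a connection is named
    if mode == "3p":
        # With no connection, Claude.ai sign-in opens.
        return "connection" if has_connection else "claude.ai"
    return "user choice"
```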

***

#### `disableDeepLinkRegistration`

boolean

Default: false

Since 1.6889.0

**Disable claude:// deep-link handling.** Stop external apps and websites from opening Claude Desktop via claude:// links.

> [accordion] More detail
>
> When this is on, the Claude tab offers no sign-in to a connector that a plugin brings, because that sign-in returns to the app by a claude:// link.

***

### Built-in browser

#### `builtinBrowserEnabled`

boolean

Default: false

Since 2.2553.0

**Allow the built-in browser.** A browser in the app where users and Claude can open and work with web pages. Site sign-ins stay on the device until cleared.

[Admin Console](#the-works-with-column): Set automatically.

> [accordion] More detail
>
> The app checks the addresses of public sites that open or are framed in the browser (query removed) against Anthropic's site safety list on `releases.claude.com`.
>
> * The check is signed out, with no account, organization, or device identifier. In an Admin Console organization it is signed in, on the host that serves the configuration.
> * Private addresses, names resolving to them, and internal-suffix or single-label names are never sent. A name under a public domain is checked even if only your VPN resolves it.
> * Allow `releases.claude.com` through your firewall. If a check fails, users can browse but Claude's page tools stay off for that site.

***

#### `builtinBrowserDefaultDomainPolicy`

enum

Default: allow

Since 2.2553.0

**Default site policy in the built-in browser.** Whether Claude may open sites in the built-in browser by default. Users can still view any site. Unset: allow.

One of: `allow` (default), `block`

[Admin Console](#the-works-with-column): Set automatically.

> [accordion] More detail
>
> Under `block`, allowed sites open even if `allowedEgressHosts` leaves them out.

***

#### `builtinBrowserAllowedDomains`

string\[]

Since 2.2553.0

**Allowed sites in the built-in browser.** Sites Claude may open, read, and act on in the built-in browser when the default site policy is block. Users can still view other sites.

[Admin Console](#the-works-with-column): Set automatically.

> [accordion] More detail
>
> Entries use the format of the plain ones in `allowedEgressHosts`, except:
>
> * `example.com` also covers `www.example.com`, but no other subdomain.
> * `*`, `$packageManagers` and a wildcard on a public suffix, such as `*.co.uk`, are ignored.
>
> A site that `builtinBrowserBlockedDomains` or Anthropic's site safety list blocks stays blocked to Claude. Where the safety list only asks for confirmation, Claude works with a listed site and does not ask each time.

***

#### `builtinBrowserBlockedDomains`

string\[]

Since 2.2553.0

**Blocked sites in the built-in browser.** Sites Claude may not open, read, or act on in the built-in browser, even if an allowed site covers them. Users can still view them.

[Admin Console](#the-works-with-column): Set automatically.

> [accordion] More detail
>
> Entries use the format of the plain ones in `allowedEgressHosts`, without `$packageManagers`. `*` blocks every external site under the `allow` policy, and does nothing under `block`. `example.com` also covers `www.example.com`, but no other subdomain.
>
> A blocked site is refused before the site safety check, so its address is never sent to Anthropic.
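
How the default policy, the allowed list, and the blocked list combine can be sketched as follows. Both functions are hypothetical. The sketch assumes an external host, and it leaves out ports, public-suffix wildcards, `allowedEgressHosts`, and the site safety list.

```python
def matches(entry, host):
    """Hypothetical matcher for one entry. Ports are not handled."""
    if entry.startswith("*."):
        return host.endswith(entry[1:])  # subdomains only, not the bare domain
    return host in (entry, "www." + entry)  # example.com also covers www


def claude_may_open(host, policy="allow", allowed=(), blocked=()):
    """Hypothetical model, assuming that host is an external site."""
    if any(matches(entry, host) for entry in blocked):
        return False  # a blocked entry wins, even over an allowed one
    if policy == "allow":
        return "*" not in blocked  # * blocks every external site under allow
    # Under block, only listed sites open. A bare * matches no host here.
    return any(matches(entry, host) for entry in allowed)
```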

***

#### `builtinBrowserDataImportEnabled`

boolean

Since 20.12914.0

**Import cookies from other browsers.** Let users import another browser’s cookies, so sites open signed in.

[Admin Console](#the-works-with-column): Not available.

> [accordion] More detail
>
> Users confirm the import on their computer, then choose the browser and the sites. Claude can then use those sites signed in as the user, under the same site policy and safety check. From Chrome-based browsers, the import also copies the chosen sites’ saved data. On Windows, only Firefox cookies can be imported. If you turn this off later, cookies already imported stay until they expire or the user clears the browser’s data.

***

#### `builtinBrowserSignInCodesEnabled`

boolean · Since 20.10192.0

**One-time sign-in codes.** Let Claude find a one-time sign-in code in a user’s connected apps, such as email, and offer it for them to approve.

[Admin Console](#the-works-with-column): Not available.

> [accordion] More detail
>
> Applies in the built-in browser and in Claude in Chrome. Users can always type a code themselves. Claude offers no code at sites that the app recognizes as banks or payment sites, or at the sign-in services of Google, Apple, Microsoft, Okta, Auth0 and GitHub.
>
> A code that Claude finds stays in the chat, and in any logs that hold the chat.

***

#### `builtinBrowserClientCertificateHosts`

string\[]

MDM only (You can set the key only in an MDM profile or the local configuration file. Claude Desktop ignores it in a bootstrap server's response. Where a key's description says MDM profile only, you cannot set the key in the local configuration file either.)

Since 5.11492.0

**Sites allowed a client certificate in the built-in browser and preview panes.** Sites that get a client certificate from the device’s store when they ask for one in the built-in browser or a preview pane. Unset: none.

[Admin Console](#the-works-with-column): Not available.

> [accordion] More detail
>
> Entries use the `allowedEgressHosts` format: `host`, `host:port`, or `*.example.com` for its subdomains only. An IPv6 address goes in brackets, such as `[2001:db8::5]`, and a single-label name such as `intranet` is matched exactly. A bare `*` admits every site.
>
> * A listed site gets the first matching certificate without asking.
> * If a TLS-inspecting proxy asks for a certificate in a site’s place, list that site, not the proxy.
> * Unlisted sites get none from these panes, which also make no background requests to a host you declared unless an entry names it.
> * Only machine-wide device management can set it: a value from per-user Windows policy or the local configuration file is shown but not applied.
> * A change applies at the next start.
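>
> A sketch of each entry form, written as JSON for readability. The value must be delivered through machine-wide device management, so the actual encoding depends on your MDM tool. The hostnames are placeholders.
>
> ```jsonc
> {
>   // Placeholder hosts. JSON shown for illustration; encode for your MDM tool.
>   "builtinBrowserClientCertificateHosts": [
>     "portal.example.com",      // host
>     "admin.example.com:8443",  // host:port
>     "*.apps.example.com",      // subdomains only
>     "[2001:db8::5]",           // IPv6 address in brackets
>     "intranet"                 // single-label name, matched exactly
>   ]
> }
> ```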

***

### Claude.ai data import

#### `claudeAiImport`

object · Since 1.10628.0

**Claude.ai data import.** Lets users import Claude.ai chats and projects, and earlier Claude sessions on this device.

> [accordion] Child attributes (5)
>
> **enabled** `boolean` (default: false)
>
> Lets users import a Claude.ai data export, earlier sessions here, or another device’s Claude Desktop export, in Settings → Import & export.
>
> > [accordion] More detail
> >
> > The user confirms that another device’s export is their own. Memory and some app preferences apply at once. Artifacts other than live artifacts are imported where users can list and open them, unless the setting for that artifact type is off. Tasks, plugins, and skills arrive turned off. Local MCP servers start when the user adds them in a dialog. Tasks, plugins, skills, and local MCP servers each need their setting on: `scheduledTasksEnabled`, `userPluginUploadsEnabled`, `skillCreationEnabled`, and `isLocalDevMcpEnabled`, respectively.
>
> **allowedOrganizationUuids** `string[]`
>
> When set, users import by sign-in only, and only from the Claude.ai organizations with these IDs.
>
> > [accordion] More detail
> >
> > * The list narrows `enabled`. It turns nothing on by itself and does not affect `automatic3pImport`.
> > * An empty list, or one that cannot be read, allows no organization, so no import is offered. A null value or an empty string counts as unset.
> > * Each import is reported to your OpenTelemetry collector with the ID of its organization. Set `otlpDesktopLogLevel` to `info` to receive it.
>
> **automatic3pImport** `boolean`
>
> Copy this computer’s earlier third-party sessions into the app once, in the background. Independent of `enabled`.
>
> > [accordion] More detail
> >
> > Unset means off, except in Admin Console organizations. Without the Admin Console, also set `deploymentOrganizationUuid`: only sessions stored before it is set are copied.
> >
> > Most copied chats and tasks continue without confirmation. The app also copies other data without asking, such as:
> >
> > * Memory, global and project instructions, Instructions for Claude, and project descriptions. These are used at once, without review.
> > * Folders of projects and tasks. Claude can read and change them.
> > * Scheduled tasks, which run if they were on. A task in Auto or bypass permissions mode gets Auto mode if its tab offers it (`autoModeEnabled`).
> > * Artifacts.
> > * Uploaded plugins, unless `userPluginUploadsEnabled` is off. They can run programs.
> > * Saved skills, unless `skillCreationEnabled` is off.
>
> **exportEnabled** `boolean` (default: false)
>
> Lets users export their Claude data on this device as a zip file, to import on another device. No effect unless Enable import (`enabled`) is on.
>
> > [accordion] More detail
> >
> > The zip can contain sessions, projects and their files, memory, scheduled tasks, saved skills, and uploaded plugins. It can also contain artifacts other than live artifacts, some app preferences, and local MCP server commands. Passwords or API keys in them are included. Treat it as sensitive data.
> >
> > This setting does not cover the `/export` command.
>
> **bannerBehavior** `enum`
>
> When to prompt users to import on a new chat or task, if Enable import (`enabled`) is on. `show`: always. `detect`: if earlier Claude sessions are found. `off`: never.
>
> One of: `off`, `detect` (default), `show`
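>
> A minimal sketch that limits imports to sign-in from one Claude.ai organization and keeps export off, assuming a JSON configuration with the key at the top level. The organization ID is a placeholder. Remove the comments before use.
>
> ```jsonc
> {
>   "claudeAiImport": {
>     "enabled": true,
>     // Placeholder: replace with your Claude.ai organization ID.
>     "allowedOrganizationUuids": ["<organization-uuid>"],
>     "automatic3pImport": false,  // not affected by the list above
>     "exportEnabled": false,      // exports can contain passwords or API keys
>     "bannerBehavior": "detect"
>   }
> }
> ```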

***

### Artifacts

#### `artifactsEnabled`

boolean · Since 4.16336.0

**Allow Artifacts.** Let users open and change designs and slide decks. To let them make new ones, also turn on Design, Slides, or both.

[Guide for this setting](/docs/third-party/claude-desktop/design-and-slides)

> [accordion] More detail
>
> While this key is off or unset, designs and slide decks already on a device cannot be opened. They are not deleted. On a device, live artifacts (interactive pages) do not depend on this key.

***

#### `artifactsDesignSystemPlugins`

string\[] · Since 5.11492.0

**Design systems.** Allow Claude to use these plugins as design systems in Design and Slides. Enter each plugin as name\@marketplace. The first is the default.

[Guide for this setting](/docs/third-party/claude-desktop/design-and-slides#design-systems)

> [accordion] More detail
>
> Has no effect until Artifacts is on, along with Design, Slides, or both. Add each plugin’s marketplace to Plugin marketplaces and pin it there, or the plugin is not offered. A Git marketplace needs a full commit SHA as its `ref`. A `url` marketplace needs `manifestSha256` and the archive’s `sha256` in its `marketplace.json`, unless your gateway’s or bootstrap server’s origin serves the marketplace. A plugin kept in another repository is never offered.
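>
> A sketch of the keys that work together, assuming a JSON configuration with top-level keys and a marketplace that is already added and pinned. The plugin and marketplace names are hypothetical. Remove the comments before use.
>
> ```jsonc
> {
>   "artifactsEnabled": true,
>   "artifactsDesignEnabled": true,
>   "artifactsSlidesEnabled": true,
>   // Hypothetical names. Assumes "acme-marketplace" is added and pinned.
>   "artifactsDesignSystemPlugins": [
>     "brand-kit@acme-marketplace",  // first entry is the default
>     "product-ui@acme-marketplace"
>   ]
> }
> ```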

***

#### `artifactsDesignSystemsEnabled`

boolean · Since 19.9903.0

**Allow design systems.** Let users capture colors, fonts, and components once so Claude applies them to new decks and designs.

[Guide for this setting](/docs/third-party/claude-desktop/design-and-slides#design-systems)

> [accordion] More detail
>
> Has no effect until Artifacts is on, along with Design, Slides, or both. When off, users cannot add or pick a design system, and neither your organization’s default nor their own applies. Nothing is deleted, and a conversation keeps the design system that it already uses. While this is unset, a plugin listed in `artifactsDesignSystemPlugins` stays available.

***

#### `artifactsDesignEnabled`

boolean · Since 4.16336.0

**Allow Design.** Let users make new designs while Artifacts is on. If this is off, they can still open and change existing designs.

***

#### `artifactsSlidesEnabled`

boolean · Since 4.16336.0

**Allow Slides.** Let users make new slide decks while Artifacts is on. If this is off, they can still open and change existing decks.

***

#### `liveArtifactsEnabled`

boolean · Since 18.57950.0

**Allow Live Artifacts.** Let Claude save live artifacts (interactive pages) on users’ computers. When off, users see only a saved preview of each page, if any.

> [accordion] More detail
>
> Covers live artifacts made in chats, in tasks, and in Code sessions. While this is off, Claude cannot make or change one. Turning it off does not delete existing live artifacts, but they no longer open, so they cannot use connectors or ask Claude. Viewing the saved preview does not count as use, so `chatSessionRetentionDays` can still delete those made in chats. `artifactsEnabled` does not govern live artifacts.

***

#### `artifactsClaudeEnabled`

boolean · Since 19.9903.0

**Allow Claude in artifacts.** Let artifacts send requests to Claude. When off, an artifact still opens, and its requests to Claude fail.

> [accordion] More detail
>
> On a device, this covers every live artifact, and every other artifact whose page makes its own requests to Claude. To stop live artifacts altogether, use `liveArtifactsEnabled`.

***

#### `artifactsConnectorsEnabled`

boolean · Since 19.9903.0

**Allow artifact connectors.** Let artifacts call users’ connectors. When off, an artifact still opens, and those calls fail.

> [accordion] More detail
>
> On a device, this covers every live artifact. To stop live artifacts altogether, use `liveArtifactsEnabled`.
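>
> A sketch of a middle position: live artifacts still open, but their requests to Claude and to connectors fail. Remove the comments before use.
>
> ```jsonc
> {
>   "liveArtifactsEnabled": true,        // pages still open
>   "artifactsClaudeEnabled": false,     // requests to Claude fail
>   "artifactsConnectorsEnabled": false  // connector calls fail
> }
> ```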

***

#### `artifactsDeviceAccessEnabled`

boolean · Since 20.3155.0

**Allow artifacts to use devices.** Let artifacts ask each person for camera or microphone access.

> [accordion] More detail
>
> An artifact can save what it captures, or send it to Claude or to other people who have it open. In a browser, an artifact can also ask for motion access. On a device, this covers live artifacts, which can use the camera and microphone.

***

#### `artifactsEmbeddedVideosEnabled`

boolean · Since 20.3155.0

**Allow embedded videos in artifacts.** Let artifacts play videos from YouTube, Vimeo, Loom, and Google Drive.

> [accordion] More detail
>
> On unless set to `false` (in Claude for Government, off unless `true`). Each player loads straight from its site. When off, a slide links to the video instead.
>
> Where Claude runs on people’s computers, `disableNonessentialServices` turns videos off too, and an organization under HIPAA gets none.
>
> In a firewall, allow `www.youtube-nocookie.com`, `player.vimeo.com`, `www.loom.com`, and `drive.google.com`, plus the hosts that serve their videos.

***

## Connectors

### MCP

#### `managedMcpServers`

object\[] · Since 1.2581.0

**Managed MCP servers.** Org-pushed MCP servers: remote (HTTP/SSE) or local (stdio command).

> [accordion] More detail
>
> `toolPolicy`, by tool name:
>
> * `allow`: pre-approves the tool, except in Code. GitHub tools that cannot be undone and Microsoft 365 tools that send or schedule need an exact name set in MDM or the Admin Console. Auto mode's safety check still applies.
> * `ask`: every call needs approval. After two hours, a scheduled task in the Claude tab skips unapproved calls.
> * `blocked`: removes the tool.
>
> A name can use `*` as a wildcard, as in `read_*`. In third-party mode, an exact name takes priority on servers the app connects to, except over a `blocked` pattern like `delete_*`. Otherwise the strictest matching value applies. To block by default, use `"*": "blocked"` plus exact `allow` names.
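>
> A minimal sketch of a block-by-default policy, assuming third-party mode and a remote server that the app connects to. The server name, URL, and tool names are hypothetical. Remove the comments before use.
>
> ```jsonc
> {
>   "managedMcpServers": [
>     {
>       // Hypothetical server name, URL, and tool names.
>       "name": "tickets",
>       "transport": "http",
>       "url": "https://mcp.example.com/mcp",
>       "toolPolicy": {
>         "*": "blocked",             // block by default
>         "delete_*": "blocked",      // an exact allow does not override this
>         "search_tickets": "allow",  // exact names opt tools back in
>         "read_ticket": "allow"
>       }
>     }
>   ]
> }
> ```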

> [accordion] Child attributes
>
> **name** `string` *required*
>
> Must be unique. A rename resets each user’s on/off choice, tool permissions and device sign-in, and can break a plugin server’s match.
>
> > [accordion] More detail
> >
> > After a rename:
> >
> > * Users' own choices start over: a server they had turned off can be on again, and a tool they had blocked is no longer blocked.
> > * If a plugin's server matched this entry by name, the entry's `toolPolicy` may stop applying to it.
> > * In the Admin Console, enter a permission policy's rules for the server again. They do not carry over.
> > * Giving the entry its old name back restores users' choices and tool permissions.
> >
> > Do not reuse an old name for a different server. It can inherit choices that users made for the old one.
>
> **toolPolicy** `object: name → value`
>
> Sets tool approval. In third-party mode, “Always ask” and “Blocked” stop plugins’ own calls, except to SSH hosts. Hooks may need “Always allow”.
>
> > [accordion] More detail
> >
> > Plugins' own code can call an `allow` or unlisted tool without approval. Some built-in write tools ask by default. `blocked` can stop a hook. In SSH sessions, any value other than an `allow` by exact name can stop one. When a hook is stopped, the action that it guards can still run.
> >
> > The policy also covers a plugin's server with this entry's URL or name.
> >
> > * That server follows this entry, not `orgPluginSettings`, even when the entry has no `toolPolicy`. A built-in (`server`) entry applies only if it sets `toolPolicy`, and a local entry only where it has a `command`.
> > * For a plugin-only server, use `transport: "policy-only"`.
> > * Claude Code runs some plugin servers. There, `allow` counts only in a `policy-only` entry or `orgPluginSettings`. Claude Code managed settings usually win unless `parentSettingsBehavior: merge` is set. No value stops hooks there or to SSH hosts.
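> >
> > A sketch of a `managedMcpServers` entry for a plugin-only server, assuming it is matched by name and needs no other fields. The server and tool names are hypothetical. Remove the comments before use.
> >
> > ```jsonc
> > {
> >   // Hypothetical names. Assumes "name" equals the plugin server's name.
> >   "name": "wiki-plugin-server",
> >   "transport": "policy-only",  // connects to nothing, only sets policy
> >   "toolPolicy": {
> >     "search_pages": "allow",
> >     "publish_page": "ask"
> >   }
> > }
> > ```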
>
> > [tab] microsoft365
> >
> > Applies when `server` is `microsoft365`. The in-app configuration window calls it **Microsoft 365**.
> >
> > **server** `string` *required*
> >
> > Which bundled connector this entry turns on. Set instead of a transport; each built-in server has its own fields.
> >
> > Must be: `microsoft365`
> >
> > **tenantId** `string` *required*
> >
> > Your organization’s Microsoft Entra directory (tenant) ID.
> >
> > **clientId** `string` *required*
> >
> > OAuth app client ID for this built-in server. Optional for GitHub, where people can connect with their GitHub CLI sign-in instead.
> >
> > **azureCloud** `enum`
> >
> > Microsoft cloud for sign-in and Graph. Use `global` for commercial Microsoft 365. US Government clouds need your own app registration.
> >
> > One of: `global`, `us-gov-high`, `us-gov-dod`
> >
> > **continuousAccessEvaluation** `enum` (default: enabled)
> >
> > Requests Microsoft Graph tokens that last up to about 28 hours but can be revoked within minutes. `disabled` keeps one-hour tokens.
> >
> > One of: `enabled` (default), `disabled`
> >
> > > [accordion] More detail
> > >
> > > With a Conditional Access policy on IP named locations or Global Secure Access compliant networks, a token presented from outside that network is cut off. Tenants without such a policy get no network-based replay protection.
> > >
> > > After a change, users sign in again.
> >
> > **scope** `string`
> >
> > What the server may request at sign-in. If blank, the server requests Desktop’s default set of read scopes.
> >
> > **sensitivityLabels** `object[]`
> >
> > Blocks Outlook email and Word, Excel, PowerPoint, PDF and MP4 files in OneDrive and SharePoint with these Purview labels.
> >
> > > [accordion] More detail
> > >
> > > * **Checked:** files by extension, and email with its attachments by the email's label. Word, Excel, PowerPoint and PDF attachments are also checked by their own label, except .doc, .xls and .ppt attachments. OneNote, Loop and Whiteboard items are refused.
> > > * **Not checked:** new files and new email, calendar events, Teams messages, site pages, meeting transcripts, and files in a folder that is moved, copied or deleted.
> > > * **Search** can show a blocked file's name or an email's headers until Microsoft indexes the label.
> > > * **Tenant:** `tenantId` must be your tenant's GUID. Give other Microsoft 365 entries that can reach your tenant the GUID and this list too, or remove them.
> > >
> > > Update all devices first: an older version blocks only files, or nothing.
> >
> > > [accordion] Child attributes (2)
> > >
> > > **sensitivityLabels.labelId** `string` *required*
> > >
> > > The Purview label’s GUID, not its name. A parent label does not cover its sublabels: list each sublabel too.
> > >
> > > **sensitivityLabels.effect** `string` *required*
> > >
> > > What the connector does with files and email that carry the label. The only effect is `block`: the connector refuses to read or change them.
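> >
> > A minimal sketch of a Microsoft 365 entry in `managedMcpServers` that blocks one label and its sublabel. The entry name is hypothetical and every ID is a placeholder. Remove the comments before use.
> >
> > ```jsonc
> > {
> >   // Hypothetical name; all IDs are placeholders.
> >   "name": "m365",
> >   "server": "microsoft365",
> >   "tenantId": "<tenant-guid>",  // must be the GUID when labels are set
> >   "clientId": "<app-client-id>",
> >   "azureCloud": "global",
> >   "sensitivityLabels": [
> >     { "labelId": "<parent-label-guid>", "effect": "block" },
> >     // A parent label does not cover its sublabels, so list each one.
> >     { "labelId": "<sublabel-guid>", "effect": "block" }
> >   ]
> > }
> > ```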
>
> > [tab] websearch
> >
> > Applies when `server` is `websearch`. The in-app configuration window calls it **Web search**.
> >
> > **headers** `object: name → value`
> >
> > Static routing and tenant headers, sent only to the server’s own origin. No credentials here: use the headers helper script for those.
> >
> > **headersHelper** `string`
> >
> > Consent required (A value that a bootstrap server delivers applies only after the user approves it, unless machine-scoped device management set that server's address. The trustBootstrapDelivery key overrides that default. A value set in an MDM profile, the local configuration file or the Enterprise Admin Console needs no approval.)
> >
> > Script that prints the auth header as a JSON object to stdout. Runs before each request (cached for the TTL below).
> >
> > > [accordion] More detail
> > >
> > > The helper normally runs with `CLAUDE_CODE_MCP_SERVER_NAME` set to this entry's `name`, so one script can serve several servers. Put the variable in double quotes, compare it with the names you expect, and do not pass it to another command.
> >
> > **headersHelperArgs** `string[]`
> >
> > Consent required (A value that a bootstrap server delivers applies only after the user approves it, unless machine-scoped device management set that server's address. The trustBootstrapDelivery key overrides that default. A value set in an MDM profile, the local configuration file or the Enterprise Admin Console needs no approval.)
> >
> > Arguments passed to the headers helper script, one per entry, in order. Leave unset to run it with none.
> >
> > > [accordion] More detail
> > >
> > > * An argument cannot be empty or contain a double quote, a percent sign or a control character.
> > > * Do not put secrets in arguments. They are visible in the app log and to other processes on the device.
> > > * Have the script fail when a needed argument is missing. A version that does not know this setting passes none.
> >
> > **headersHelperTtlSec** `integer`
> >
> > How long the helper’s headers are reused before it runs again, in seconds. Defaults to 300.
> >
> > **headersHelperRefreshBufferSec** `integer`
> >
> > The helper re-runs mid-session this many seconds before the TTL expires. Defaults to 60. Keep it larger than the helper’s typical runtime.
> >
> > **server** `string` *required*
> >
> > Which bundled connector this entry turns on. Set instead of a transport; each built-in server has its own fields.
> >
> > Must be: `websearch`
> >
> > **provider** `enum` *required*
> >
> > Runs web search from the user’s device, for inference providers without built-in search. Supply the API key with the headers helper script.
> >
> > One of: `brave`, `tavily`, `exa`, `custom`
> >
> > > [accordion] More detail
> > >
> > > Not needed on the Anthropic API or Vertex, where the model's built-in web search is available.
> > >
> > > Every search provider except `custom` needs an auth header. The API key is a credential, so have `headersHelper` print the header rather than storing it in `headers`:
> > >
> > > * **Brave:** `X-Subscription-Token`
> > > * **Exa:** `x-api-key`
> > > * **Tavily:** `Authorization` (Bearer …)
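> > >
> > > As a sketch, a helper for Tavily would print one JSON object that maps the header name to its value. The key is a placeholder, and the comment is not part of the output.
> > >
> > > ```jsonc
> > > // Placeholder key. Assumed shape of the helper's stdout: header name to value.
> > > { "Authorization": "Bearer <api-key>" }
> > > ```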
> >
> > **platformOverrides** `object`
> >
> > On that operating system, each setting here replaces the entry’s own. A setting left out keeps the entry’s.
> >
> > > [accordion] More detail
> > >
> > > Lists and maps are replaced, not merged.
> > >
> > > * A local (`stdio`) entry can repeat `command`, `args`, `env`, `envHelper` and `envHelperArgs`.
> > > * A remote or web search entry can repeat `headersHelper` and `headersHelperArgs`. Set `headersHelper` here only if the entry sets it too.
> > > * A mistake under any operating system drops the server on all.
> > > * Older versions ignore this setting and use the entry's values. They and some later versions drop a local entry with no `command` of its own. Until all devices are updated, put the Windows values in the entry itself.
> >
> > > [accordion] Child attributes (3)
> > >
> > > **platformOverrides.win32** `object: name → value`
> > >
> > > On Windows, these replace the entry’s own settings. A setting left out keeps the entry’s value.
> > >
> > > **platformOverrides.darwin** `object: name → value`
> > >
> > > On macOS, these replace the entry’s own settings. A setting left out keeps the entry’s value.
> > >
> > > **platformOverrides.linux** `object: name → value`
> > >
> > > On Linux, these replace the entry’s own settings. A setting left out keeps the entry’s value.
> >
> > **customUrl** `string`
> >
> > POST endpoint that accepts `{q}` JSON and returns a `results[]` array. Used only when `provider` is `custom`.
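> >
> > A sketch of a web search entry in `managedMcpServers` with a different helper path on Windows. The entry name and script paths are hypothetical, and each script is assumed to print the `X-Subscription-Token` header. Remove the comments before use.
> >
> > ```jsonc
> > {
> >   // Hypothetical name and script paths.
> >   "name": "web-search",
> >   "server": "websearch",
> >   "provider": "brave",
> >   "headersHelper": "/usr/local/bin/search-headers",
> >   "headersHelperTtlSec": 300,
> >   "platformOverrides": {
> >     // Allowed because the entry itself also sets headersHelper.
> >     "win32": { "headersHelper": "C:\\Tools\\search-headers.exe" }
> >   }
> > }
> > ```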
>
> > [tab] github
> >
> > Applies when `server` is `github`. The in-app configuration window calls it **GitHub**.
> >
> > **server** `string` *required*
> >
> > Which bundled connector this entry turns on. Set instead of a transport; each built-in server has its own fields.
> >
> > Must be: `github`
> >
> > **clientId** `string`
> >
> > GitHub OAuth app client ID (device flow must be enabled on the app). If blank, people connect with their GitHub CLI sign-in.
> >
> > > [accordion] More detail
> > >
> > > Without `clientId`, **Connect** asks whether Claude may use the person's GitHub CLI (`gh`) sign-in.
> > >
> > > * **Access:** Claude gets all of that sign-in's access, within `toolsets`, `readOnly`, and `toolPolicy`. A `scope`, or a `host` with a port, needs a `clientId`.
> > > * **Sign-in:** people first run `gh auth login`, adding `--hostname` for GitHub Enterprise Server.
> > > * **Older versions** drop an entry without `clientId`. Update them first.
> >
> > **host** `string`
> >
> > Leave blank for github.com. For GitHub Enterprise Server, your instance’s base URL.
> >
> > **scope** `string`
> >
> > Space-separated GitHub OAuth scopes for the client ID. Unset: Desktop’s defaults. Ignored for GitHub Apps: their registration sets them.
> >
> > **toolsets** `string`
> >
> > Comma-separated github-mcp-server toolsets to enable. If blank, the bundled server’s default toolsets are used.
> >
> > > [accordion] More detail
> > >
> > > A person approves tools that change something per call or, outside Code, per task, unless `toolPolicy` says otherwise. In a task in Auto mode, the safety check decides.
> > >
> > > A `"*"` or wildcard `allow` doesn't cover `merge_pull_request`, `push_files`, `create_or_update_file`, `delete_file`, `actions_run_trigger`, `pull_request_review_write`, or `delete_repository`. An `allow` by exact name does, when MDM, a server that MDM names, or the Admin Console sets it.
> >
> > **readOnly** `boolean`
> >
> > Offer only read tools: the server registers no write tools at all.
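> >
> > A sketch of a read-only GitHub Enterprise Server entry in `managedMcpServers`. The entry name, host, and client ID are placeholders, and the toolset names are assumed from github-mcp-server, so check them against the bundled version. Remove the comments before use.
> >
> > ```jsonc
> > {
> >   // Placeholder name, host, and client ID.
> >   "name": "github-enterprise",
> >   "server": "github",
> >   "host": "https://github.example.com",
> >   "clientId": "<oauth-app-client-id>",  // device flow must be enabled
> >   "toolsets": "repos,issues",           // assumed toolset names
> >   "readOnly": true
> > }
> > ```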
>
> > [tab] http / sse
> >
> > Applies when `transport` is `http` or `sse`. The in-app configuration window calls it **Streamable HTTP** or **SSE (legacy)**.
> >
> > **transport** `enum` *required*
> >
> > How the app connects: HTTP, legacy SSE or a local command (stdio). `policy-only` connects to nothing: it sets a plugin server’s tool policy.
> >
> > One of: `http`, `sse`
> >
> > **url** `string` *required*
> >
> > HTTPS endpoint of the remote MCP server. Enter its final address: a redirect is followed only if it adds or drops a trailing slash.
> >
> > **oauth** `object`
> >
> > OAuth sign-in for a remote server: register a client automatically, use your own client ID, or use an Anthropic-hosted client identity.
> >
> > [Guide for this setting](/docs/third-party/claude-desktop/mcp-sign-in)
> >
> > > [accordion] More detail
> > >
> > > Choose **Bring your own client** when the provider requires an OAuth client that you register, and set `clientId`. Add `clientSecret` and `authorizationServer` only when the provider also requires the secret.
> >
> > > [accordion] Child attributes
> > >
> > > > [tab] dcr
> > > >
> > > > Applies when `oauth.mode` is `dcr`. The in-app configuration window calls it **Auto-register (dynamic client registration)**. No other fields apply.
> > > >
> > > > Write `"oauth": true`. `{"mode": "dcr"}` means the same and takes no other member. To register automatically with scopes of your choice, write an object that sets any of `scope`, `appendOfflineAccess` and `additionalRedirectReferrerHosts` and nothing else, as **Bring your own client** describes.
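> > > >
> > > > A sketch of both forms as `managedMcpServers` entries. The names, URLs, and scopes are hypothetical. Remove the comments before use.
> > > >
> > > > ```jsonc
> > > > [
> > > >   // Hypothetical names, URLs, and scopes.
> > > >   {
> > > >     "name": "docs",
> > > >     "transport": "http",
> > > >     "url": "https://docs.example.com/mcp",
> > > >     "oauth": true  // register automatically
> > > >   },
> > > >   {
> > > >     "name": "crm",
> > > >     "transport": "http",
> > > >     "url": "https://crm.example.com/mcp",
> > > >     // Register automatically with chosen scopes: no mode, no clientId.
> > > >     "oauth": { "scope": "contacts.read deals.read" }
> > > >   }
> > > > ]
> > > > ```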
> > >
> > > > [tab] byo
> > > >
> > > > Applies when `oauth.mode` is `byo`. The in-app configuration window calls it **Bring your own client**.
> > > >
> > > > `mode` can be left out. Without `clientId` the object may set only `scope`, `appendOfflineAccess` and `additionalRedirectReferrerHosts`, and the app registers a client automatically; with any other member listed here and no `clientId`, the app drops the entry.
> > > >
> > > > **oauth.clientId** `string`
> > > >
> > > > OAuth client ID from your identity provider’s app registration. Unset: auto-register (dynamic client registration).
> > > >
> > > > **oauth.clientSecret** `string`
> > > >
> > > > Only if the provider requires one. The Admin Console stores only a Google Desktop-app secret (GOCSPX-…). For others use the helper script.
> > > >
> > > > **oauth.clientSecretHelper** `string`
> > > >
> > > > Consent required (A value that a bootstrap server delivers applies only after the user approves it, unless machine-scoped device management set that server's address. The trustBootstrapDelivery key overrides that default. A value set in an MDM profile, the local configuration file or the Enterprise Admin Console needs no approval.)
> > > >
> > > > Script that prints the client secret as a JSON object with a single `clientSecret` key. Takes priority over Client secret.
> > > >
> > > > > [accordion] More detail
> > > > >
> > > > > * Its standard output must be exactly `{"clientSecret": "…"}`, with no other keys or lines. Any other output stops the server from connecting.
> > > > > * It must exit with code `0` within 30 seconds.
> > > > > * It runs with no arguments each time the server connects and each time its sign-in is renewed in the background. Choose a script that does not prompt the user.
> > > > >
> > > > > The helper normally runs with `CLAUDE_CODE_MCP_SERVER_NAME` set to this entry's `name`, so one script can serve several servers. Put the variable in double quotes, compare it with the names you expect, and do not pass it to another command.
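> > > > >
> > > > > A sketch of an `oauth` object for a provider that requires a secret, with the secret kept out of the configuration. The client ID, script path, and issuer URL are placeholders. Remove the comments before use.
> > > > >
> > > > > ```jsonc
> > > > > {
> > > > >   "oauth": {
> > > > >     // Placeholder client ID, script path, and issuer.
> > > > >     "mode": "byo",
> > > > >     "clientId": "<client-id>",
> > > > >     // Must print exactly {"clientSecret": "…"} and exit 0 within 30 seconds.
> > > > >     "clientSecretHelper": "/usr/local/bin/mcp-client-secret",
> > > > >     "authorizationServer": ["https://idp.example.com"]
> > > > >   }
> > > > > }
> > > > > ```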
> > > >
> > > > **oauth.authorizationServer** `string[]`
> > > >
> > > > Issuer URLs the OAuth sign-in may use, as a JSON array. Pre-filled by presets; ask your IdP admin if unsure.
> > > >
> > > > **oauth.authorizationUrl** `string`
> > > >
> > > > Only for IdPs that don’t serve a `.well-known` discovery document. Set together with Token URL; requires Client ID.
> > > >
> > > > **oauth.tokenUrl** `string`
> > > >
> > > > Only for IdPs that don’t serve a `.well-known` discovery document. Set together with Authorization URL; requires Client ID.
> > > >
> > > > **oauth.tenantId** `string`
> > > >
> > > > Required for single-tenant Entra apps. Leave blank for multi-tenant or non-Microsoft IdPs.
> > > >
> > > > > [accordion] More detail
> > > > >
> > > > > For a GCC High or DoD tenant, leave this unset and set `authorizationServer` to `["https://login.microsoftonline.us/<tenant-id>/v2.0"]`.
> > > >
> > > > **oauth.authFlow** `enum`
> > > >
> > > > How Entra sign-in runs for this server: the system browser (default) or the OS identity broker.
> > > >
> > > > One of: `browser`, `broker`
> > > >
> > > > > [accordion] More detail
> > > > >
> > > > > `broker` can satisfy Conditional Access policies requiring a compliant or managed device, or token protection.
> > > > >
> > > > > * It requires `tenantId`, `clientId` and `scope`, an Entra-registered device, and Company Portal on macOS.
> > > > > * It works only with commercial and GCC tenants. For other tenants, do not set `tenantId`. See [GCC High and DoD tenants](https://claude.com/docs/third-party/claude-desktop/entra-broker#gcc-high-and-dod-tenants).
> > > > > * The app registration must list the [broker redirect URIs](https://claude.com/docs/third-party/claude-desktop/entra-broker).
> > > > > * Where the broker is not available, as on Linux, sign-in uses the system browser.
> > > >
> > > > **oauth.autoConnect** `boolean`
> > > >
> > > > Signs each person in automatically, if your identity provider can do it with no prompt. Otherwise they press Connect.
> > > >
> > > > [Guide for this setting](/docs/third-party/claude-desktop/mcp-sign-in)
> > > >
> > > > > [accordion] More detail
> > > > >
> > > > > * **Requires:** `clientId`, `scope` (with `openid`, unless `authFlow` is `broker`), and a sign-in server: `tenantId`, one `authorizationServer`, or `authorizationUrl` with `tokenUrl`. Otherwise the entry is not loaded.
> > > > > * **Windows:** for Entra ID set `authFlow` to `broker`. Another provider must accept the Windows sign-in.
> > > > > * **Same person:** the account must carry the user name or email address that the person has in Claude.
> > > > > * **If it fails:** `main.log` says why.
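> > > > >
> > > > > A sketch of an `oauth` object for Entra ID with the broker flow, assuming a commercial or GCC tenant, Entra-registered devices, and broker redirect URIs on the app registration. All IDs and the scope are placeholders. Remove the comments before use.
> > > > >
> > > > > ```jsonc
> > > > > {
> > > > >   "oauth": {
> > > > >     // Placeholder IDs and scope. Assumes a commercial or GCC tenant.
> > > > >     "clientId": "<client-id>",
> > > > >     "tenantId": "<tenant-id>",
> > > > >     "scope": "api://<app-id>/<scope>",  // openid not required with broker
> > > > >     "authFlow": "broker",
> > > > >     "autoConnect": true
> > > > >   }
> > > > > }
> > > > > ```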
> > > >
> > > > **oauth.enterpriseManaged** `boolean`
> > > >
> > > > Your identity provider confirms each person to this server, so nobody presses Connect. If it cannot, they press Connect.
> > > >
> > > > [Guide for this setting](/docs/third-party/claude-desktop/mcp-sign-in)
> > > >
> > > > > [accordion] More detail
> > > > >
> > > > > * **Requires:** `clientId`, one `authorizationServer`, and an API `scope`, all from the connector's service.
> > > > > * **App sign-in:** `inferenceIdpOidc` with `bearerTokenType` `access_token`, or `bootstrapOidc` with a `clientId` whose ID tokens your gateway never gets. Its `scopes` need `openid`, `profile`, `email`, and `offline_access`.
> > > > > * **At your identity provider:** let that client connect to the service. In Okta, make it an AI agent with `Client ID only`.
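> > > > >
> > > > > A sketch of the `oauth` object alone, assuming app sign-in and the identity provider are already set up as listed. All three values are placeholders for what the connector's service supplies. Remove the comments before use.
> > > > >
> > > > > ```jsonc
> > > > > {
> > > > >   "oauth": {
> > > > >     // Placeholders: take these values from the connector's service.
> > > > >     "clientId": "<service-client-id>",
> > > > >     "authorizationServer": ["https://auth.example.com"],  // exactly one
> > > > >     "scope": "<api-scope>",
> > > > >     "enterpriseManaged": true
> > > > >   }
> > > > > }
> > > > > ```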
> > > >
> > > > **oauth.scope** `string`
> > > >
> > > > Space-separated scopes to request. Unset: the scopes the server advertises. Required if you set `tenantId`, `autoConnect`, or `omitResource`.
> > > >
> > > > **oauth.appendOfflineAccess** `boolean`
> > > >
> > > > Requests `offline_access` (for a refresh token) even where the app cannot see that your IdP supports it. Leave unset for Google.
> > > >
> > > > > [accordion] More detail
> > > > >
> > > > > Usually leave this unset: browser sign-in adds `offline_access` when your identity provider lists it in `scopes_supported`. **Off** does not stop that. Off only stops the app asking Google for a refresh token.
> > > > >
> > > > > **On** also adds it when it is not listed. With `authorizationUrl` and `tokenUrl` the app reads no such list: use On if your provider accepts that scope.
> > > > >
> > > > > If neither `scope` nor the MCP server names a scope, the app adds nothing, so set `scope`.
> > > >
> > > > **oauth.omitResource** `boolean`
> > > >
> > > > Sends no OAuth resource parameter. Use only if your identity provider rejects it. Requires Client ID, Scope and one sign-in server.
> > > >
> > > > [Guide for this setting](/docs/third-party/claude-desktop/mcp-sign-in#omit-the-resource-parameter)
> > > >
> > > > > [accordion] More detail
> > > > >
> > > > > By default, sign-in sends the URL that this server publishes as the OAuth `resource` parameter. That ties the token to this server. Entra ID rejects the parameter with `AADSTS9010010` when the URL is not an Application ID URI in your tenant.
> > > > >
> > > > > * **Requires:** `clientId`, a `scope` with an API scope, and exactly one of `tenantId`, a single `authorizationServer`, or `authorizationUrl` with `tokenUrl`. Otherwise the entry is not loaded.
> > > > > * **Risk:** `scope` alone now says which API the token is for, so check that it names this server's app. A scope for another app is accepted, and this server receives a token meant for that app.
> > > > > * **Entra ID:** write the scope in full, as in `api://<app-id>/<scope>`.
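> > > >
> > > > A minimal sketch of these requirements for Entra ID, showing only the `oauth` object of one entry. The values in angle brackets are placeholders for your tenant's own identifiers. Remove the comments before use.
> > > >
> > > > ```jsonc
> > > > {
> > > >   "oauth": {
> > > >     // Placeholder: the client ID of your app registration.
> > > >     "clientId": "<client-id>",
> > > >     // Exactly one sign-in server: tenantId here, so no authorizationServer
> > > >     // and no authorizationUrl/tokenUrl pair.
> > > >     "tenantId": "<tenant-id>",
> > > >     // Placeholder: must name this server's app, written in full.
> > > >     "scope": "api://<app-id>/<scope>",
> > > >     "omitResource": true
> > > >   }
> > > > }
> > > > ```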
> > > >
> > > > **oauth.callbackHost** `enum`
> > > >
> > > > Use `localhost` only if your IdP’s registered redirect URI specifies it.
> > > >
> > > > One of: `127.0.0.1`, `localhost`
> > > >
> > > > **oauth.callbackPort** `integer`
> > > >
> > > > Only set if your IdP requires an exact-match redirect port. Entra accepts any.
> > > >
> > > > **oauth.additionalRedirectReferrerHosts** `string`
> > > >
> > > > Space-separated hostnames also accepted as the referrer of the sign-in callback, besides the authorization URL’s host.
> > > >
> > > > > [accordion] More detail
> > > > >
> > > > > If the app rejects the sign-in callback because of its referrer, the app log names the rejected host. Add that hostname here.
> > >
> > > > [tab] hosted
> > > >
> > > > Applies when `oauth.mode` is `hosted`. The in-app configuration window calls it **Anthropic-hosted client identity (requires Claude.ai sign-in)**.
> > > >
> > > > Always write `"mode": "hosted"`. Without it, the object is read as **Bring your own client**, which needs `clientId` alongside `authorizationServer`, so the app drops the entry.
> > > >
> > > > **oauth.clientId** `string`
> > > >
> > > > Filled in by Claude.ai: the URL of Anthropic’s hosted client-metadata document. Do not set it.
> > > >
> > > > **oauth.authorizationServer** `string[]` *required*
> > > >
> > > > The exact issuer string(s) that the server’s authorization server advertises, as a JSON array. Anthropic signs the identity only for these.
> > > >
> > > > **oauth.scope** `string`
> > > >
> > > > Space-separated scopes to request. If unset, the app requests the scopes the server advertises. Required when you use Tenant ID or Auto-connect, or omit the resource parameter.
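> > > >
> > > > A minimal sketch of a hosted-mode `oauth` object. The issuer URL is hypothetical. Remove the comments before use.
> > > >
> > > > ```jsonc
> > > > {
> > > >   "oauth": {
> > > >     // Always explicit; otherwise the entry is dropped.
> > > >     "mode": "hosted",
> > > >     // Hypothetical issuer: copy the exact string your authorization server advertises.
> > > >     "authorizationServer": ["https://login.example.com"]
> > > >     // No clientId: Claude.ai fills it in.
> > > >   }
> > > > }
> > > > ```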
> >
> > **headers** `object: name → value`
> >
> > Static routing and tenant headers, sent only to the server’s own origin. No credentials here: use the headers helper script for those.
> >
> > **headersHelper** `string`
> >
> > Consent required (A value that a bootstrap server delivers applies only after the user approves it, unless machine-scoped device management set that server's address. The trustBootstrapDelivery key overrides that default. A value set in an MDM profile, the local configuration file or the Enterprise Admin Console needs no approval.)
> >
> > Absolute path to an executable that prints a JSON object of HTTP headers on stdout. Merged over static headers; the helper wins on conflict.
> >
> > > [accordion] More detail
> > >
> > > The helper normally runs with `CLAUDE_CODE_MCP_SERVER_NAME` set to this entry's `name`, so one script can serve several servers. Put the variable in double quotes, compare it with the names you expect, and do not pass it to another command.
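> >
> > A sketch of how static headers and helper output combine, showing only the relevant keys of one entry. The header names, values, helper path, and helper output are all hypothetical. Remove the comments before use.
> >
> > ```jsonc
> > {
> >   // Hypothetical routing headers, with no credentials.
> >   "headers": { "X-Tenant": "acme", "X-Region": "eu" },
> >   // Hypothetical absolute path to an executable.
> >   "headersHelper": "/opt/example/bin/mcp-headers"
> >   // If the helper prints
> >   //   {"Authorization": "Bearer <token>", "X-Region": "us"}
> >   // the merged headers are X-Tenant: acme, X-Region: us (the helper wins),
> >   // and Authorization: Bearer <token>.
> > }
> > ```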
> >
> > **headersHelperArgs** `string[]`
> >
> > Consent required (A value that a bootstrap server delivers applies only after the user approves it, unless machine-scoped device management set that server's address. The trustBootstrapDelivery key overrides that default. A value set in an MDM profile, the local configuration file or the Enterprise Admin Console needs no approval.)
> >
> > Arguments passed to the headers helper script, one per entry, in order. Leave unset to run it with none.
> >
> > > [accordion] More detail
> > >
> > > * An argument cannot be empty or contain a double quote, a percent sign or a control character.
> > > * Do not put secrets in arguments. They are visible in the app log and to other processes on the device.
> > > * Have the script fail when a needed argument is missing. An app version that does not support this setting passes no arguments.
> >
> > **headersHelperTtlSec** `integer`
> >
> > How long the helper’s headers are reused before it runs again, in seconds. Defaults to 300.
> >
> > **headersHelperRefreshBufferSec** `integer`
> >
> > The helper re-runs mid-session this many seconds before the TTL expires. Defaults to 60. Keep it larger than the helper’s typical runtime.
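> >
> > A sketch of the helper's arguments and timing keys together. The path, arguments, and numbers are hypothetical, and it assumes the helper finishes well within 90 seconds. Remove the comments before use.
> >
> > ```jsonc
> > {
> >   // Hypothetical path and arguments. No secrets, quotes, or percent signs.
> >   "headersHelper": "/opt/example/bin/mcp-headers",
> >   "headersHelperArgs": ["--audience", "example-api"],
> >   // Reuse the headers for up to 600 seconds.
> >   "headersHelperTtlSec": 600,
> >   // Re-run 90 seconds before expiry: about 600 - 90 = 510 seconds in.
> >   "headersHelperRefreshBufferSec": 90
> > }
> > ```
> >
> > With the defaults, the same arithmetic gives a re-run at about 300 - 60 = 240 seconds.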
> >
> > **platformOverrides** `object`
> >
> > Settings grouped by operating system. On the matching operating system, each setting here replaces the entry’s own. A setting left out keeps the entry’s value.
> >
> > > [accordion] More detail
> > >
> > > Lists and maps are replaced, not merged.
> > >
> > > * A local (`stdio`) entry can repeat `command`, `args`, `env`, `envHelper` and `envHelperArgs`.
> > > * A remote or web search entry can repeat `headersHelper` and `headersHelperArgs`. Set `headersHelper` here only if the entry sets it too.
> > > * A mistake under any one operating system drops the server on all of them.
> > > * Older versions ignore this setting and use the entry's values. They and some later versions drop a local entry with no `command` of its own. Until all devices are updated, put the Windows values in the entry itself.
> >
> > > [accordion] Child attributes (3)
> > >
> > > **platformOverrides.win32** `object: name → value`
> > >
> > > On Windows, these replace the entry’s own settings. A setting left out keeps the entry’s value.
> > >
> > > **platformOverrides.darwin** `object: name → value`
> > >
> > > On macOS, these replace the entry’s own settings. A setting left out keeps the entry’s value.
> > >
> > > **platformOverrides.linux** `object: name → value`
> > >
> > > On Linux, these replace the entry’s own settings. A setting left out keeps the entry’s value.
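> >
> > A sketch of a remote entry whose helper lives at a different path on each operating system, showing only the relevant keys. All paths are hypothetical. Remove the comments before use.
> >
> > ```jsonc
> > {
> >   // Hypothetical Windows path in the entry itself, which older versions also use.
> >   "headersHelper": "C:\\Example\\mcp-headers.exe",
> >   "platformOverrides": {
> >     // Hypothetical paths. Allowed because the entry sets headersHelper too.
> >     "darwin": { "headersHelper": "/Library/Example/mcp-headers" },
> >     "linux": { "headersHelper": "/opt/example/bin/mcp-headers" }
> >   }
> > }
> > ```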
> >
> > **toolTimeoutSec** `integer`
> >
> > Maximum time in seconds that Claude waits for one tool call to this server. Leave empty to use the MCP tool call timeout.
> >
> > > [accordion] More detail
> > >
> > > For Claude's calls to this server, this value replaces `mcpToolTimeoutSec`. Use a whole number from 5 to 3600: any other value is ignored.
> > >
> > > * Progress messages from the server do not extend the limit.
> > > * Time that a user spends on a sign-in or consent step during the call counts toward the limit. On a server that asks for sign-in, set a generous value.
> >
> > **icon** `string`
> >
> > Icon shown for this connector: a PNG or JPEG image as a base64 `data:` URI, at most 4,096 characters.
> >
> > > [accordion] More detail
> > >
> > > A PNG of 48 by 48 pixels or smaller works well. Keep icons small: Windows Group Policy holds the whole `managedMcpServers` list in one value of at most 65,535 characters.
> >
> > **defaultState** `enum`
> >
> > Whether this connector starts on or off for each person.
> >
> > One of: `on`, `off`
> >
> > > [accordion] More detail
> > >
> > > Unset means `on`.
> > >
> > > * This is a starting point, not a restriction: each user can turn the connector on. To withhold a connector, remove it or block its tools with `toolPolicy`.
> > > * Adding `off` to a connector already in use turns it off for all users who have not switched it on themselves, scheduled tasks included.
> > > * This setting does not apply to a plugin's server that matches this entry.
> >
> > **replacesBuiltinTools** `object`
> >
> > Routes every page that Claude’s web fetch requests through one of this server’s tools. Set it on one server only, or web fetch turns off.
> >
> > > [accordion] More detail
> > >
> > > * Also list `WebFetch` in `disabledBuiltinTools` for older versions, for Claude Code outside the app, and for groups without this server.
> > > * The server decides what it reaches: `allowedEgressHosts` and the sandbox do not limit it.
> > > * Write rules and hooks against `WebFetch`. If a `domain:` deny or ask rule is in place, the tool must return `destination_url` in its structured content.
> > > * Web fetch stops for any user who is given this server and has it turned off.
> >
> > > [accordion] Child attributes (1)
> > >
> > > **replacesBuiltinTools.WebFetch** `string`
> > >
> > > Name of the tool that returns a page as text. It receives the page’s URL in an argument named `url`. If unset, Claude Desktop keeps its own fetch.
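> >
> > A sketch that replaces web fetch on one server and also disables the built-in tool. The server name and tool name are hypothetical, and the entry's connection keys are left out. Remove the comments before use.
> >
> > ```jsonc
> > {
> >   // Covers older versions and groups without this server.
> >   "disabledBuiltinTools": ["WebFetch"],
> >   "managedMcpServers": [
> >     {
> >       // Hypothetical name. Address and sign-in keys are omitted.
> >       "name": "example-web-proxy",
> >       "transport": "http",
> >       // Hypothetical tool that takes a "url" argument and returns text.
> >       "replacesBuiltinTools": { "WebFetch": "fetch_page" }
> >     }
> >   ]
> > }
> > ```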
>
> > [tab] stdio
> >
> > Applies when `transport` is `stdio`. The in-app configuration window calls it **Local command (stdio)**.
> >
> > **transport** `string` *required*
> >
> > How the app connects: HTTP, legacy SSE or a local command (stdio). `policy-only` connects to nothing: it sets a plugin server’s tool policy.
> >
> > Must be: `stdio`
> >
> > **command** `string`
> >
> > Consent required (A value that a bootstrap server delivers applies only after the user approves it, unless machine-scoped device management set that server's address. The trustBootstrapDelivery key overrides that default. A value set in an MDM profile, the local configuration file or the Enterprise Admin Console needs no approval.)
> >
> > Absolute path to the server executable on the user’s machine. Without it, the server runs only on operating systems that have their own `command` in `platformOverrides`.
> >
> > > [accordion] More detail
> > >
> > > Required, unless `platformOverrides` gives a `command` for at least one operating system. The server then runs only where it has a `command`. Elsewhere its `toolPolicy` does not apply. It still counts as a managed server there, so Claude Code drops MCP servers that users add. No other entry can use its name.
> >
> > **args** `string[]`
> >
> > Consent required (A value that a bootstrap server delivers applies only after the user approves it, unless machine-scoped device management set that server's address. The trustBootstrapDelivery key overrides that default. A value set in an MDM profile, the local configuration file or the Enterprise Admin Console needs no approval.)
> >
> > Arguments passed to the command, one per entry.
> >
> > **env** `object: name → value`
> >
> > Consent required (A value that a bootstrap server delivers applies only after the user approves it, unless machine-scoped device management set that server's address. The trustBootstrapDelivery key overrides that default. A value set in an MDM profile, the local configuration file or the Enterprise Admin Console needs no approval.)
> >
> > Environment variables set for the command.
> >
> > **envHelper** `string`
> >
> > Consent required (A value that a bootstrap server delivers applies only after the user approves it, unless machine-scoped device management set that server's address. The trustBootstrapDelivery key overrides that default. A value set in an MDM profile, the local configuration file or the Enterprise Admin Console needs no approval.)
> >
> > Script that prints environment variables as a JSON object to stdout. Runs when the local server starts (cached for the TTL below).
> >
> > > [accordion] More detail
> > >
> > > * Its values take priority over `env`.
> > > * If the script fails, the server does not start. Make the script fail if a value is empty.
> > > * A script with nothing to set must print `{}`. Empty output is a failure.
> > > * The helper normally runs with `CLAUDE_CODE_MCP_SERVER_NAME` set to this entry's `name`, so one script can serve several servers. Put the variable in double quotes, compare it with the names you expect, and do not pass it to another command.
> >
> > **envHelperArgs** `string[]`
> >
> > Consent required (A value that a bootstrap server delivers applies only after the user approves it, unless machine-scoped device management set that server's address. The trustBootstrapDelivery key overrides that default. A value set in an MDM profile, the local configuration file or the Enterprise Admin Console needs no approval.)
> >
> > Arguments passed to the environment helper script, one per entry, in order. Leave unset to run it with none.
> >
> > > [accordion] More detail
> > >
> > > * An argument cannot be empty or contain a double quote, a percent sign or a control character.
> > > * Do not put secrets in arguments. They are visible in the app log and to other processes on the device.
> > > * Have the script fail when a needed argument is missing. An app version that does not support this setting passes no arguments.
> >
> > **envHelperTtlSec** `integer` (default: 300)
> >
> > Maximum age of a cached helper result, in seconds (default 300). Applies when the server starts or restarts.
> >
> > > [accordion] More detail
> > >
> > > Set this at or below your token lifetime. Otherwise a server that crashes because its token expired can restart with the same cached values until this time is up.
> >
> > **startupTimeoutSec** `integer` (default: 120)
> >
> > Maximum wait in seconds for the server to start and list its tools.
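> >
> > A minimal sketch of a `stdio` entry that gets its token from an environment helper. The name, paths, arguments, and variable names are hypothetical, and it assumes a token that lives at least 240 seconds. Remove the comments before use.
> >
> > ```jsonc
> > {
> >   // Hypothetical name, passed to the helper as CLAUDE_CODE_MCP_SERVER_NAME.
> >   "name": "example-local",
> >   "transport": "stdio",
> >   // Hypothetical executable and arguments.
> >   "command": "/opt/example/bin/example-mcp",
> >   "args": ["--read-only"],
> >   // Hypothetical non-secret variable. Helper values take priority over env.
> >   "env": { "EXAMPLE_LOG_LEVEL": "info" },
> >   // Hypothetical helper that prints {"EXAMPLE_TOKEN": "<token>"}.
> >   "envHelper": "/opt/example/bin/mcp-env",
> >   "envHelperArgs": ["--profile", "default"],
> >   // At or below the assumed token lifetime.
> >   "envHelperTtlSec": 240,
> >   "startupTimeoutSec": 120
> > }
> > ```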
> >
> > **platformOverrides** `object`
> >
> > Settings grouped by operating system. On the matching operating system, each setting here replaces the entry’s own. A setting left out keeps the entry’s value.
> >
> > > [accordion] More detail
> > >
> > > Lists and maps are replaced, not merged.
> > >
> > > * A local (`stdio`) entry can repeat `command`, `args`, `env`, `envHelper` and `envHelperArgs`.
> > > * A remote or web search entry can repeat `headersHelper` and `headersHelperArgs`. Set `headersHelper` here only if the entry sets it too.
> > > * A mistake under any one operating system drops the server on all of them.
> > > * Older versions ignore this setting and use the entry's values. They and some later versions drop a local entry with no `command` of its own. Until all devices are updated, put the Windows values in the entry itself.
> >
> > > [accordion] Child attributes (3)
> > >
> > > **platformOverrides.win32** `object: name → value`
> > >
> > > On Windows, these replace the entry’s own settings. A setting left out keeps the entry’s value.
> > >
> > > **platformOverrides.darwin** `object: name → value`
> > >
> > > On macOS, these replace the entry’s own settings. A setting left out keeps the entry’s value.
> > >
> > > **platformOverrides.linux** `object: name → value`
> > >
> > > On Linux, these replace the entry’s own settings. A setting left out keeps the entry’s value.
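> >
> > A sketch of a `stdio` entry with overrides that shows replacement rather than merging. The name, paths, and arguments are hypothetical. Remove the comments before use.
> >
> > ```jsonc
> > {
> >   // Hypothetical entry. The Windows values stay in the entry itself.
> >   "name": "example-local",
> >   "transport": "stdio",
> >   "command": "C:\\Example\\example-mcp.exe",
> >   "args": ["--read-only"],
> >   "platformOverrides": {
> >     // macOS: new command, and args stay ["--read-only"].
> >     "darwin": { "command": "/Library/Example/example-mcp" },
> >     // Linux: args are replaced, so --read-only is repeated.
> >     "linux": {
> >       "command": "/opt/example/bin/example-mcp",
> >       "args": ["--read-only", "--no-color"]
> >     }
> >   }
> > }
> > ```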
> >
> > **toolTimeoutSec** `integer`
> >
> > Maximum time in seconds that Claude waits for one tool call to this server. Leave empty to use the MCP tool call timeout.
> >
> > > [accordion] More detail
> > >
> > > For Claude's calls to this server, this value replaces `mcpToolTimeoutSec`. Use a whole number from 5 to 3600: any other value is ignored.
> > >
> > > * Progress messages from the server do not extend the limit.
> > > * Time that a user spends on a sign-in or consent step during the call counts toward the limit. On a server that asks for sign-in, set a generous value.
> >
> > **icon** `string`
> >
> > Icon shown for this connector: a PNG or JPEG image as a base64 `data:` URI, at most 4,096 characters.
> >
> > > [accordion] More detail
> > >
> > > A PNG of 48 by 48 pixels or smaller works well. Keep icons small: Windows Group Policy holds the whole `managedMcpServers` list in one value of at most 65,535 characters.
> >
> > **replacesBuiltinTools** `object`
> >
> > Routes every page that Claude’s web fetch requests through one of this server’s tools. Set it on one server only, or web fetch turns off.
> >
> > > [accordion] More detail
> > >
> > > * Also list `WebFetch` in `disabledBuiltinTools` for older versions, for Claude Code outside the app, and for groups without this server.
> > > * The server decides what it reaches: `allowedEgressHosts` and the sandbox do not limit it.
> > > * Write rules and hooks against `WebFetch`. If a `domain:` deny or ask rule is in place, the tool must return `destination_url` in its structured content.
> > > * Web fetch stops for any user who is given this server and has it turned off.
> >
> > > [accordion] Child attributes (1)
> > >
> > > **replacesBuiltinTools.WebFetch** `string`
> > >
> > > Name of the tool that returns a page as text. It receives the page’s URL in an argument named `url`. If unset, Claude Desktop keeps its own fetch.
>
> > [tab] policy-only
> >
> > Applies when `transport` is `policy-only`. The in-app configuration window calls it **Tool permissions only (plugin server)**.
> >
> > **transport** `string` *required*
> >
> > How the app connects: HTTP, legacy SSE or a local command (stdio). `policy-only` connects to nothing: it sets a plugin server’s tool policy.
> >
> > Must be: `policy-only`
> >
> > > [accordion] More detail
> > >
> > > For a `policy-only` entry:
> > >
> > > * Set `name` to the server's name exactly as the plugin declares it. A name that matches no plugin server does nothing.
> > > * On a plugin server that Claude Code runs, `allow` in `toolPolicy` removes the prompt only in the Claude tab, in Manual mode. Its other limits are those listed for `permission` in `orgPluginSettings`.
> > > * The entry takes priority over `orgPluginSettings` for that server. With no `toolPolicy`, the server is left unrestricted.
> > > * An older version drops the entry and applies `orgPluginSettings` instead. Until all devices are updated, keep the same permissions there, and do not deploy a list made only of `policy-only` entries.
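> >
> > A minimal sketch of one `policy-only` entry. The server and tool names are hypothetical, and it assumes that `toolPolicy` maps tool names to a policy value, so check that key's own entry for the exact shape. Remove the comments before use.
> >
> > ```jsonc
> > {
> >   // Hypothetical: must match the name the plugin declares, exactly.
> >   "name": "example-plugin-server",
> >   "transport": "policy-only",
> >   // Assumed shape (tool name to policy) with a hypothetical tool.
> >   "toolPolicy": { "search_docs": "allow" }
> > }
> > ```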

***

#### `mcpPersistentAlwaysAllowEnabled`

`boolean` · Default: `true` · Since 1.24012.9

**Allow persistent tool approvals.** Offer the persistent “Always allow” approval options for MCP tools. Disable to keep tool approvals per-call or session-scoped only.

> [accordion] More detail
>
> When off:
>
> * Saved approvals in the Claude tab stop applying, and read-only tools of known connectors ask for approval.
> * Scheduled tasks reuse no saved approvals, unless `mcpScheduledTaskApprovalLifetimeDays` is 1 or more.
> * Live artifacts ask at each call, unless you provide the server and `allow` the tool.
> * In the built-in browser, Claude opens a saved private-network site without asking, but asks before it reads or acts there.
>
> In Code, hooks and user or project allow rules still apply.

***

#### `mcpWriteToolsAlwaysAllowEnabled`

`boolean` · Since 19.9903.0

**Allow persistent approvals for write tools.** Let people choose “Always allow” for MCP tools that are not marked read-only.

> [accordion] More detail
>
> When off, approvals that people have saved for these tools stop applying. People can still allow a tool for one task, and scheduled tasks keep their approvals.
>
> While `mcpPersistentAlwaysAllowEnabled` is off, this setting does nothing.

***

#### `mcpScheduledTaskApprovalLifetimeDays`

`integer` · Range: 0–3,650 · Since 2.7032.0

**Scheduled-task tool approval lifetime.** Number of days a scheduled task reuses a persistent MCP tool approval before asking again. `0` turns reuse off. If unset, there is no limit, except 30 days for folder deletes.

> [accordion] More detail
>
> * If `mcpPersistentAlwaysAllowEnabled` is off, a limit of 1 or more brings the persistent option back for scheduled tasks only.
> * In Code, any allow rule in a user's or a project's Claude Code settings keeps allowing the tool, even at `0`, until it is removed. Earlier approvals were usually saved as such rules.
> * If the bootstrap server sets this key, scheduled tasks ask again after each app start until the app has fetched the configuration.
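>
> A minimal sketch that turns persistent approvals off but keeps them for scheduled tasks. The 7-day limit is an arbitrary example value. Remove the comments before use, because plain JSON does not allow them.
>
> ```jsonc
> {
>   // Turns off the persistent "Always allow" options.
>   "mcpPersistentAlwaysAllowEnabled": false,
>   // Example value: scheduled tasks reuse an approval for 7 days, then ask again.
>   "mcpScheduledTaskApprovalLifetimeDays": 7
> }
> ```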

***

#### `mcpAppWidgetsEnabled`

`boolean` · Since 4.4212.0

**Interactive content.** Lets Claude answer with images, or with a chart, quiz, itinerary, or other card.

> [accordion] More detail
>
> On the computer, connectors’ widgets (MCP Apps) appear whether this setting is on or off. Claude finds images in deployments where web search uses Brave.
>
> If you record Claude’s responses with OpenTelemetry, the cards are missing from them.

***

#### `mcpFileUploadsEnabled`

`boolean` · Since 19.28495.0

**Allow file uploads to managed MCP servers.** Lets Claude send a session’s files to managed MCP servers that accept uploads.

> [accordion] More detail
>
> This covers the `http` entries of `managedMcpServers`.
>
> * Files go only to the server's host, or to a host that `allowedEgressHosts` names with no wildcard.
> * Recent versions ask before Claude sends its first file to each server. After that, tool policy and permission mode decide.
> * Local Code sessions ask about files outside their folders, except in Bypass permissions.
> * To stop people from saving Claude's files to Google Drive, block `*create_file`.
> * **Risk:** servers can keep files.
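>
> A sketch for a server that receives uploads on a host other than its own. The hostnames are hypothetical. Remove the comments before use.
>
> ```jsonc
> {
>   "mcpFileUploadsEnabled": true,
>   // Hypothetical host. A wildcard entry such as
>   // "*.example.com" would not count for uploads.
>   "allowedEgressHosts": ["uploads.example.com"]
> }
> ```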

***

#### `mcpFileDownloadsEnabled`

`boolean` · Since 19.28495.0

**Allow file downloads from managed MCP servers.** Saves the files that tools of managed MCP servers return, so that Claude and the user can open them.

> [accordion] More detail
>
> This covers the `http` entries of `managedMcpServers`.
>
> * Files come only from the server's host, or from a host that sessions may reach (`allowedEgressHosts`).
> * Recent versions ask before the first file from each server. After that, tool policy and permission mode decide.
> * A file inside a tool's answer, as from Google Drive or Microsoft 365, is saved regardless of this setting.
> * **Risk:** Claude reads files that the server chose, and a hostile server can hide instructions in them.

***

#### `mcpFileMentionsEnabled`

`boolean` · Since 20.12914.0

**Let members add files with @.** Members can type @ in a chat to find and reference a file.

> [accordion] More detail
>
> Off unless `true`.
>
> * Typing @ lists files from the member's own Google Drive and Box when `managedMcpServers` has them at Google's or Box's address. Google Drive also counts when it is behind your gateway or on a server of that name.
> * What members type after @ goes to that service before they send the message.
> * Nothing is listed while `mcpPersistentAlwaysAllowEnabled` is `false`, where `toolPolicy` blocks or asks for the search tool, or in Admin Console organizations under HIPAA.

***

#### `isLocalDevMcpEnabled`

`boolean` · Default: `true` · Since 1.2581.0

**Allow local MCP servers.** Lets users run local (stdio) MCP servers added in Developer settings. Off also stops most plugins’ local MCP servers.

> [accordion] More detail
>
> In a third-party deployment, `false` stops plugins' bundles and local servers and, in Code, users' and projects' local servers.
>
> Hooks, language servers, and org-plugins servers still run. Actions that a stopped server would have checked may go ahead.
>
> When MDM sets `false`, local `managedMcpServers` entries are limited to those that MDM itself provides.
>
> Unless `parentSettingsBehavior: merge` is set, Claude Code managed settings usually take priority.

***

#### `allowedPluginMcpServers`

`object[]` · Since 2.2553.0

**Allowed plugin MCP servers.** URL patterns of the remote MCP servers that user-installed and marketplace plugins can connect to. An empty list allows none. If unset, there is no limit.

> [accordion] More detail
>
> * **Entries:** `{"serverUrl": "https://*.example.com/*"}` only.
> * **Once set:** no entry allows a plugin's local (`stdio`) server, and Claude Code connects no server a user or project configures. Actions a hook checks through any of these go ahead by default.
> * **`policy-only`:** a `managedMcpServers` entry with that `transport` does not allow its server. List its URL here too.
>
> Unless `parentSettingsBehavior: merge` is set, Claude Code managed settings usually take priority.
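>
> A minimal sketch of an allow list. Both URL patterns are hypothetical. Remove the comments before use.
>
> ```jsonc
> {
>   "allowedPluginMcpServers": [
>     // Hypothetical: remote servers on your own subdomains.
>     { "serverUrl": "https://*.example.com/*" },
>     // Hypothetical: a plugin server that also has a policy-only entry.
>     { "serverUrl": "https://mcp.example.org/*" }
>   ]
> }
> ```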

> [accordion] Child attributes (1)
>
> **serverUrl** `string` *required*
>
> URL pattern a plugin’s remote server must match, with \* wildcards.

***

#### `deniedPluginMcpServers`

`object[]` · Since 2.16120.0

**Blocked plugin MCP servers.** URL patterns of remote MCP servers that plugins cannot connect to, even if the Allowed plugin MCP servers list allows them.

> [accordion] More detail
>
> An entry matches an address, not a server. The same server under another host name or IP, or behind a plugin's local server, is not matched. To keep plugin servers out at any address, set `allowedPluginMcpServers`.
>
> * **Entries:** `{"serverUrl": "https://*.example.com/*"}`. This example does not match `http://`, `wss://` or `example.com` itself. A pattern with no scheme matches nothing.
> * **Not affected:** `managedMcpServers` and servers from the device's org-plugins directory.
> * **Other forms**, such as `serverName`, are reported and block all remote plugin servers.
>
> Unless `parentSettingsBehavior: merge` is set, Claude Code managed settings usually take priority.
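>
> Because a pattern such as `https://*.example.com/*` does not match `http://` or the bare domain, blocking a domain can take several entries. A sketch with a hypothetical domain, not an exhaustive list. Remove the comments before use.
>
> ```jsonc
> {
>   "deniedPluginMcpServers": [
>     // Hypothetical domain: subdomains over HTTPS.
>     { "serverUrl": "https://*.example.net/*" },
>     // The bare domain, which the wildcard pattern does not match.
>     { "serverUrl": "https://example.net/*" },
>     // Subdomains over plain HTTP, which the https:// pattern does not match.
>     { "serverUrl": "http://*.example.net/*" }
>   ]
> }
> ```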

> [accordion] Child attributes (1)
>
> **serverUrl** `string` *required*
>
> URL pattern of the remote servers to block, with \* wildcards.

***

#### `mcpToolTimeoutSec`

`integer` · Range: 60–3,600 · Since 1.37937.0

**MCP tool call timeout.** Per-call timeout for MCP tool calls, in seconds, including time spent on forms. If unset, the limit is 180 seconds in the Claude tab, plus time spent on forms on the device.

> [accordion] More detail
>
> * **Unset:** 180 seconds in the Claude tab, none in Code. On the device, forms, approvals, and transfers for `managedMcpServers` do not count, up to an hour a call. Calls to user-added local servers also end after 30 minutes without progress.
> * **Set:** applies in Code too. Forms, file approvals, and transfers count, so setting 180 allows less time than leaving the key unset.
> * **One server:** set `toolTimeoutSec` on its entry.
> * **Claude tab's shell tool:** up to 600 seconds, or this value if lower.
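>
> A sketch of a global timeout with a longer limit for one slow server. The server name and both numbers are hypothetical, and the entry's connection keys are left out. Remove the comments before use.
>
> ```jsonc
> {
>   // Example value. Also caps the Claude tab's shell tool, since 300 < 600.
>   "mcpToolTimeoutSec": 300,
>   "managedMcpServers": [
>     {
>       // Hypothetical entry. Address and sign-in keys are omitted.
>       "name": "example-reports",
>       "transport": "http",
>       // Replaces the 300-second limit for Claude's calls to this server.
>       "toolTimeoutSec": 900
>     }
>   ]
> }
> ```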

***

### Authentication

#### `microsoftAuthBroker`

`enum` · Default: `auto` · Since 1.19367.0

**Microsoft 365 native sign-in broker.** How Microsoft 365 signs in. `auto`: OS identity broker, else browser. `disabled`: browser only. `required`: fails without the broker.

One of: `auto` (default), `disabled`, `required`

> [accordion] More detail
>
> The OS identity broker is Web Account Manager on Windows and the Company Portal SSO extension on macOS. Linux has no broker, so `required` is not supported there.
>
> With `required`, the broker keeps the refresh token.
>
> Update all devices first: an older version treats `required` as `disabled`, so it signs in through the browser.

***

#### `microsoftAuthDefaultAccount`

`enum` · Default: `disabled` · Since 2.26454.0

**Microsoft 365 sign-in with the Windows account.** `enabled`: on Windows, connecting Microsoft 365 uses the work account already signed in to Windows. `disabled`: account picker.

One of: `enabled`, `disabled` (default)

> [accordion] More detail
>
> `enabled` needs both of these:
>
> * `microsoftAuthBroker` is not `disabled`.
> * The `tenantId` of the `microsoft365` entry in `managedMcpServers` is a tenant GUID, not `common`, `organizations` or `consumers`.
>
> Users still get the account picker in some cases, such as a failed silent sign-in or a guest or personal account. They also get it once they have disconnected Microsoft 365 on the device.
>
> Turning this off signs nobody out.

***

### Workspace

#### `strictPluginOnlyCustomization`

`enum[]` · Since 19.56994.0

**Block MCP servers from users’ and repositories’ Claude Code files.** Set to `["mcp"]` to stop the MCP servers that users and repositories add to Claude Code. Plugins’ servers still run.

Any of: `skills`, `agents`, `hooks`, `mcp`

> [accordion] More detail
>
> Only `["mcp"]` has an effect: Claude Code connects no server from a repository's `.mcp.json` or sub-agent files, or from a user's Claude Code files. Servers that users add in this app still connect.
>
> Having a server in `managedMcpServers` has the same effect until January 6, 2027, at the earliest. Before then, update all devices to a version with this key, then set it.
>
> Unless `parentSettingsBehavior: merge` is set, Claude Code managed settings usually take priority.
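>
> A minimal sketch, assuming every device already runs a version with this key. Remove the comments before use.
>
> ```jsonc
> {
>   "workspace": {
>     // Assumes all devices run 19.56994.0 or later. The value is a list, not a string.
>     "strictPluginOnlyCustomization": ["mcp"]
>   }
> }
> ```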

***

### Extensions

#### `isDesktopExtensionEnabled`

`boolean` · Default: `false` · Since 1.2581.0

**Allow desktop extensions.** Let Claude Desktop load desktop extensions (.dxt and .mcpb files). Unset: off in a third-party deployment, on otherwise.

> [accordion] More detail
>
> In a third-party deployment, turning this on loads extensions that are already installed. Users cannot install new ones.
>
> `false` also stops plugins' `.mcpb` bundles, including your organization's own. In a third-party deployment, leaving it unset does not stop them. Hooks still run, but cannot check actions through a stopped server. By default, those actions go ahead.

***

#### `isDesktopExtensionSignatureRequired`

`boolean` · Default: `false` · Since 1.2581.0

**Require signed extensions.** Reject desktop extensions that are not signed by a trusted publisher.

> [accordion] More detail
>
> `true` stops every plugin's `.mcpb` bundle, including signed ones. Hooks still run, but cannot check actions through a stopped server. By default, those actions go ahead.

***

## Telemetry & updates

### `deploymentOrganizationUuid`

`string` · Since 1.2581.0

**Organization UUID.** A UUID you generate. It tags telemetry so Anthropic support can find your events, and users’ local data is stored under it. It is not used for authentication.

[Admin Console](#the-works-with-column): Set automatically.

> [accordion] More detail
>
> If unset, the app uses the organization of your Anthropic sign-in, where the connection has one. Otherwise, local data is stored under a placeholder UUID shared with other unconfigured deployments. Telemetry is then tagged with a value the app derives from your connection settings, or with that placeholder.
>
> **Changing this value leaves data behind.** Sessions, skills and plugins stored under the previous value do not move to the new one.

***

### `disableEssentialTelemetry`

`boolean` · Default: `false` · Since 1.2581.0

**Block essential telemetry.** Stops crash, error, and performance reports to Anthropic.

[Guide for this setting](/docs/third-party/claude-desktop/telemetry#essential-telemetry)

> [accordion] More detail
>
> Reports include **error messages and stack traces**, **the process that crashed**, **startup failure reasons**, **performance timings**, and **version/OS metadata**. They carry a random install ID and organization ID (see `deploymentOrganizationUuid`). Turning this on also stops the app's product-usage analytics and Claude Code's error reports.
>
> Reports can also include:
>
> * a few settings, such as the inference provider
> * a one-way digest of a session ID
>
> The app sends no memory dumps. With this on, it only logs crashes.

***

### `disableNonessentialTelemetry`

`boolean` · Default: `false` · Since 1.2581.0

**Block nonessential telemetry.** Stops product-usage analytics (which contain no message content).

[Guide for this setting](/docs/third-party/claude-desktop/telemetry#non-essential-telemetry)

> [accordion] More detail
>
> The product-usage analytics come from the app and from Claude Code. Turning this on also stops Claude Code's error reports, its plugin auto-updates unless its settings allow them, and other nonessential requests to Anthropic.
>
> Applies only while the app runs in third-party mode. A user who chooses Claude.ai at sign-in can leave that mode. To prevent that, see `deploymentMode`.

***

### `disableNonessentialServices`

`boolean` · Default: `false` · Since 1.2581.0

**Block nonessential services.** Blocks connector and site icons, hosted previews, MCP Apps widgets, Linux spellcheck, and GitLab and Gerrit status. Blocked widgets show an error.

> [accordion] More detail
>
> With this on:
>
> * Artifacts still render locally, without online videos.
> * Excel files in the Code tab preview only through Claude’s workspace (the local VM).
> * Spellcheck underlines are off on Linux.
> * The Code tab’s pull request bar stops updating or adding GitLab merge requests and Gerrit changes. GitHub pull requests still show. Claude Code may still check GitLab or Gerrit unless Block nonessential telemetry is on.
>
> Windows still downloads a dictionary for a language it cannot check natively.
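>
> One possible combination, sketched for a deployment that keeps crash reports for support but blocks the nonessential traffic. The UUID is a placeholder. Remove the comments before use.
>
> ```jsonc
> {
>   // Placeholder: generate once and keep it, since changing it leaves data behind.
>   "deploymentOrganizationUuid": "<uuid-you-generate>",
>   // Keep the app's crash, error, and performance reports.
>   "disableEssentialTelemetry": false,
>   "disableNonessentialTelemetry": true,
>   "disableNonessentialServices": true
> }
> ```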

***

### OTLP

#### `otlpEndpoint`

`string` · Since 1.2581.0

**OTLP endpoint.** Where OpenTelemetry logs and metrics are sent. Leave blank to disable.

> [accordion] More detail
>
> Code sessions on an SSH host or in WSL send to this collector too. Their telemetry includes `process.owner` (the OS login name on the computer that runs the app) and, unless `endUserAttribution` is off, `enduser.id`.
>
> An SSH host must be able to reach the address. If the address is a loopback address, sessions over SSH send nothing to it.

***

#### `otlpProtocol`

`enum` · Default: `http/protobuf` · Since 1.2581.0

**OTLP protocol.** Transport protocol for the OpenTelemetry exporters.

One of: `http/protobuf` (default), `http/json`, `grpc`

> [accordion] More detail
>
> With `grpc`, some exports still go over HTTP to the same endpoint, such as the app's own events.
>
> Choose `grpc` only if your collector also accepts OTLP/HTTP at that address. Otherwise keep `http/protobuf` and point `otlpEndpoint` at the collector's OTLP/HTTP receiver, usually port 4318.
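>
> A minimal sketch that points the app at an OTLP/HTTP receiver. The hostname is hypothetical, and it assumes the collector listens on the usual port. Remove the comments before use.
>
> ```jsonc
> {
>   // Hypothetical collector. Not a loopback address, so SSH sessions can send to it.
>   "otlpEndpoint": "https://otel.example.com:4318",
>   "otlpProtocol": "http/protobuf"
> }
> ```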

***

#### `otlpHeaders`

`object: name → value` · Since 1.2581.0

**OTLP headers.** Static headers for routing and tenants only. No credentials here: use Collector authentication or the OTLP headers helper script.

***

#### `otlpAuthMode`

`enum` · Since 1.30096.1

**Collector authentication.** `inference-credential` sends a user’s bearer-token inference credential to the collector. Use it only for a collector you operate.

One of: `none`, `inference-credential`

> [accordion] More detail
>
> The credential can also make model requests as the user. For a collector you do not operate, use `otlpHeadersHelper` with a credential that can only send telemetry.
>
> The collector must accept the credential as issued. Some credentials are never sent, such as an AWS profile, a Google credentials file or a Claude Console sign-in. Telemetry then exports without the header, so use `otlpHeadersHelper` instead.

***

#### `otlpHeadersHelper`

string

Consent required (A value that a bootstrap server delivers applies only after the user approves it, unless machine-scoped device management set that server's address. The trustBootstrapDelivery key overrides that default. A value set in an MDM profile, the local configuration file or the Enterprise Admin Console needs no approval.)

Since 1.30096.1

**OTLP headers helper script.** Full path to a helper script that prints collector headers as JSON. They take priority over OTLP headers and Collector authentication.

> [accordion] More detail
>
> The app runs it with no arguments. Sample output: `{"Authorization": "Bearer …"}`.
>
> Chats, tasks, and Code sessions run it again as tokens rotate. If it fails, they send no telemetry until it works.
>
> For SSH and WSL sessions, and for any session that uses `grpc` or a `.ps1` file, the app runs it only once, at the start. If that run fails, telemetry is sent without the helper's headers, and so are the app's own events. On Windows, use an `.exe`, `.cmd`, or `.bat` file.
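
A minimal sketch of a helper for macOS or Linux that prints headers in the sample format. It assumes that another process keeps a telemetry-only token up to date in a file; the path `/etc/example/otlp-token` is hypothetical.

```python
#!/usr/bin/python3
import json
import sys
from pathlib import Path

# Hypothetical path. Assumption: another process rotates the token in this file.
TOKEN_PATH = Path("/etc/example/otlp-token")


def build_headers(token: str) -> str:
    """Return the collector headers as a single JSON object."""
    return json.dumps({"Authorization": f"Bearer {token.strip()}"})


if __name__ == "__main__":
    if TOKEN_PATH.is_file():
        # Read the file on every run so that a rotated token is picked up.
        print(build_headers(TOKEN_PATH.read_text(encoding="utf-8")))
    else:
        # Keep standard output free of anything that is not header JSON.
        print("token file not found", file=sys.stderr)
```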

***

#### `otlpResourceAttributes`

object: name → value · Since 1.5354.0

**Resource attributes.** Extra attributes to attach to every span, metric and log. An `enduser.id` set here takes priority over the signed-in user’s identity.

> [accordion] More detail
>
> `process.owner` (the OS login name) is always sent to your collector. Set it here to replace the value. A `service.name` set here applies to Code sessions only.

***

#### `usageTags`

object\[]

Beta (The feature that the key configures is in beta.)

Since 18.57950.0

**Tags.** Tags, such as `client`, that users add to projects and, if you allow it, to chats and sessions. The tags are meant for your collector or model provider.

> [accordion] Child attributes (5)
>
> **name** `string` *required*
>
> Up to 64 letters, digits, dots, hyphens and underscores. A tag named `client` is sent as `claude.project.client`, for chats and sessions too.
>
> **values** `string[]`
>
> Users pick one of these. If unset, they type any text.
>
> **required** `boolean`
>
> Users must fill in this tag to create a project.
>
> **chatsAndSessions** `enum` (default: off)
>
> Whether users can tag a chat or session outside a project.
>
> One of: `off` (default), `optional`, `required`
>
> **header** `string`
>
> If set, each model request that has the tag also carries its value in this header.
>
> > [accordion] More detail
> >
> > A request without the tag keeps the value that `inferenceCustomHeaders` gives the header. Code sessions that a launcher starts never send the tag in it.
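
A sketch of two tags, one with fixed values and one with free text. The values, the `cost_center` tag and the `X-Client` header are hypothetical.

```python
import json

usage_tags = [
    {
        "name": "client",
        "values": ["acme", "globex"],  # hypothetical choices
        "required": True,
        "chatsAndSessions": "optional",
        "header": "X-Client",  # hypothetical header name
    },
    {"name": "cost_center"},  # hypothetical; no values, so users type any text
]

print(json.dumps({"usageTags": usage_tags}, indent=2))
```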

***

#### `otlpDesktopLogLevel`

enum · Default: error · Since 1.9255.0

**Desktop telemetry export level.** Lowest level of the Claude Desktop application’s own events to export, separate from tasks and Code sessions. Unset: `error`.

One of: `off`, `error` (default), `warn`, `info`, `debug`

> [accordion] More detail
>
> Every level but `off` also sends `lam_vm_edr_extension_install_completed` each time the workspace VM reports that an endpoint security (EDR) package installed. Filter on the name to leave it out.
>
> At `off`, users also cannot rate Claude's responses.

***

#### `rateChatsEnabled`

boolean · Since 20.10192.0

**Rate chats.** Let users rate Claude’s responses in the Claude tab and send that feedback to your collector.

> [accordion] More detail
>
> Each rating is sent as `custom3p_reply_rated` and names the user as other events do. What the user typed is sent regardless of `otlpContentCapture`.

***

#### `otlpContentCapture`

enum\[] · Since 1.15962.0

**Content capture.** Content categories sent unredacted to your collector. `userPrompts` also sends Claude’s responses.

Any of: `userPrompts`, `assistantResponses`, `toolDetails`, `toolContent`, `rawApiBodies`

> [accordion] More detail
>
> * `userPrompts`: what users type, and Claude's responses
> * `assistantResponses`: Claude's responses
> * `toolDetails`: tool inputs, such as a web search query
> * `toolContent`: tool outputs, such as page text
> * `rawApiBodies`: request and response bodies
>
> To send prompts without responses, leave out `rawApiBodies`. Then set `OTEL_LOG_ASSISTANT_RESPONSES` to `0` in the `env` block of the highest-priority Claude Code managed settings, not a per-user Windows registry policy. Update all devices first: an older version still sends responses.
>
> Without `parentSettingsBehavior` set to `"merge"` in [those settings](https://claude.com/docs/third-party/claude-desktop/code#interaction-with-claude-code%E2%80%99s-own-managed-settings), Claude Code can drop Claude Desktop's restrictions.
>
> What users type in a rating is always sent.
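
Sending prompts without responses takes two separate configurations, sketched here side by side. Including `toolDetails` is an arbitrary choice for illustration, and writing the environment value as the string `"0"` is an assumption.

```python
import json

# Claude Desktop: leave out assistantResponses and rawApiBodies.
desktop_config = {
    # toolDetails is included only as an illustration.
    "otlpContentCapture": ["userPrompts", "toolDetails"],
}

# Highest-priority Claude Code managed settings.
claude_code_managed_settings = {
    # Assumption: environment values are written as strings.
    "env": {"OTEL_LOG_ASSISTANT_RESPONSES": "0"},
    # Without "merge", Claude Code can drop Claude Desktop's restrictions.
    "parentSettingsBehavior": "merge",
}

print(json.dumps(desktop_config, indent=2))
print(json.dumps(claude_code_managed_settings, indent=2))
```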

***

#### `otlpTracesEnabled`

boolean · Since 1.22209.0

**Export traces.** Also export OpenTelemetry traces to your collector.

> [accordion] More detail
>
> Has no effect without `otlpEndpoint`. With it set, this key alone decides whether tasks and Code sessions export traces. Unset or `false` keeps traces off even if a user's or a project's Claude Code settings, or managed settings, turn tracing on.

***

#### `otlpAttrMaxChars`

integer · Range: 256–15,000,000 · Since 2.31226.0

**Telemetry attribute length limit.** Maximum length, in characters, of captured content such as a raw API body. Unset: 61,440 in tasks and Code sessions.

> [accordion] More detail
>
> In tasks and Code sessions it applies to model responses, tool content and raw API bodies, not to user prompts.
>
> A truncated request body loses its newest messages. To capture whole bodies with `rawApiBodies`, set this just above your longest body, not at the maximum.
>
> Keep your collector's request size limit at a few times your longest body. A collector refuses an export over its limit, and every event in that export is lost.
>
> The Claude add-in for Microsoft 365 uses 4,000 when unset, and counts values above 32,000 as 32,000.
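
A rough sketch of the sizing advice above. The 10% headroom for "just above" and the factor of 4 for "a few times" are assumptions, not documented values.

```python
def size_limits(longest_body_chars: int) -> tuple:
    """Return (otlpAttrMaxChars, suggested collector request size limit)."""
    # Assumption: 10% headroom counts as "just above" the longest body.
    attr_max = longest_body_chars + longest_body_chars // 10
    # Clamp to the range that the key accepts.
    attr_max = min(max(attr_max, 256), 15_000_000)
    # Assumption: a factor of 4 counts as "a few times" the longest body.
    collector_limit = 4 * longest_body_chars
    return attr_max, collector_limit


print(size_limits(200_000))  # (220000, 800000)
```

The key counts characters, while a collector's limit may be in bytes, so text outside ASCII can call for a larger factor.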

***

### Auto update

#### `disableAutoUpdates`

boolean · Default: false · Since 1.2581.0

**Block auto-updates.** Stop Claude Desktop from fetching updates entirely (no time limit). You’ll need to push new versions yourself.

> [accordion] More detail
>
> When you install a newer version while Claude is open, the app shows a restart notice in the sidebar. To have Claude restart by itself if nobody restarts it, use `installedUpdateEnforcementEnabled`.
>
> On Windows the notice covers installs from the MSIX package, not the Microsoft Store version or the .exe installer. The switch to the newer version may end the tasks of other users signed in on that device.
>
> When an MDM profile that contains only app-behavior keys sets this key, the app ignores user or server values that could undo it. Set any such values you use in MDM. [See which](https://claude.com/docs/third-party/claude-desktop/mdm#update-keys-and-managed-precedence).

***

#### `installedUpdateEnforcementEnabled`

boolean · Since 3.6556.1

**Restart to apply installed updates.** With auto-updates blocked, Claude restarts itself to apply a newer version installed while it was open, and may stay closed.

> [accordion] More detail
>
> `installedUpdateEnforcementHours` sets the wait.
>
> * **Unset:** off in third-party deployments. Elsewhere it follows Anthropic's rollout, and `false` keeps it off.
> * **macOS:** outside third-party deployments, if the keychain is locked and the device is locked or idle, Claude closes instead of restarting.
> * **Windows:** Claude may not reopen, and other signed-in users' tasks may end.
> * If it stays closed, scheduled tasks and background work stop until a user opens it.

***

#### `installedUpdateEnforcementHours`

integer · Range: 1–72 · Since 3.6556.1

**Installed-update enforcement window.** Hours before Claude restarts for a newer version installed while it was open. Unset: Claude restarts after 72 hours, once the device is idle. Setting a number skips the idle wait.

> [accordion] More detail
>
> Applies only while `disableAutoUpdates` is on and the restart is on (see `installedUpdateEnforcementEnabled`).
>
> * Only time with the app open and the device awake counts.
> * Idle means 10 minutes without input. Where the system reports no idle time (some Wayland sessions), an unset key never restarts: set a number.
> * The restart waits while Claude is mid-task on the device.
> * On macOS with no number set, it also waits up to 72 hours while the keychain is locked.
>
> When an MDM profile that contains only app-behavior keys sets this key, the app ignores user or server values that could undo it. Set any such values you use in MDM. [See which](https://claude.com/docs/third-party/claude-desktop/mdm#update-keys-and-managed-precedence).
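
A sketch of a configuration for a third-party deployment that pushes new versions itself. The 24-hour window is an example value, and `window_applies` is a hypothetical helper that restates the condition above.

```python
import json

config = {
    "disableAutoUpdates": True,  # you push new versions yourself
    "installedUpdateEnforcementEnabled": True,  # unset means off in third-party deployments
    "installedUpdateEnforcementHours": 24,  # example value; a number skips the idle wait
}


def window_applies(cfg: dict) -> bool:
    """Hypothetical check for third-party deployments: both switches must be on."""
    updates_blocked = cfg.get("disableAutoUpdates", False)
    restart_on = cfg.get("installedUpdateEnforcementEnabled", False)
    return updates_blocked and restart_on


print(window_applies(config))  # True
print(json.dumps(config, indent=2))
```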

***

#### `autoUpdaterEnforcementHours`

integer · Range: 1–72 · Since 1.2581.0

**Auto-update enforcement window.** Hours before a downloaded update force-installs. Applies only when auto-updates are enabled. Unset: 72 hours.

> [accordion] More detail
>
> * **Unset:** after 72 hours the app restarts once the device is idle for 10 minutes. On macOS it also waits up to 72 hours while the keychain is locked.
> * **Any number, even 72:** the app restarts when time is up, even if the user is active.
>
> Both wait while Claude is mid-task on the device or the update server doesn't answer. On macOS, outside third-party deployments, if the keychain is still locked and the device is locked or idle, Claude closes instead of restarting.
>
> An update usually installs sooner, after 10 minutes with no window in use or task running.
>
> When an MDM profile that contains only app-behavior keys sets this key, the app ignores user or server values that could undo it. Set any such values you use in MDM. [See which](https://claude.com/docs/third-party/claude-desktop/mdm#update-keys-and-managed-precedence).

***

#### `autoUpdaterIdleRestartHours`

integer · Range: 1–72 · Since 18.57950.0

**Auto-update hold while Claude is in front.** Hours after download that a Claude window in front can hold back an update on an idle device. Unset: until the update force-installs.

> [accordion] More detail
>
> * Idle means 10 minutes without input, even if someone is reading or presenting.
> * A notification comes a minute before the restart. Input, device tasks, and unsaved work postpone it.
> * `1` restarts as soon as the device is idle, and `8` restarts after about 7 hours.
> * A number above `autoUpdaterEnforcementHours` has no effect.
>
> When an MDM profile that contains only app-behavior keys sets this key, the app ignores user or server values that could undo it. Set any such values you use in MDM. [See which](https://claude.com/docs/third-party/claude-desktop/mdm#update-keys-and-managed-precedence).

***

#### `updateViaUpdatesHost`

boolean · Default: false · Since 1.26832.0

**Check for updates on releases.claude.com.** Read the update feed from `releases.claude.com` so `api.anthropic.com` can stay blocked.

> [accordion] More detail
>
> The installer still downloads from `downloads.claude.ai`, so keep that host open.
>
> If an MDM profile sets `bootstrapUrl` to a `config.claude.com` URL and leaves `bootstrapEnabled` on, the app reads the feed from `releases.claude.com` regardless of this key. Turn this key on anyway: an older version reads the feed there only when the key is on.

***

#### `releaseChannel`

enum · Default: stable · Since 3.1623.0

**Release channel.** On Stable, devices take each release as it rolls out. On Staggered, they update less often, usually a week or more behind. Unset: Stable.

One of: `stable` (default), `staggered`

> [accordion] More detail
>
> `staggered` usually updates on Thursdays and is typically 7 to 14 days behind `stable`.
>
> * Devices on `staggered` get features and fixes, security fixes included, later than devices on `stable`.
> * Write the value in lowercase. A value that cannot be read, such as `Stable`, is read as `staggered`.
> * Users who sign in to Claude.ai follow `stable`, unless their organization manages Claude Desktop from the Admin Console.
> * No effect on Linux or Microsoft Store installs.
>
> When an MDM profile that contains only app-behavior keys sets this key, the app ignores user or server values that could undo it. Set any such values you use in MDM. [See which](https://claude.com/docs/third-party/claude-desktop/mdm#update-keys-and-managed-precedence).
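
A sketch of the auto-update keys used together, with a check for two mistakes described in this section: a channel value that is not lowercase, and an idle hold above the enforcement window. The hour values are examples, and `find_problems` is a hypothetical helper.

```python
config = {
    "releaseChannel": "staggered",
    "updateViaUpdatesHost": True,  # downloads.claude.ai must still be reachable
    "autoUpdaterEnforcementHours": 48,  # example value
    "autoUpdaterIdleRestartHours": 8,  # example value
}


def find_problems(cfg: dict) -> list:
    """Hypothetical pre-deployment check, not part of the app."""
    problems = []
    if cfg.get("releaseChannel", "stable") not in ("stable", "staggered"):
        problems.append("releaseChannel will be read as staggered")
    hold = cfg.get("autoUpdaterIdleRestartHours")
    # An unset enforcement window is 72 hours.
    if hold is not None and hold > cfg.get("autoUpdaterEnforcementHours", 72):
        problems.append("autoUpdaterIdleRestartHours has no effect")
    return problems


print(find_problems(config))  # []
print(find_problems({"releaseChannel": "Stable"}))
```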

***

### Configuration updates

#### `relaunchEnforcementHours`

integer · Default: 24 · Range: 0–336 · Since 1.40609.0

**Configuration relaunch window.** Hours users can keep working after a configuration change that needs a restart. 0: restart required at once. Unset: 24 hours.

> [accordion] More detail
>
> When the time is up, a restart dialog blocks the app. The app then restarts by itself after 2 minutes with no activity and no running task.
>
> When an MDM profile that sets more than app-behavior keys first reaches a running app, the restart dialog can show with no countdown.
>
> When an MDM profile that contains only app-behavior keys sets this key, the app ignores user or server values that could undo it. Set any such values you use in MDM. [See which](https://claude.com/docs/third-party/claude-desktop/mdm#update-keys-and-managed-precedence).

***

#### `configRecheckIntervalMinutes`

integer · Default: 10 · Range: 2–30 · Since 1.46388.1

**Configuration re-check interval.** Minutes between the running app’s checks for a changed managed configuration. Unset: 10 minutes.

> [accordion] More detail
>
> A change that needs a restart starts the `relaunchEnforcementHours` countdown.
>
> When an MDM profile that contains only app-behavior keys sets this key, the app ignores user or server values that could undo it. Set any such values you use in MDM. [See which](https://claude.com/docs/third-party/claude-desktop/mdm#update-keys-and-managed-precedence).
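
The re-check interval and the relaunch window add up. This sketch estimates the longest time from a change to the restart dialog, assuming the app stays open, the change is available to the device at once, and it arrives just after a check. The example values are arbitrary.

```python
from datetime import timedelta


def latest_dialog_delay(cfg: dict) -> timedelta:
    """Estimate the longest wait before the restart dialog blocks the app."""
    # Assumption: the change arrives just after a check, so a full interval passes.
    recheck = timedelta(minutes=cfg.get("configRecheckIntervalMinutes", 10))
    window = timedelta(hours=cfg.get("relaunchEnforcementHours", 24))
    return recheck + window


example = {"configRecheckIntervalMinutes": 5, "relaunchEnforcementHours": 8}
print(latest_dialog_delay(example))  # 8:05:00
print(latest_dialog_delay({}))  # 1 day, 0:10:00
```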

***

#### `disableLocalConfigCache`

boolean · Default: false

Admin Console only (Only the Enterprise Admin Console can set the key. Claude Desktop ignores it in an MDM profile, in the local configuration file and in a bootstrap server's response.)

Since 2.7032.0

**Keep only your organization ID and restrictions on disk.** Between launches, keep on disk only your organization ID and restrictions, not the organization’s name or anything you have allowed.

> [accordion] More detail
>
> While this is on, the app's crash reporting does not start on these devices. Error stack traces and performance timings still leave these devices unless `disableEssentialTelemetry` is on.
>
> A copy saved earlier is trimmed at the next launch that reaches the Admin Console.
>
> Only the Admin Console can set this key. A value from an MDM profile or a bootstrap server is ignored.

***

## Limits

### Session retention

#### `chatSessionRetentionDays`

integer · Range: 1–3,650 · Since 1.52386.0

**Chat retention period.** Delete chats, with their files, after this many days without activity. Unset: no deletion. Projects and memory stay.

> [accordion] More detail
>
> Applies only in third-party mode. Deletion can start soon after the app receives the period. Pinned sessions are deleted too. Opening a session or a project counts as use, except in older versions of the app.
>
> The app keeps, for example:
>
> * sessions running or on screen in the active window
> * chats and tasks of a project that was used in the period or has a scheduled task turned on
> * the runs of that scheduled task, but only while the project coordinator is on and can run
> * sessions under another computer login or organization ID
> * unlisted background tasks
> * a task's artifacts
>
> An unreadable value deletes nothing.
>
> To exempt people, set all three periods (chat, task and Code) to 3650 days in their configuration.

***

#### `taskSessionRetentionDays`

integer · Range: 1–3,650 · Since 1.52386.0

Before Claude Desktop 19.28495.0, this key's name is `coworkSessionRetentionDays`. Later versions read both names.

**Task retention period.** Delete tasks, with their uploads and outputs, after this many days without activity. Unset: no deletion. Projects and memory stay.

> [accordion] More detail
>
> Applies only in third-party mode. Deletion can start soon after the app receives the period. Pinned sessions are deleted too. Opening a session or a project counts as use, except in older versions of the app.
>
> The app keeps, for example:
>
> * sessions running or on screen in the active window
> * chats and tasks of a project that was used in the period or has a scheduled task turned on
> * the runs of that scheduled task, but only while the project coordinator is on and can run
> * sessions under another computer login or organization ID
> * unlisted background tasks
> * a task's artifacts
>
> An unreadable value deletes nothing.
>
> To exempt people, set all three periods (chat, task and Code) to 3650 days in their configuration.

***

#### `codeSessionRetentionDays`

integer · Range: 1–3,650 · Since 1.52386.0

**Code retention period.** Delete Code sessions and conversations after this many idle days. Unset: the app deletes none. Uncommitted work in a chosen folder is kept.

> [accordion] More detail
>
> Applies only in third-party mode. Deletion can start soon after the app receives the period. Pinned sessions are deleted too. Opening a session counts as use.
>
> `cleanupPeriodDays` in Claude Code's managed settings, or a value under 2 in a user's own settings, can delete conversations sooner, even if this key is unset. An unchanged worktree is deleted along with its Git-ignored files.
>
> The app keeps, for example:
>
> * sessions running or on screen
> * sessions under another computer login or organization ID
> * SSH and WSL sessions, unless `codeSessionRetentionIncludeSshAndWsl` is on
> * prompt history and shell snapshots
>
> An unreadable value deletes nothing.
>
> To exempt people, set all three periods (chat, task and Code) to 3650 days in their configuration.

***

#### `codeSessionRetentionIncludeSshAndWsl`

boolean · Since 18.19841.0

**Delete idle SSH and WSL Code sessions.** Permanently delete SSH and WSL Code sessions idle for the Code retention period plus 7 days. May end idle Claude Code on SSH hosts.

> [accordion] More detail
>
> Needs `codeSessionRetentionDays` set.
>
> * Expired sessions are deleted at once. Files on the host and in WSL stay, including transcripts. If the host has no transcript, the conversation is lost.
> * On a connected host, the app first ends Claude Code if it is idle as far as the app can tell, along with any work the app cannot see.
> * Known work (background commands, queued messages), or a failure to end Claude Code, delays deletion, usually until the period plus 37 days. After that, the work is stopped or lost, and Claude Code may still be running.
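
A sketch of the four retention keys together, plus the approximate deletion dates for an SSH or WSL session. The periods and the date are examples. Idle time counts from the session's last activity, or from when the app imported the session, whichever is later.

```python
from datetime import date, timedelta

# Example periods, in days.
config = {
    "chatSessionRetentionDays": 90,
    "taskSessionRetentionDays": 90,
    "codeSessionRetentionDays": 30,
    "codeSessionRetentionIncludeSshAndWsl": True,
}


def ssh_deletion_dates(last_active: date, period_days: int) -> tuple:
    """Return (normal, usual delayed) deletion dates for an SSH or WSL session."""
    # last_active is the last activity, or the import date if that is later.
    normal = last_active + timedelta(days=period_days + 7)
    delayed = last_active + timedelta(days=period_days + 37)
    return normal, delayed


normal, delayed = ssh_deletion_dates(
    date(2025, 1, 1), config["codeSessionRetentionDays"]
)
print(normal, delayed)  # 2025-02-07 2025-03-09
```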

***

### Token limits

#### `inferenceMaxTokensPerWindow`

integer · Range: 1 or more · Since 1.2581.0

**Max tokens per window.** Caps each user’s input and output tokens per window. Cached tokens do not count, so it does not cap your bill. Unset: no limit.

> [accordion] More detail
>
> Has no effect unless `inferenceTokenWindowHours` is also set. A user with two devices can have a separate count on each. When the limit stops Claude on a device, that device sends `custom3p_token_limit_reached` to your collector, which can alert an admin. This requires `otlpEndpoint` to be set and `otlpDesktopLogLevel` not to be `off`.

***

#### `inferenceTokenWindowHours`

integer · Range: 1–720 · Since 1.2581.0

**Token cap window.** Length of each token cap window, in hours. The count resets to zero when a window ends.

> [accordion] More detail
>
> Used with `inferenceMaxTokensPerWindow`. Each user's window starts the first time they use the app after their previous window ends. So 24 hours does not mean midnight to midnight.

***

#### `inferenceTokenWarningPercent`

integer · Range: 1–100 · Since 4.29.0

**Token limit warning.** Warn users once they have used this percent of their token limit. Unset: 75. At 100, the only warning comes at the limit.

> [accordion] More detail
>
> Has no effect unless `inferenceMaxTokensPerWindow` and `inferenceTokenWindowHours` are both set.
>
> Usage is counted each time Claude finishes a reply. One long-running request can reach the limit before the warning appears.
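
A simplified model of how the three token keys interact, not the app's implementation. `TokenWindow` and its return values are hypothetical, and the sketch treats the first finished reply as the first use that starts a window.

```python
from dataclasses import dataclass
from datetime import datetime, timedelta
from typing import Optional


@dataclass
class TokenWindow:
    """Hypothetical model of one user's count on one device."""

    max_tokens: int  # inferenceMaxTokensPerWindow
    window_hours: int  # inferenceTokenWindowHours
    warning_percent: int = 75  # inferenceTokenWarningPercent
    start: Optional[datetime] = None
    used: int = 0

    def record_reply(self, now: datetime, input_tokens: int, output_tokens: int) -> str:
        # A window starts at the first use of the app after the previous one ends.
        if self.start is None or now >= self.start + timedelta(hours=self.window_hours):
            self.start, self.used = now, 0
        # Pass uncached tokens only, because cached tokens do not count.
        self.used += input_tokens + output_tokens
        if self.used >= self.max_tokens:
            return "limit"
        if self.used * 100 >= self.max_tokens * self.warning_percent:
            return "warning"
        return "ok"


window = TokenWindow(max_tokens=1000, window_hours=24)
print(window.record_reply(datetime(2025, 1, 1, 9), 300, 200))  # ok
print(window.record_reply(datetime(2025, 1, 1, 10), 200, 100))  # warning
print(window.record_reply(datetime(2025, 1, 2, 14), 100, 100))  # ok
```

The third reply starts a new window at 14:00, not at midnight or at 09:00. A single large reply can also move the count from "ok" straight to "limit".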

***

## Appearance

### `endUserAttribution`

boolean · Since 1.25927.0

**End-user attribution.** Show the signed-in user’s identity in the app, add it to Claude’s system prompt, and send it to your OpenTelemetry collector as `enduser.id`.

> [accordion] More detail
>
> The identity comes from the user's sign-in, or is the OS login name when sign-in gives none. A static `enduser.id` in `otlpResourceAttributes` takes priority in telemetry, and is sent even when this setting is off.
>
> The `process.owner` attribute (the OS login name) is always sent. To replace it, set a static `process.owner` in `otlpResourceAttributes`.
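
The precedence rules for the two telemetry attributes can be sketched as follows. `identity_attributes` is a hypothetical function, and treating an unset `endUserAttribution` as on is an assumption.

```python
from typing import Optional


def identity_attributes(cfg: dict, signed_in: Optional[str], os_login: str) -> dict:
    """Hypothetical model of which identity values reach the collector."""
    static = cfg.get("otlpResourceAttributes", {})
    # Always sent; a static value replaces the OS login name.
    attrs = {"process.owner": static.get("process.owner", os_login)}
    if "enduser.id" in static:
        # A static value wins, even when attribution is off.
        attrs["enduser.id"] = static["enduser.id"]
    elif cfg.get("endUserAttribution") is not False:
        # Assumption: unset behaves like on.
        attrs["enduser.id"] = signed_in or os_login
    return attrs


print(identity_attributes({"endUserAttribution": False}, "ana@example.com", "ana"))
# {'process.owner': 'ana'}
```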

***

### `deploymentDisplayName`

string · Since 1.24012.0

**Deployment display name.** The name users see for your organization, for example in the sidebar and announcements. Unset: the inference provider’s name, or none.

[Admin Console](#the-works-with-column): Set automatically.

***

### `deploymentDisplaySubtitle`

string · Since 1.24012.0

**Deployment display subtitle.** Optional detail shown after the deployment display name in the account-menu header.

[Admin Console](#the-works-with-column): Not available.

***

### `deploymentLogo`

string · Since 5.11492.0

**Deployment logo.** A logo at the app’s bottom left, in place of the user’s initials, and in announcements. In Setup, choose an image. Unset: no logo.

[Admin Console](#the-works-with-column): Not available.

> [accordion] More detail
>
> * **Form:** `data:image/png;base64,` followed by the file's base64 text. Line breaks are ignored. A web address is not read.
> * **Size:** up to 32,768 characters (a file of about 24 KB) and up to 1,024 pixels a side.
> * **Shape:** a picture that is not square is cropped.
> * **MDM:** alone in a profile, or with app-behavior keys only, it leaves settings from other sources in force. Such a profile has the costs listed under `organizationAnnouncement`: read them first.
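
A minimal sketch that turns a PNG file into a value for this key and checks both limits. `logo_value` is a hypothetical helper.

```python
import base64
import struct

PREFIX = "data:image/png;base64,"
PNG_SIGNATURE = b"\x89PNG\r\n\x1a\n"


def logo_value(png: bytes) -> str:
    """Hypothetical helper: return a deploymentLogo value for PNG bytes."""
    if png[:8] != PNG_SIGNATURE:
        raise ValueError("not a PNG file")
    # The IHDR chunk stores width and height as big-endian 32-bit integers.
    width, height = struct.unpack(">II", png[16:24])
    if max(width, height) > 1024:
        raise ValueError("larger than 1,024 pixels a side")
    value = PREFIX + base64.b64encode(png).decode("ascii")
    if len(value) > 32_768:
        raise ValueError("longer than 32,768 characters")
    return value
```

Call it with the file's bytes, for example `logo_value(open("logo.png", "rb").read())`, and paste the result into the configuration.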

***

### `disableConfigDeprecationWarnings`

boolean · Since 1.40609.0

**Hide configuration deprecation warnings.** Hide the in-app warning that your configuration uses a deprecated field. A final reminder still shows in the 24 hours before the cut-off.

***

### `organizationAnnouncement`

object · Since 5.1231.0

**Organization announcement.** Shows everyone one message from your organization, which each person can close. Off unless set.

> [accordion] More detail
>
> It is signed “From” and your `deploymentDisplayName`, or “From your organization”.
>
> * **Shown again:** without an `id`, when `title` or `body` changes. With one, only when the `id` changes.
> * **Links:** write `[words](address)`, with an `http` or `https` address.
> * **Invalid or too long text:** nothing is shown, and the log says why.
> * **MDM:** alone in a profile, or with app-behavior keys only, it keeps other settings in force and wins over the console's message. Update all devices first. The first profile on a device blocks WSL (see `disableWslSessions`). Applied over a Setup configuration, the profile also takes Code's shell offline on macOS and Linux until Setup sets `allowedEgressHosts`.
> * **Admin Console:** a group's message keeps the organization's `id` and `placement` unless it sets its own.

> [accordion] Child attributes (4)
>
> **title** `string` *required*
>
> One line of plain text, up to 80 characters.
>
> **body** `string` *required*
>
> Markdown: paragraphs, bold, lists and links. Anything else shows as plain text or is left out. Up to 1,000 characters.
>
> **placement** `enum` (default: inline)
>
> A card on the start screens of Claude and Code (`inline`), or a dialog over the whole window (`modal`). Unset: the card.
>
> One of: `inline` (default), `modal`
>
> **id** `string`
>
> Optional. With an ID, people who closed the message see it again only when the ID changes.
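
A sketch of an announcement and of the rule for when a closed message is shown again. The text, link and `id` are hypothetical, and `shows_again` is an illustration, not the app's code.

```python
import json

# Hypothetical title, body, link and id.
announcement = {
    "title": "New usage policy",
    "body": "Please read the [policy](https://intranet.example.com/policy).",
    "placement": "inline",
    "id": "policy-v1",
}


def shows_again(closed: dict, current: dict) -> bool:
    """Illustration: does a person who closed `closed` see `current`?"""
    if "id" in current:
        return current["id"] != closed.get("id")
    return (current["title"], current["body"]) != (closed["title"], closed["body"])


# With an id, a wording fix does not bring the message back.
print(shows_again(announcement, {**announcement, "title": "Usage policy"}))  # False
print(json.dumps({"organizationAnnouncement": announcement}, indent=2))
```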

***

### `banner`

object · Since 1.7196.0

**Organization banner.** A persistent banner across the top of the app window after sign-in.

> [accordion] Child attributes (5)
>
> **enabled** `boolean`
>
> Turns the banner on. When false or unset, the other banner fields are ignored.
>
> **text** `string`
>
> Single line, truncated on overflow. Maximum 200 characters.
>
> **backgroundColor** `string` (default: #F5F5F5)
>
> Six-digit hex (#RRGGBB). Applied exactly as configured; not theme-adapted.
>
> **textColor** `string` (default: #000000)
>
> Six-digit hex (#RRGGBB). Applied exactly as configured; not theme-adapted.
>
> **linkUrl** `string`
>
> Optional HTTPS URL. The banner text becomes a link when set.
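
A sketch of a banner with a quick check of the limits listed above. The text, colors and link are hypothetical, and so is the `is_valid` helper.

```python
import json
import re

HEX_COLOR = re.compile(r"#[0-9A-Fa-f]{6}")

# Hypothetical text, colors and link.
banner = {
    "enabled": True,
    "text": "Internal use only. Read the data policy.",
    "backgroundColor": "#1F2937",
    "textColor": "#FFFFFF",
    "linkUrl": "https://intranet.example.com/data-policy",
}


def is_valid(b: dict) -> bool:
    """Hypothetical check of text length, color format and link scheme."""
    colors = (b.get("backgroundColor", "#F5F5F5"), b.get("textColor", "#000000"))
    return (
        len(b.get("text", "")) <= 200
        and all(HEX_COLOR.fullmatch(color) for color in colors)
        and b.get("linkUrl", "https://").startswith("https://")
    )


print(is_valid(banner))  # True
print(json.dumps({"banner": banner}, indent=2))
```

Because the colors are not adapted to the theme, set both so the text stays readable.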

***

### `sessionStatusLine`

object

Consent required (A value that a bootstrap server delivers applies only after the user approves it, unless machine-scoped device management set that server's address. The trustBootstrapDelivery key overrides that default. A value set in an MDM profile, the local configuration file or the Enterprise Admin Console needs no approval.)

Since 4.4212.0

**Status line.** Claude runs this program and shows the first line it prints above the message box. Off unless set.

[Guide for this setting](/docs/third-party/claude-desktop/status-line)

> [accordion] More detail
>
> * **Runs:** on the user's device, as the signed-in user, whenever a session opens, a turn ends or its result arrives, the app regains focus, or the model changes.
> * **Input:** one JSON line on standard input: `{"session_id": "…", "model": {"id": "…", "display_name": "…"}, "cost": {"total_cost_usd": 1.24}}`. `cost` holds only the session's estimated cost in USD, while `inferenceModelPricingEnabled` is on, and is for display only. Fields with no value are left out, so no `cost` means no estimate, not 0. Do not build a file path from these values.
> * **Output:** Claude shows the first non-empty line, up to 200 characters. ANSI codes 31 to 36 and 91 to 96 set the color.
> * **Limits:** 10 seconds and 64 KiB of output. Past either, Claude stops the program.

> [accordion] Child attributes (2)
>
> **command** `string` *required*
>
> Full local path to the program or executable script.
>
> > [accordion] More detail
> >
> > Users must not be able to change the file.
> >
> > * **macOS and Linux:** a program, or an executable script that starts with `#!`. The file and every parent folder must be owned by root and not writable by group or others. It cannot be under `/home`, `/net` or `/Volumes`.
> > * **Windows:** an `.exe`, `.ps1`, `.cmd` or `.bat` file. It must be under a Program Files folder on the Windows drive.
> >
> > Otherwise it does not run, and the log says why.
> >
> > Claude does not check the interpreter on a `#!` line, so keep that out of users' reach too. An interpreter can also load code from the user's folders. Start Python isolated (for example `#!/usr/bin/python3 -I`) or use a compiled program.
>
> **platformOverrides** `object`
>
> Set a different program for Windows, macOS or Linux. Devices on a system you leave out run the setting’s own program.
>
> > [accordion] More detail
> >
> > Under `win32`, `darwin` or `linux`, give that operating system's `command`. Set the setting's own `command` too, even if all three systems have one.
> >
> > * A path under `win32` starts with a drive letter. A path under `darwin` or `linux` has no drive letter and no backslash.
> > * A path in the wrong form, or an unknown name such as `windows`, turns the status line off on every operating system.
> > * An older version rejects the whole setting if this is present, and shows no status line. Add it only after all devices are updated.
> > * In the Admin Console, a group that sets only `command` keeps the organization's programs here, and devices on those systems run them, not the group's. To change one, also set that system's `command` in the group.
>
> > [accordion] Child attributes (3)
> >
> > **platformOverrides.win32** `object: name → value`
> >
> > On Windows, Claude runs this program in place of the program above.
> >
> > **platformOverrides.darwin** `object: name → value`
> >
> > On macOS, Claude runs this program in place of the program above.
> >
> > **platformOverrides.linux** `object: name → value`
> >
> > On Linux, Claude runs this program in place of the program above.
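
A minimal sketch of a status line script for macOS or Linux that reads the input line and prints the model name and, when present, the estimated cost. The fallback name, the separator and the color are arbitrary choices.

```python
#!/usr/bin/python3 -I
import json
import sys


def render(payload: dict) -> str:
    """Build the line to show above the message box."""
    # "Claude" is an arbitrary fallback: fields with no value are left out.
    parts = [payload.get("model", {}).get("display_name", "Claude")]
    cost = payload.get("cost", {}).get("total_cost_usd")
    # A missing cost means no estimate, not 0, so show nothing for it.
    if cost is not None:
        parts.append(f"${cost:.2f}")
    # ANSI code 36 (cyan) is in the supported range of 31 to 36.
    return "\033[36m" + " | ".join(parts)


if __name__ == "__main__":
    # One JSON line arrives on standard input.
    print(render(json.loads(sys.stdin.readline().strip() or "{}")))
```

With hypothetical paths, the matching setting might be `{"command": "/opt/example/status-line.py", "platformOverrides": {"win32": {"command": "C:\\Program Files\\Example\\status-line.exe"}}}`. The script and its parent folders must meet the ownership rules listed for `command`.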

***

### Feature discovery

#### `disableFeatureDiscovery`

boolean · Default: false · Since 1.21459.0

**Hide feature announcements.** Hide unprompted feature announcements: the “What’s new” nudge after an update and new-feature tips. Users can still open release notes.

> [accordion] More detail
>
> In Claude Desktop, this also skips the first-start question about a new user's role, and the guided setup of plugins and connectors that follows it. Users can still start the guided setup with `/setup-claude`.

***

## Plugins

### `allowedPluginMarketplaces`

object\[] · Since 1.17377.1

**Plugin marketplaces.** Git repositories or hosted `marketplace.json` files shown as plugin marketplaces on Claude Desktop’s Plugins page.
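
A sketch of two entries that use this key's child attributes: a private GitHub repository with per-plugin installation, and a public Git remote pinned for automatic installs. The repository, URL, marketplace name and plugin name are hypothetical, and the commit SHA is a placeholder to replace.

```python
import json

marketplaces = [
    {
        "source": "github",
        "repo": "example-org/claude-plugins",  # hypothetical private repository
        "expectedName": "example-plugins",  # hypothetical manifest name
        "credentialKind": "userGit",
        "installationPreference": "by_plugin",
        # Hypothetical plugin name; "*" covers all the others.
        "plugins": {"style-guide": "required", "*": "available"},
    },
    {
        "source": "git",
        "url": "https://git.example.com/tools/plugins.git",  # hypothetical public remote
        # Placeholder: auto_install on a public host needs a full commit SHA.
        "ref": "<full-commit-sha>",
        "installationPreference": "auto_install",
    },
]

print(json.dumps({"allowedPluginMarketplaces": marketplaces}, indent=2))
```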

> [accordion] Child attributes
>
> **expectedName** `string`
>
> Rejects the marketplace if its manifest name differs.
>
> > [accordion] More detail
> >
> > Also use it to move a marketplace. A change to an entry's `url`, `repo` or `path` (not `ref`) counts as removing the marketplace, which uninstalls the plugins that users installed from it.
> >
> > To avoid that, set the new entry's `expectedName` to the old marketplace's manifest name, in the same change that removes the old entry. Match the letter case and leave it set. Plugins that the new marketplace holds under the same names then normally stay installed. [Move a marketplace to a new source](https://claude.com/docs/third-party/claude-desktop/extensions#move-a-marketplace-to-a-new-source) lists the exceptions.
>
> **installationPreference** `enum`
>
> Whether users install plugins themselves or get them automatically.
>
> One of: `available`, `auto_install`, `required`, `by_plugin`
>
> > [accordion] More detail
> >
> > * **Available** (`available`, default): users add plugins themselves.
> > * **Added by default** (`auto_install`): installs the plugins, including ones added later. A plugin that was removed stays removed.
> > * **Required** (`required`): reinstalls the plugins at every sync.
> > * **Set for each plugin** (`by_plugin`): uses the values in `plugins`.
> >
> > On a public host, `auto_install` and `required` need a pin: a full commit SHA in `ref`, or `manifestSha256` for `url`. Private repositories with a credential need no pin, nor do four marketplaces that Anthropic curates when they have no `ref`.
>
> **plugins** `object: name → value`
>
> Sets the installation preference for individual plugins. Use `*` as the name for all the others.
>
> > [accordion] More detail
> >
> > Works only with `installationPreference` at `by_plugin`. Otherwise the entry is dropped.
> >
> > Use the names in `marketplace.json`, capitals included. Values: `available`, `auto_install`, `required`, and `not_available`, which hides a plugin and stops it for users who have it. Plugins that no name or `*` covers are available, unless your own server marks them.
> >
> > Update all devices first: an older version adds no plugins and keeps those it has.
>
> **credentialHelper** `string`
>
> Consent required (A value that a bootstrap server delivers applies only after the user approves it, unless machine-scoped device management set that server's address. The trustBootstrapDelivery key overrides that default. A value set in an MDM profile, the local configuration file or the Enterprise Admin Console needs no approval.)
>
> Executable that prints the access token to send.
>
> > [accordion] More detail
> >
> > The helper script prints a token. It is sent as the Git password for user `x-access-token`, which GitHub, GitLab and Azure DevOps accept. For `url` sources it is sent as `Authorization: Bearer`.
> >
> > [Marketplace credentials](https://claude.com/docs/third-party/claude-desktop/extensions#marketplace-credentials) lists other forms, for hosts that need a username or for custom HTTP headers.
>
> > [tab] github
> >
> > Applies when `source` is `github`. The in-app configuration window calls it **GitHub**.
> >
> > **source** `string` *required*
> >
> > Where the marketplace comes from: a GitHub repository (set `repo`), a Git remote (set `url`) or a hosted `marketplace.json` file (set `url`).
> >
> > Must be: `github`
> >
> > **repo** `string` *required*
> >
> > GitHub repository in owner/repo form. Case-insensitive.
> >
> > **ref** `string`
> >
> > Commit SHA, branch, or tag. Leave empty to follow the default branch. Some automatic installs need a full SHA.
> >
> > **path** `string`
> >
> > Folder within the repository that contains the marketplace, when it isn’t at the root.
> >
> > **credentialKind** `enum`
> >
> > The credential sent with each fetch: nothing (when unset), the user’s Git credential, a helper script’s output, or the gateway or bootstrap credential (`url` sources only).
> >
> > One of: `anonymous`, `userGit`, `credentialHelper`
>
> > [tab] git
> >
> > Applies when `source` is `git`. The in-app configuration window calls it **Git URL**.
> >
> > **source** `string` *required*
> >
> > Where the marketplace comes from: a GitHub repository (set `repo`), a Git remote (set `url`) or a hosted `marketplace.json` file (set `url`).
> >
> > Must be: `git`
> >
> > **url** `string` *required*
> >
> > HTTPS Git remote of the marketplace repository (git), or direct HTTPS URL of a hosted marketplace.json file (url).
> >
> > > [accordion] More detail
> > >
> > > For a `url` source, `marketplace.json` lists each plugin as an `archive`: a zip `url` plus its `sha256`. [Host the marketplace over HTTPS](https://claude.com/docs/third-party/claude-desktop/extensions#host-the-marketplace-over-https-instead-of-git) has an example.
> > >
> > > * Archives must be on the same origin as the manifest. Open that host on your firewall. A credential is sent only to it.
> > > * With `credentialKind` set to `inferenceCredential`, the manifest must be on your gateway's or bootstrap server's origin.
> >
> > **ref** `string`
> >
> > Commit SHA, branch, or tag. Leave empty to follow the default branch. Some automatic installs need a full SHA.
> >
> > **path** `string`
> >
> > Folder within the repository that contains the marketplace, when it isn’t at the root.
> >
> > **credentialKind** `enum`
> >
> > The credential sent with each fetch: nothing (when unset), the user’s Git credential, a helper script’s output, or the gateway or bootstrap credential (`url` sources only).
> >
> > One of: `anonymous`, `userGit`, `credentialHelper`
>
> > [tab] url
> >
> > Applies when `source` is `url`. The in-app configuration window calls it **Marketplace URL**.
> >
> > **source** `string` *required*
> >
> > Where the marketplace comes from: a GitHub repository (set `repo`), a Git remote (set `url`) or a hosted `marketplace.json` file (set `url`).
> >
> > Must be: `url`
> >
> > **url** `string` *required*
> >
> > HTTPS Git remote of the marketplace repository (git), or direct HTTPS URL of a hosted marketplace.json file (url).
> >
> > > [accordion] More detail
> > >
> > > For a `url` source, `marketplace.json` lists each plugin as an `archive`: a zip `url` plus its `sha256`. [Host the marketplace over HTTPS](https://claude.com/docs/third-party/claude-desktop/extensions#host-the-marketplace-over-https-instead-of-git) has an example.
> > >
> > > * Archives must be on the same origin as the manifest. Open that host on your firewall. A credential is sent only to it.
> > > * With `credentialKind` set to `inferenceCredential`, the manifest must be on your gateway's or bootstrap server's origin.
> >
> > **manifestSha256** `string`
> >
> > SHA-256 of the marketplace.json to accept (url sources). Any other file is refused. Public hosts need it to install automatically.
> >
> > **credentialKind** `enum`
> >
> > The credential sent with each fetch: nothing (when unset), the user’s Git credential, a helper script’s output, or the gateway or bootstrap credential (`url` sources only).
> >
> > One of: `anonymous`, `userGit`, `credentialHelper`, `inferenceCredential`
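
The following sketch shows how two pinned entries might look: a `github` source pinned by commit SHA and a `url` source pinned by manifest hash. It assumes the entries sit in a list under `allowedPluginMarketplaces` and that `manifestSha256` takes a hexadecimal digest. The repository, host, plugin name, SHA, and manifest bytes are all hypothetical, and the sketch may omit other attributes that your entries need.

```python
import hashlib
import json

# Hypothetical manifest content. Hash the exact bytes that your host serves.
manifest_bytes = b'{"plugins": []}'

github_entry = {
    "source": "github",
    "repo": "example-org/plugins",  # hypothetical repository
    # Placeholder for a full 40-character commit SHA, which acts as the pin.
    "ref": "0123456789abcdef0123456789abcdef01234567",
    # `plugins` works only with `by_plugin`.
    "installationPreference": "by_plugin",
    # "code-review" is a hypothetical plugin name; "*" covers the others.
    "plugins": {"code-review": "required", "*": "available"},
}

url_entry = {
    "source": "url",
    "url": "https://plugins.example.com/marketplace.json",  # hypothetical host
    # Assumption: the key takes the digest in hexadecimal form.
    "manifestSha256": hashlib.sha256(manifest_bytes).hexdigest(),
    "credentialKind": "anonymous",
}

# Assumption: the entries form a list under this key.
config = {"allowedPluginMarketplaces": [github_entry, url_entry]}
print(json.dumps(config, indent=2))
```

Because any other file is refused, each change to a pinned `marketplace.json` needs a new `manifestSha256` value.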

***

### `orgPluginSettings`

object\[]

Since 1.8089.0

**Organization plugin settings.** Locks tool permissions on the MCP servers that plugins provide.

> [accordion] More detail
>
> * If a `managedMcpServers` entry covers the same server (matched by URL, otherwise by name), the entry here is ignored. Put the locks in that entry's `toolPolicy` instead. On an operating system where that local (`stdio`) entry has no `command`, the entry here applies.
> * Update all devices first: an older version ignores this list and enforces no locks.
> * Unless `parentSettingsBehavior: merge` is set, Claude Code managed settings usually take precedence.

> [accordion] Child attributes (2)
>
> **serverName** `string` *required*
>
> Name of the plugin-delivered MCP server this policy applies to, as the plugin declares it, capitals included.
>
> **tools** `object[]`
>
> Per-tool approval locks for this server. If a tool has no lock here, a plugin’s own code can call it without approval.
>
> > [accordion] Child attributes (2)
> >
> > **tools.toolName** `string` *required*
> >
> > MCP tool name as the server reports it.
> >
> > **tools.permission** `enum` *required*
> >
> > Locks approval for this tool. Both `ask` and `blocked` stop plugins’ own calls, except calls to SSH hosts. Hooks behave differently: some need `allow`.
> >
> > One of: `allow`, `ask`, `blocked`
> >
> > > [accordion] More detail
> > >
> > > `blocked` stops an `mcp_tool` hook's call to a server that the app serves itself, such as most servers in the org-plugins folder. In SSH sessions, `ask` or a missing entry can also stop the call. In local sessions, neither `ask` nor a missing entry stops it on any plugin server. No value stops a hook's call to an SSH host's server or to a plugin server that Claude Code runs. When a hook's call is stopped, the action that the hook guards can still run.
> > >
> > > On a plugin server that Claude Code runs, `allow` removes the prompt only in the Claude tab, in Manual mode. It covers that name in every plugin from `allowedPluginMarketplaces`, at any address that `allowedPluginMcpServers` admits. A wildcard `ask` or `blocked` outranks it. Users are still asked in Code, and where a device's own Claude Code settings replace the plugin server lists.
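
A minimal sketch of one `orgPluginSettings` entry, built from the child attributes above. The server name and tool names are hypothetical; use the names that your plugin declares and its server reports.

```python
import json

# The three values that `tools.permission` accepts.
PERMISSIONS = {"allow", "ask", "blocked"}

# Hypothetical tool names mapped to the lock for each one.
locks = {
    "search_issues": "allow",
    "create_issue": "ask",
    "delete_issue": "blocked",
}

invalid = set(locks.values()) - PERMISSIONS
if invalid:
    raise ValueError(f"unknown permission values: {sorted(invalid)}")

config = {
    "orgPluginSettings": [
        {
            # Hypothetical name; capitals must match the plugin's declaration.
            "serverName": "IssueTracker",
            "tools": [
                {"toolName": tool, "permission": permission}
                for tool, permission in locks.items()
            ],
        }
    ]
}
print(json.dumps(config, indent=2))
```

This key lists tools as objects with `toolName` and `permission`, while a `toolPolicy` maps each tool name directly to its value.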

***

## Source

### Bootstrap

#### `bootstrapEnabled`

boolean

Default: true

MDM only (You can set the key only in an MDM profile or the local configuration file. Claude Desktop ignores it in a bootstrap server's response. Where a key's description says MDM profile only, you cannot set the key in the local configuration file either.)

Since 1.10628.0

**Use bootstrap config.** Fetch and apply settings from the bootstrap config URL at launch. Turn off to keep the URL saved but skip the fetch.

[Admin Console](#the-works-with-column): Not available.

***

#### `bootstrapUrl`

string

MDM only

Since 1.10628.0

**Bootstrap config URL.** HTTPS endpoint that returns a per-user JSON config overlay. Values from the response override local settings and become read-only.

[Admin Console](#the-works-with-column): Not available.

***

#### `bootstrapOidc`

object

MDM only

Since 1.10628.0

**Bootstrap OIDC parameters.** Your organization’s OpenID Connect identity provider. The user’s token from a browser sign-in is sent as Bearer to the bootstrap server.

[Guide for this setting](/docs/third-party/claude-desktop/bootstrap)

[Admin Console](#the-works-with-column): Not available.

> [accordion] More detail
>
> When unset, the bootstrap sign-in uses a device code on the bootstrap server's own origin.
>
> In an MDM profile, write this key as one JSON string. Separate values such as `bootstrapOidc.clientId` do not work: the app silently uses the device-code sign-in instead.

> [accordion] Child attributes (8)
>
> **clientId** `string` *required*
>
> OAuth client ID of the desktop app registration at your identity provider (public client, PKCE).
>
> **issuer** `string`
>
> HTTPS issuer with OIDC discovery. Set this, or set the authorization and token URLs instead.
>
> > [accordion] More detail
> >
> > Enter your identity provider's discovery URL without `/.well-known/openid-configuration`. End it with a slash if the `issuer` value in the discovery document ends with a slash.
>
> **authorizationUrl** `string`
>
> HTTPS authorization endpoint. Used with the token URL when no issuer is set.
>
> **tokenUrl** `string`
>
> HTTPS token endpoint. Used with the authorization URL when no issuer is set.
>
> **scopes** `string`
>
> Space-separated OAuth scopes. The token’s audience must match what your bootstrap server validates.
>
> **redirectPort** `integer`
>
> Fixed loopback port for the sign-in redirect. Leave unset to use a free port each time.
>
> > [accordion] More detail
> >
> > Leave unset for Entra ID, which accepts any loopback port. Set it for an identity provider that requires an exact port match, such as Okta. Register `http://127.0.0.1:<port>/callback` there, or `http://localhost:<port>/callback` if `redirectHost` is `localhost`.
>
> **redirectHost** `enum`
>
> Host of the loopback redirect URI. Use `localhost` only if your identity provider’s registered redirect URI specifies it.
>
> One of: `127.0.0.1`, `localhost`
>
> **additionalRedirectReferrerHosts** `string`
>
> Space-separated hostnames also accepted as the referrer of the sign-in callback, besides the authorization URL’s host.
>
> > [accordion] More detail
> >
> > If the app rejects the sign-in callback because of its referrer, the app log names the rejected host. Add that hostname here.
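
Because an MDM profile needs this key as one JSON string, it can help to generate the value instead of escaping it by hand. This sketch assumes an identity provider that requires an exact port match. The client ID, issuer, scopes, and port are hypothetical.

```python
import json

oidc = {
    "clientId": "example-desktop-client",  # hypothetical public client ID
    # Hypothetical issuer, without /.well-known/openid-configuration.
    "issuer": "https://idp.example.com",
    "scopes": "openid profile",  # example scopes, separated by spaces
    "redirectPort": 53682,  # hypothetical fixed loopback port
    "redirectHost": "127.0.0.1",
}

# The redirect URI to register at the identity provider.
redirect_uri = f"http://{oidc['redirectHost']}:{oidc['redirectPort']}/callback"

# The whole object becomes a single string value for the MDM profile.
mdm_value = json.dumps(oidc, separators=(",", ":"))

print(redirect_uri)  # http://127.0.0.1:53682/callback
print(mdm_value)
```

Use the printed string as the value of `bootstrapOidc`, escaped as your profile format requires.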

***

#### `bootstrapHeaders`

object: name → value

MDM only

Since 1.32885.1

**Bootstrap request headers.** HTTP headers sent on every bootstrap config fetch. Use this instead of embedding `user:pass@` in the URL.

[Guide for this setting](/docs/third-party/claude-desktop/bootstrap)

[Admin Console](#the-works-with-column): Not available.

> [accordion] More detail
>
> If `bootstrapOidc` is unset, the app treats these headers as sufficient authentication and requires no per-user sign-in for the bootstrap fetch.
>
> These headers, and those of `bootstrapHeadersHelper`, also go to a plugin marketplace on this server's own origin, if its `allowedPluginMarketplaces` entry sets `credentialKind: "inferenceCredential"`.
>
> Header values are masked in diagnostics and telemetry.
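
One way to move `user:pass@` out of the URL is to send the same credentials as an HTTP Basic `Authorization` header. This is a sketch, assuming your bootstrap server accepts Basic authentication. The URL and credentials are placeholders.

```python
import base64
import json

user, password = "user", "pass"  # placeholder credentials

# HTTP Basic authentication: base64 of "user:password".
# Assumption: the bootstrap server accepts this scheme.
encoded = base64.b64encode(f"{user}:{password}".encode("utf-8")).decode("ascii")

config = {
    "bootstrapEnabled": True,
    # Hypothetical endpoint, with no credentials in the URL.
    "bootstrapUrl": "https://bootstrap.example.com/config",
    "bootstrapHeaders": {"Authorization": f"Basic {encoded}"},
}
print(json.dumps(config, indent=2))
```

With `bootstrapOidc` unset, as here, the app treats these headers as sufficient authentication and requires no per-user sign-in for the bootstrap fetch.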

***

#### `bootstrapHeadersHelper`

string

MDM only

Since 1.32885.1

**Bootstrap headers helper script.** Absolute path to an executable that prints a JSON object of bootstrap request headers. Merged over the static headers; the helper wins.

[Guide for this setting](/docs/third-party/claude-desktop/bootstrap)

[Admin Console](#the-works-with-column): Not available.

> [accordion] More detail
>
> Example output: `{"Authorization": "Bearer …"}`. The app runs the helper script with no arguments and reuses its output for a few minutes.
>
> If `bootstrapOidc` is unset, the app treats these headers as sufficient authentication and requires no per-user sign-in for the bootstrap fetch. If a per-user sign-in also runs, its token takes priority for the `Authorization` header.
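
A minimal sketch of such a helper script, which takes no arguments and prints one JSON object. The `fetch_token` function and the `EXAMPLE_BOOTSTRAP_TOKEN` variable are hypothetical stand-ins for your own secret store.

```python
#!/usr/bin/env python3
import json
import os


def fetch_token() -> str:
    # Hypothetical lookup: replace with a call to your secret store.
    return os.environ.get("EXAMPLE_BOOTSTRAP_TOKEN", "placeholder-token")


def build_headers(token: str) -> dict:
    # The app expects a JSON object of header names and values.
    return {"Authorization": f"Bearer {token}"}


if __name__ == "__main__":
    # Print only the JSON object to standard output.
    print(json.dumps(build_headers(fetch_token())))
```

Make the file executable and set `bootstrapHeadersHelper` to its absolute path. Because the app reuses the output for a few minutes, the token should stay valid at least that long.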

***

#### `trustBootstrapDelivery`

boolean

MDM only

Since 1.26832.0

**Trust bootstrap-delivered settings.** Skip the consent prompt for settings that the bootstrap server delivers. When the key is unset, the prompt is skipped only if machine-wide device management set the server's URL.

[Guide for this setting](/docs/third-party/claude-desktop/bootstrap#keys-that-require-user-consent)

[Admin Console](#the-works-with-column): Not available.

> [accordion] More detail
>
> The prompt covers settings such as sign-in addresses, inference endpoints, helper scripts, and connectors.
>
> If a machine-wide device management profile sets `bootstrapUrl`, users are asked only if this key is `false`.
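
The key has three states, so the outcome can be easier to read as a small function. This is a sketch of the rules as described here, not the app's code, and the function and parameter names are hypothetical.

```python
from typing import Optional


def user_is_asked(trust: Optional[bool], url_set_machine_wide: bool) -> bool:
    """Hypothetical model of the consent prompt. `trust` is None when unset."""
    if trust is None:
        # Unset: skip the prompt only for a machine-wide bootstrapUrl.
        return not url_set_machine_wide
    # An explicit value overrides the default in either direction.
    return not trust


print(user_is_asked(None, True))   # False
print(user_is_asked(None, False))  # True
print(user_is_asked(False, True))  # True
print(user_is_asked(True, False))  # False
```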

***

## Labels and badges

### Entry labels

The labels under a key start with its type and, where one is recorded, its default, and end with the Claude Desktop version that added the key. Between those, a label appears only where the key differs from most keys.

* **No MDM only or Admin Console only label**: You can set the key in an MDM profile or the local configuration file, or return it from a bootstrap server.
* **MDM only**: You can set the key only in an MDM profile or the local configuration file. Claude Desktop ignores it in a bootstrap server's response. Where a key's description says MDM profile only, you cannot set the key in the local configuration file either. [Read more](/docs/third-party/claude-desktop/bootstrap#response-schema).
* **Admin Console only**: Only the Enterprise Admin Console can set the key. Claude Desktop ignores it in an MDM profile, in the local configuration file and in a bootstrap server's response. [Read more](/docs/third-party/claude-desktop/admin-console).
* **Beta**: The feature that the key configures is in beta.
* **Deprecated**: On third-party deployments Claude Desktop no longer reads the key and ignores any value set for it. Remove it from your configuration.
* **Consent required**: A value that a bootstrap server delivers applies only after the user approves it, unless machine-scoped device management set that server's address. The `trustBootstrapDelivery` key overrides that default. A value set in an MDM profile, the local configuration file or the Enterprise Admin Console needs no approval. [Read more](/docs/third-party/claude-desktop/bootstrap#keys-that-require-user-consent).
* **Origin-pinned**: A URL that a bootstrap server delivers must share the origin of `bootstrapUrl`, or Claude Desktop drops it. The limit is lifted when `bootstrapOidc` is set, and it does not apply to a value set in an MDM profile, the local configuration file or the Enterprise Admin Console. [Read more](/docs/third-party/claude-desktop/bootstrap#origin-pinning).
* **required**: The object or list entry that holds this field is not valid without it. Depending on the key, Claude Desktop then drops that entry alone, treats the key as unset, or applies a restrictive value in its place.
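
The **Origin-pinned** rule can be sketched as follows, assuming "origin" has its usual web meaning of scheme, host, and port. The function names and URLs are hypothetical, and the app's own check may differ in detail.

```python
from urllib.parse import urlsplit

DEFAULT_PORTS = {"http": 80, "https": 443}


def origin(url: str) -> tuple:
    # Assumption: an origin is the scheme, host, and port of the URL.
    parts = urlsplit(url)
    return parts.scheme, parts.hostname, parts.port or DEFAULT_PORTS.get(parts.scheme)


def url_is_kept(url: str, bootstrap_url: str,
                from_bootstrap: bool, oidc_set: bool) -> bool:
    """Hypothetical model of origin pinning."""
    if not from_bootstrap or oidc_set:
        return True  # the limit does not apply
    return origin(url) == origin(bootstrap_url)


bootstrap = "https://config.example.com/bootstrap"  # hypothetical URL
print(url_is_kept("https://config.example.com/v1", bootstrap, True, False))  # True
print(url_is_kept("https://other.example.com/v1", bootstrap, True, False))   # False
print(url_is_kept("https://other.example.com/v1", bootstrap, True, True))    # True
```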

### The Works with column

Unless a label in its entry says otherwise, a key can be set in an MDM profile or the local configuration file, or returned from a bootstrap server. A badge marks another kind of deployment that the key also works with.

* **Admin Console**: The key takes effect where your organization manages Claude Desktop from the Enterprise Admin Console. [Read more](/docs/third-party/claude-desktop/admin-console).

  * **No hover text**: The hosted configuration can hold the key. Set it on the console's pages or, where no page has a field for it, by importing a configuration file or through the Admin API.
  * **Set automatically** on hover and in the key's entry: Anthropic fills the key in from your organization's own settings, such as its name or its built-in browser settings, each time an app downloads the configuration. A value written for the key in the hosted configuration has no effect.
  * **No badge**, and **Not available** in the key's entry: The hosted configuration can't hold the key, so you can't set it from the console.

  The hosted configuration refuses some values of keys that it can hold, for example an API key or token in a request header, and the Claude API as the inference provider. On a device that also has an MDM profile, the app still reads a few keys from the profile, for example the network proxy keys, which the console can't set. The Enterprise Admin Console guide lists them.

## Guides

* [Configuration implementation](/docs/third-party/claude-desktop/configuration-format): how configuration differs between a device's own configuration and the Enterprise Admin Console, and how to write each value type.
* [Configuration changelog](/docs/third-party/claude-desktop/configuration-changelog): the desktop release each key first appeared in.
* [Recommended security profiles](/docs/third-party/claude-desktop/security-profiles): the Standard, Restricted, and Locked down example configurations.
* [Models and effort levels](/docs/third-party/claude-desktop/models): how the keys under **Models** work together.
* [Unified Claude](/docs/third-party/claude-desktop/unified-claude#how-unified-claude-interacts-with-other-settings): how `desktopHome` overrides `chatTabEnabled`, `chatAdvancedFileAnalysisEnabled`, and `coworkTabEnabled`.
* [Automatic deletion of idle sessions](/docs/third-party/claude-desktop/data-storage#automatic-deletion-of-idle-sessions): which key under **Session retention** covers a conversation started from the home screen.
* [Skill scanning](/docs/third-party/claude-desktop/extensions#skill-scanning): what `skillScanningEnabled` turns on, which model runs a scan, and what users and your collector see.
* [Status line](/docs/third-party/claude-desktop/status-line): where to install the program that `sessionStatusLine` runs, what the program receives, and what it can print.

### Earlier names of six keys

Before Claude Desktop 19.28495.0, use the earlier names of these six keys. Later versions read both names, and the earlier names have no end date. The diagnostic report shows the earlier names.

| Key | Earlier name |
| - | - |
| `allowedEgressHosts` | `coworkEgressAllowedHosts` |
| `taskSessionRetentionDays` | `coworkSessionRetentionDays` |
| `workspaceVmDiskSizeGB` | `coworkVmDiskSizeGB` |
| `workspaceVmIpv6Enabled` | `coworkVmIpv6Enabled` |
| `workspaceVmEdrPackagePath` | `coworkEDRIntegration` |
| `workspaceVmEdrVendorId` | `coworkEDRIntegrationVendor` |

* **Devices on an earlier version**: update every device before you change to a newer name. An earlier version leaves the setting unset, and [can turn off other settings too](/docs/third-party/claude-desktop/mdm#keys-that-an-earlier-version-does-not-recognize).
* **Both names in one source**: Claude Desktop uses the newer name's value, unless that value is blank. A macOS or Windows export from the [in-app configuration window](/docs/third-party/claude-desktop/in-app-configuration) can hold a setting under both names. If you edit the exported file, keep both values the same.
* **Claude apps gateway**: if a [Claude apps gateway](https://code.claude.com/docs/en/claude-apps-gateway) serves your Claude Desktop settings, use the earlier names there, because the gateway passes a newer name on without checking its value.
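
The rule for a source that holds both names can be sketched as a lookup with a fallback. The `resolve` function and the sample values are hypothetical, and the sketch assumes that "blank" means a missing value or an empty string.

```python
EARLIER_NAMES = {
    "allowedEgressHosts": "coworkEgressAllowedHosts",
    "taskSessionRetentionDays": "coworkSessionRetentionDays",
    "workspaceVmDiskSizeGB": "coworkVmDiskSizeGB",
    "workspaceVmIpv6Enabled": "coworkVmIpv6Enabled",
    "workspaceVmEdrPackagePath": "coworkEDRIntegration",
    "workspaceVmEdrVendorId": "coworkEDRIntegrationVendor",
}


def resolve(source: dict, key: str):
    """Hypothetical lookup: prefer the newer name, fall back to the earlier one."""
    value = source.get(key)
    # Assumption: blank means missing or an empty string.
    if value is not None and value != "":
        return value
    return source.get(EARLIER_NAMES[key])


# Hypothetical sources.
both = {"taskSessionRetentionDays": 30, "coworkSessionRetentionDays": 90}
blank = {"taskSessionRetentionDays": "", "coworkSessionRetentionDays": 90}
print(resolve(both, "taskSessionRetentionDays"))   # 30
print(resolve(blank, "taskSessionRetentionDays"))  # 90
```

If the two values differ, as in the first sample, a device on an earlier version reads only the earlier name and gets a different setting.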

### Tool permissions for managed MCP servers

Each [`managedMcpServers`](#managedmcpservers) entry can carry a `toolPolicy` that sets the approval state per tool, by the tool's name as the server lists it. A `toolPolicy` takes these values:

* `"allow"`: in tasks, the tool runs without an approval prompt, except that some of a built-in server's [irreversible actions](/docs/third-party/claude-desktop/built-in-connectors#approvals-for-built-in-tools) need an `"allow"` under the tool's exact name.
  * In Claude Desktop 19.39161.1 or later, when a task runs in Auto mode, GitHub's irreversible actions don't need that entry: the safety classifier decides on them, and the user sees no prompt, as [Write tools in Auto mode](/docs/third-party/claude-desktop/built-in-connectors#write-tools-in-auto-mode) describes.
  * In local Code sessions and Code sessions on an SSH host, `"allow"` doesn't pre-approve the tool, so the user can see an approval prompt for it.
  * For a server that a plugin provides, see [Set tool permissions for a plugin server](/docs/third-party/claude-desktop/plugin-mcp-servers#set-tool-permissions-for-a-plugin-server).
* `"ask"`: every call that Claude makes needs approval; the prompt offers no approval that lasts for the session or longer. A plugin's [hook](/docs/third-party/claude-desktop/extensions#plugin-hooks) can answer the approval prompt in the user's place. To run only the hooks that your Claude Code managed settings provide, see [Turn off user hooks](/docs/third-party/claude-desktop/extensions#turn-off-user-hooks).
* `"blocked"`: the tool is removed from Claude's session; connector settings show it as blocked by your organization.

Managed policies take precedence over user grants, and enforcement happens in the desktop host process, not only in the prompt UI. See the [`managedMcpServers` reference](#managedmcpservers) for wildcard matching, precedence rules, and built-in connector defaults.

A deny-by-default posture, `"*": "blocked"` plus exact `"allow"` entries for approved tools, is supported, including in Code sessions. It doesn't work on a [marketplace plugin's own server](/docs/third-party/claude-desktop/plugin-mcp-servers#set-tool-permissions-for-a-plugin-server), where the wildcard `"blocked"` outranks an exact `"allow"`.
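
A minimal sketch of a deny-by-default entry. The server name, URL, and tool names are hypothetical. The `state_for` function is a simplified illustration that handles only exact names and `"*"`, not the full precedence rules.

```python
import json

entry = {
    "name": "example-tickets",  # hypothetical server name
    "transport": "http",
    "url": "https://mcp.example.com/mcp",  # hypothetical URL
    "toolPolicy": {
        "*": "blocked",  # every tool without its own entry is blocked
        "search_tickets": "allow",  # hypothetical approved tool
        "update_ticket": "ask",  # hypothetical tool that needs approval
    },
}


def state_for(policy: dict, tool: str):
    # Simplified assumption: an exact name wins, otherwise "*" applies.
    return policy.get(tool, policy.get("*"))


print(json.dumps({"managedMcpServers": [entry]}, indent=2))
print(state_for(entry["toolPolicy"], "delete_ticket"))  # blocked
```

With this posture, a tool that the server adds later stays blocked until you give it an entry.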

> [!WARNING]
>
> Approval prompts, and the safety classifier's review in **Auto mode**, cover calls that Claude makes. Claude Code gives neither to a call from a [mod](/docs/third-party/claude-desktop/code-mods#what-a-mod-can-do-without-approval), which is code that a plugin runs inside Claude Code. A mod's call to a tool with no policy entry, or to one set to `"allow"`, can run without the user's approval. To stop a mod's own calls to a tool, set it to `"ask"` or `"blocked"`.

#### Tool permissions in Auto mode

In [**Auto**](#automodeenabled) mode in the Claude tab, a safety classifier still reviews calls to a tool set to `"allow"`, and can block them. See [Run vetted connector tools without classifier review](/docs/third-party/claude-desktop/auto-mode#run-vetted-connector-tools-without-classifier-review). In a task or scheduled run that Claude Desktop has switched to **Manual**, for example because the task's model doesn't support Auto mode, `"allow"` still applies with no classifier review.

In [**Auto**](#automodeenabled) mode in the Claude tab on macOS and Linux, the safety classifier, not a prompt, decides whether three of Claude's own actions go ahead: saving a skill, opening a folder by its path, and creating, changing, or deleting a scheduled task. A scheduled run still asks before it creates, changes, or deletes a scheduled task. In Claude Desktop 20.12914.0 or later, the classifier also decides, again without a prompt, whether Claude can start one of the user's scheduled tasks right away, and whether a scheduled run can pause its own task. Your `"ask"` and `"blocked"` policies still apply.

#### Resources that a server offers

In Claude Desktop 20.24353.0 or later, in tasks and chats, Claude can list and read the resources that a managed server offers beside its tools, such as documents. Claude asks the user before each list and each read. In `toolPolicy`, only the `"*"` entry covers resources, so blocking a tool by its name doesn't block them:

* **To keep Claude from the server's resources**: set `"*"` to `"blocked"` before devices update, and set each tool that Claude may use to `"ask"` or `"allow"` by its name.
* **To have Claude also ask in [tasks that skip all approvals](#tasks-that-skip-all-approvals)**: set `"*"` to `"ask"`. Otherwise, Claude lists and reads resources in those tasks without asking. With `"*"` set to `"ask"`, Claude also asks before every call to a tool that has no entry of its own.
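
The two options can be sketched as `toolPolicy` values, next to a policy that fails to cover resources. The tool names and the `resource_state` function are hypothetical.

```python
# Blocks resources; each permitted tool is listed by name (hypothetical names).
block_resources = {"*": "blocked", "search_docs": "allow", "edit_doc": "ask"}

# Asks for resources, even in tasks that skip all approvals.
ask_for_resources = {"*": "ask"}

# Blocks one tool by name, which leaves resources uncovered.
tool_only = {"read_doc": "blocked"}


def resource_state(policy: dict):
    """Hypothetical helper: only the "*" entry covers resources."""
    return policy.get("*")


print(resource_state(block_resources))    # blocked
print(resource_state(ask_for_resources))  # ask
print(resource_state(tool_only))          # None
```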

#### Tools with no policy entry

Claude's calls to a tool with no policy entry stay under the user's control, with some exceptions: built-in connectors apply default policies to some tools, and the [built-in web search](/docs/third-party/claude-desktop/web-tools#built-in-web-search) and [some read-only tools](#read-only-tools-that-run-without-a-prompt) run without a prompt in the Claude tab. For other tools, outside [**Auto mode**](#automodeenabled) and bypass permissions mode, the user is prompted for the call. The user can approve once, approve for the rest of the task (offered for tools that can modify data), or, unless [`mcpPersistentAlwaysAllowEnabled`](#mcppersistentalwaysallowenabled) is `false`, grant a standing approval.

In Claude Desktop 20.12914.0 or later, where Auto mode is available, users can also set a tool to **Always ask** on the server's page. Claude then asks before each call to the tool, including in Auto mode and in bypass permissions mode. A scheduled run that calls the tool waits for the user, unless the user has allowed the tool for that task.

To end standing approvals in the Claude tab only for tools that their server doesn't mark as read-only, set [`mcpWriteToolsAlwaysAllowEnabled`](#mcpwritetoolsalwaysallowenabled) to `false`. The key requires Claude Desktop 19.9903.0 or later. The user can still approve such a tool for the rest of the task. The key doesn't cover the runs of scheduled tasks, local Code sessions, or a tool that your `toolPolicy` sets to `"allow"`. For Code sessions on an SSH host, see [Saved approvals for MCP tools](/docs/third-party/claude-desktop/code-keys#saved-approvals-for-mcp-tools). In Claude Desktop 20.12914.0 or later, the key also covers the [built-in Microsoft 365 connector's write tools](/docs/third-party/claude-desktop/connectors-m365-local-permissions#approvals-that-last-for-write-tools) in local Code sessions. In **Auto mode**, the key adds no prompt, and the safety classifier still decides.

#### Read-only tools that run without a prompt

In Claude Desktop 20.3155.0 or later, Claude uses some read-only tools without asking the user in tasks, chats, and scheduled tasks in the Claude tab. This applies to a tool with no policy entry that its server marks as read-only, on these servers:

* **Microsoft 365**: the [local connector](/docs/third-party/claude-desktop/connectors-m365-local), and the [remote connector](/docs/third-party/claude-desktop/connectors-m365-remote) at `microsoft365.mcp.claude.com`
* **A Microsoft 365 server that you host**: in Claude Desktop 20.12914.0 or later, a remote server at any address, if its entry's `transport` is `http` and its `name` is `Microsoft 365`, `microsoft-365`, `microsoft_365`, or `m365`, in any letter case. This applies to up to 23 of the read-only tools in Anthropic's Microsoft 365 server, such as `outlook_email_search`, `sharepoint_search`, `chat_message_search`, and `read_resource`. If the server uses one account for everyone, Claude can read whatever that account can read.
* **Google**: Google's own servers for Gmail, Calendar, Docs, Drive, Sheets, and Slides
* **Other services**: the servers that Asana, Atlassian, Box, Canva, Figma, HubSpot, Intercom, Linear, monday.com, Notion, and Slack run themselves. On Descript's and Granola's servers, this applies only to some of the read-only tools.

In Claude Desktop 20.12914.0 or later, Claude also saves drafts in the user's own Slack without asking, including in scheduled runs, if Slack's own server has no policy entry for `slack_send_message_draft`. Sending a message follows the same approval rules as any other tool. To have Claude ask before every draft, in every mode and in scheduled runs, set that tool to `"ask"`. Setting [`mcpWriteToolsAlwaysAllowEnabled`](#mcpwritetoolsalwaysallowenabled) to `false` isn't enough, because that key adds no prompt in Auto mode.

Except for a Microsoft 365 server that you host, Claude Desktop recognizes a remote server by the exact `url` in its `managedMcpServers` entry, such as `https://mcp.linear.app/mcp`. For any other server, such as one at another path on the same host or your own gateway in front of one of these services, the read-only tools follow the same approval rules as the server's other tools.
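
The two ways of recognizing a remote server can be sketched as follows. The `is_recognized` function and the `example.com` addresses are hypothetical. The URL set holds only the one address given on this page, and the sketch leaves out the version requirements.

```python
# Only the URL named on this page; the app's real list is longer.
KNOWN_URLS = {"https://mcp.linear.app/mcp"}

# Names that mark a self-hosted Microsoft 365 server, compared in lowercase.
M365_NAMES = {"microsoft 365", "microsoft-365", "microsoft_365", "m365"}


def is_recognized(entry: dict) -> bool:
    """Hypothetical model of how a remote managedMcpServers entry is matched."""
    if entry.get("transport") == "http" and entry.get("name", "").lower() in M365_NAMES:
        return True  # matched by name, at any address
    return entry.get("url") in KNOWN_URLS  # matched by the exact URL only


self_hosted = {"name": "M365", "transport": "http", "url": "https://m365.example.com/mcp"}
gateway = {"name": "Linear", "transport": "http", "url": "https://gw.example.com/linear"}
print(is_recognized(self_hosted))  # True
print(is_recognized(gateway))      # False
```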

If an entry's `headers` hold a key that your users share, Claude can read whatever that key lets these tools read, without asking the user. To have Claude ask before it uses these tools, do one of the following before devices update:

* **For single tools or one server**: set the tool, or `"*"` for every tool of the server, to `"ask"` in the entry's `toolPolicy`. Claude then asks in Auto mode too, and users can't approve the tool for later runs of a scheduled task, so [each run that calls the tool waits for the user](/docs/third-party/claude-desktop/scheduled-tasks#approvals-that-last-across-runs).
* **For every server**: set [`mcpPersistentAlwaysAllowEnabled`](#mcppersistentalwaysallowenabled) to `false`. Claude then asks, except in Auto mode and bypass permissions mode. Claude also asks before built-in web searches, and stops using the standing approvals that users gave for other tools in the Claude tab. Scheduled tasks stop using them too, unless [`mcpScheduledTaskApprovalLifetimeDays`](#mcpscheduledtaskapprovallifetimedays) is `1` or more.
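
The two options might look like this as configuration fragments. The server name and the 30-day lifetime are example values, and the entry shows only the fields that matter here.

```python
import json

# Option 1: ask for every tool of one server, including in Auto mode.
one_server = {
    "managedMcpServers": [
        {
            "name": "Linear",  # example name
            "transport": "http",
            "url": "https://mcp.linear.app/mcp",
            "toolPolicy": {"*": "ask"},
        }
    ]
}

# Option 2: ask on every server, except in Auto and bypass permissions modes.
every_server = {
    "mcpPersistentAlwaysAllowEnabled": False,
    # Example value: 1 or more lets scheduled tasks keep using standing approvals.
    "mcpScheduledTaskApprovalLifetimeDays": 30,
}

print(json.dumps(one_server, indent=2))
print(json.dumps(every_server, indent=2))
```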

#### Tasks that skip all approvals

In Claude Desktop 20.3155.0 or later, you can let users run tasks in the **Skip all approvals** permission mode. In this mode, Claude uses connectors, edits files, runs shell commands, and opens web pages in a task without asking the user, and no safety classifier reviews what Claude does. This can put your organization's data at risk. Other pages call this mode bypass permissions mode.

The mode is off until you set [`skipApprovalsEnabled`](/docs/third-party/claude-desktop/configuration#skipapprovalsenabled) to `true`. Users can then choose the mode for tasks and scheduled tasks in the Claude tab. Chats and [project chats](/docs/third-party/claude-desktop/data-storage#project-chats) can't use the mode. Code sessions don't follow this key.

In this mode, tools that you set to `"blocked"` stay blocked, and Claude still asks the user before it does the following:

* **Use some tools**: a tool that you set to `"ask"` or the user set to **Always ask**, or a [built-in connector's write tool](/docs/third-party/claude-desktop/built-in-connectors#approvals-for-built-in-tools) with no policy entry
* **Change something outside the task**: add another folder to the task, delete files in a folder, save a skill, or create, change, run, or delete a scheduled task
* **Use some websites**: [certain sites in the built-in browser](/docs/third-party/claude-desktop/browser#site-approvals-and-protections-in-the-built-in-browser), and, in Claude in Chrome, sites that Anthropic rates as high-risk. Before Claude Desktop 20.24353.0, Claude can also [ask about other sites in Claude in Chrome](/docs/third-party/claude-desktop/browser#site-approvals-in-claude-in-chrome)

Each of the following turns the mode off, even where `skipApprovalsEnabled` is `true`:

* [`disableBypassPermissionsMode`](#disablebypasspermissionsmode) is `true`
* Claude Code [managed settings](/docs/third-party/claude-desktop/code#interaction-with-claude-code%E2%80%99s-own-managed-settings) on the device set `permissions.disableBypassPermissionsMode` to `"disable"`
* Your organization is [HIPAA-ready](https://support.claude.com/en/articles/13296973-hipaa-ready-enterprise-plans), if you use the [Enterprise Admin Console](/docs/third-party/claude-desktop/admin-console)

If you turned the mode on and want to end it in tasks that are already open, set `skipApprovalsEnabled` to `false` instead of removing the key.
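
The conditions for the mode can be summarized as one check. This is a sketch of the rules on this page, with a hypothetical function and parameter names. It assumes that `permissions.disableBypassPermissionsMode` is a nested JSON field.

```python
def skip_mode_available(desktop: dict, code_managed: dict, hipaa_ready: bool) -> bool:
    """Hypothetical model of whether users can choose Skip all approvals.

    hipaa_ready: HIPAA-ready organization on the Enterprise Admin Console.
    """
    if desktop.get("skipApprovalsEnabled") is not True:
        return False  # off until the key is set to true
    if desktop.get("disableBypassPermissionsMode") is True:
        return False
    # Assumption: the dotted name is a field inside a "permissions" object.
    permissions = code_managed.get("permissions", {})
    if permissions.get("disableBypassPermissionsMode") == "disable":
        return False
    return not hipaa_ready


enabled = {"skipApprovalsEnabled": True}
print(skip_mode_available(enabled, {}, False))  # True
print(skip_mode_available({}, {}, False))       # False
print(skip_mode_available(enabled, {}, True))   # False
```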

#### Check a tool policy for mistakes

* **Tool names**: in Claude Desktop 18.19841.0 or later, while a server is connected, the [diagnostic report](/docs/third-party/claude-desktop/installation-troubleshooting#generate-a-diagnostic-report) lists each name in the server's `toolPolicy` that matches none of the server's tools. The report doesn't check an entry whose `transport` is `policy-only`.
* **Values**: the app reads any `toolPolicy` value other than `"allow"`, `"ask"`, or `"blocked"` as `"blocked"` for that tool, and reports a configuration error. For example, write `"ask"` in place of `"ask-session"`.
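
You could run similar checks before you deploy a policy. This sketch is not the app's diagnostic code. The function and tool names are hypothetical, and it checks exact tool names only, skipping the `"*"` entry.

```python
VALID = {"allow", "ask", "blocked"}


def check_policy(policy: dict, server_tools: list) -> tuple:
    """Hypothetical linter: return unmatched names and invalid values."""
    # Skip the "*" entry and compare every other name exactly.
    unmatched = [
        name for name in policy
        if name != "*" and name not in server_tools
    ]
    # The app reads each of these values as "blocked".
    invalid = {name: value for name, value in policy.items() if value not in VALID}
    return unmatched, invalid


# Hypothetical tool list, and a policy with two mistakes.
tools = ["search_docs", "edit_doc"]
policy = {"*": "blocked", "serch_docs": "allow", "edit_doc": "ask-session"}
unmatched, invalid = check_policy(policy, tools)
print(unmatched)  # ['serch_docs']
print(invalid)    # {'edit_doc': 'ask-session'}
```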

### Tool approvals on scheduled tasks

On a scheduled task, the approval prompt for an MCP tool that has no [`toolPolicy`](#tool-permissions-for-managed-mcp-servers) entry can offer a standing approval: **Allow for all scheduled runs** in the Claude tab, **Always allow** in the Code tab. Later runs of the task then use the tool without asking. For a built-in connector's write tools, see [Approvals that last across runs](/docs/third-party/claude-desktop/scheduled-tasks#approvals-that-last-across-runs).

To make these approvals expire, set [`mcpScheduledTaskApprovalLifetimeDays`](#mcpscheduledtaskapprovallifetimedays) to a whole number of days from `1` to `3650`. With a value of `30`, the option reads **Allow for 30 days**, and the approval lasts 30 days from the moment the user chooses it. After that, the task asks again. Set the value comfortably longer than the time between a task's runs. The key requires Claude Desktop 2.7032.0 or later, so add it only after your devices run such a release.
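The following sketch shows why the lifetime needs to exceed the gap between runs. The function and the dates are hypothetical, and it assumes that a day is 24 hours and that the approval ends at the exact expiry moment.

```python
from datetime import datetime, timedelta, timezone


def approval_is_current(chosen_at: datetime, lifetime_days: int, now: datetime) -> bool:
    """Hypothetical helper: is the approval still valid at `now`?"""
    # Assumption: 24-hour days, and the expiry moment itself is not covered.
    return now < chosen_at + timedelta(days=lifetime_days)


chosen_at = datetime(2025, 1, 1, 9, 0, tzinfo=timezone.utc)

# A weekly task: runs 7, 14, 21, 28, and 35 days after the approval.
weekly_runs = [chosen_at + timedelta(days=7 * n) for n in range(1, 6)]
weekly = [approval_is_current(chosen_at, 30, run) for run in weekly_runs]
print(weekly)  # [True, True, True, True, False]

# A monthly task: the next run is 31 days later, so the approval has expired.
next_monthly_run = datetime(2025, 2, 1, 9, 0, tzinfo=timezone.utc)
print(approval_is_current(chosen_at, 30, next_monthly_run))  # False
```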

`mcpScheduledTaskApprovalLifetimeDays` takes these values:

* **Unset (default):** approvals never expire. The prompt offers the option, and stored approvals are used, only while [`mcpPersistentAlwaysAllowEnabled`](#mcppersistentalwaysallowenabled) is `true`.
* **`1` to `3650`:** each approval lasts that many days. The prompt offers the option even while `mcpPersistentAlwaysAllowEnabled` is `false`.
* **`0`:** the prompt doesn't offer the option, and stored approvals aren't used. A value that isn't a whole number from `0` to `3650` is treated as `0`. An empty value is treated as unset.
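The rules for these values can be sketched as two small functions. The names are hypothetical, and the sketch takes a parsed number, an empty string, or nothing. It doesn't model how the app reads a number written as a string.

```python
from typing import Optional


def normalize_lifetime(raw) -> Optional[int]:
    """Hypothetical helper: return None for unset, otherwise 0 to 3650."""
    if raw is None or raw == "":
        return None  # An empty value is treated as unset.
    if 0 <= raw <= 3650 and raw == int(raw):
        return int(raw)
    return 0  # Out of range or not a whole number.


def standing_approval_offered(raw, persistent_always_allow: bool) -> bool:
    """Hypothetical helper: does the prompt offer the standing approval?"""
    days = normalize_lifetime(raw)
    if days is None:
        # Unset: mcpPersistentAlwaysAllowEnabled decides.
        return persistent_always_allow
    return days > 0


print(standing_approval_offered(None, False))  # False
print(standing_approval_offered(30, False))    # True
print(standing_approval_offered(4000, True))   # False
```

An out-of-range value such as `4000` removes the option instead of being capped at `3650`.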

In Code sessions, an allow rule already in Claude Code's own settings files keeps allowing the tool until someone removes it, even while `mcpPersistentAlwaysAllowEnabled` is `false`. The only exception is the [built-in Microsoft 365 connector's write tools](/docs/third-party/claude-desktop/connectors-m365-local-permissions#approvals-that-last-for-write-tools): while that key is `false`, Claude Desktop ignores such a rule for them.
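To see which rules a project has saved, you could list them from its `.claude/settings.local.json` file. This read-only sketch assumes that allow rules are strings in a `permissions.allow` array and that rules for MCP tools start with `mcp__`. The function name is hypothetical, and the sketch doesn't read Claude Code's other settings files.

```python
import json
from pathlib import Path


def saved_mcp_allow_rules(project_dir: Path) -> list[str]:
    """Hypothetical helper: list MCP allow rules saved for one project."""
    path = project_dir / ".claude" / "settings.local.json"
    if not path.is_file():
        return []
    settings = json.loads(path.read_text(encoding="utf-8"))
    # Assumption: rules are strings under permissions.allow, and
    # rules for MCP tools use the "mcp__" prefix.
    rules = settings.get("permissions", {}).get("allow", [])
    return [rule for rule in rules if rule.startswith("mcp__")]


if __name__ == "__main__":
    # Run from the project folder to print each saved rule.
    for saved_rule in saved_mcp_allow_rules(Path.cwd()):
        print(saved_rule)
```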

`mcpScheduledTaskApprovalLifetimeDays` also limits how long a scheduled task in the Claude tab keeps its [approval to delete files in a folder](/docs/third-party/claude-desktop/scheduled-tasks#approvals-that-last-across-runs). That approval lasts the number of days you set, or 30 days while the key is unset. At `0`, or while the key is unset and `mcpPersistentAlwaysAllowEnabled` is `false`, the prompt doesn't offer that approval and stored approvals aren't used.
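A minimal sketch of how the two keys combine for the delete approval. The function is hypothetical, and it assumes the lifetime is already `None` for an unset key or a whole number from `0` to `3650`.

```python
from typing import Optional

UNSET_DELETE_APPROVAL_DAYS = 30  # Lifetime while the key is unset.


def delete_approval_days(
    lifetime_days: Optional[int], persistent_always_allow: bool
) -> int:
    """Hypothetical helper: days the approval lasts, or 0 if it isn't offered."""
    # Assumption: lifetime_days is None (unset) or a whole number, 0 to 3650.
    if lifetime_days is None:
        return UNSET_DELETE_APPROVAL_DAYS if persistent_always_allow else 0
    return lifetime_days


print(delete_approval_days(None, True))   # 30
print(delete_approval_days(None, False))  # 0
print(delete_approval_days(90, False))    # 90
```

Unlike an MCP tool approval, the delete approval expires even while the key is unset.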

The time limit doesn't cover:

* **Folder access, browser, and other built-in tool approvals:** these approvals never expire.
* **Account-wide grants in the Claude tab:** the account-wide **Always allow** and **Allow for all tasks** grants never expire. Of `mcpScheduledTaskApprovalLifetimeDays` and `mcpPersistentAlwaysAllowEnabled`, the second affects these grants. While `mcpScheduledTaskApprovalLifetimeDays` is set, scheduled runs don't use an **Allow for all tasks** approval for a [plugin's own server](/docs/third-party/claude-desktop/plugin-mcp-servers#approvals-that-users-keep-for-a-plugin-server) or for a write tool of the built-in Microsoft 365 connector.
* **Claude Code allow rules in Code sessions:** an allow rule in Claude Code's own settings files, such as one saved when a user chose **Always allow** before the key was set, keeps allowing the tool, even with a value of `0`, until someone removes it. For a scheduled task, look in the project's `.claude/settings.local.json` file. In a scheduled task's run in the Code tab, a saved rule doesn't allow the built-in Microsoft 365 connector's write tools.