# Configuration changelog
Source: https://claude.com/docs/third-party/claude-desktop/configuration-changelog

Managed configuration keys, listed by the Claude Desktop release they first shipped in.

Each section lists the keys added in that release, with the MDM key name (for plist/registry deployment) and the equivalent JSON shape (for local-file or bootstrap remote configuration). Where a release changed or removed existing keys, the section lists those too.

**v20.24353.0**

2027-01-05

| MDM key | Type | Description |
| - | - | - |
| [`inferenceTokenWindowPeriod`](/docs/third-party/claude-desktop/configuration#inferencetokenwindowperiod) | `enum` | Token cap resets |
| [`defaultModel`](/docs/third-party/claude-desktop/configuration#defaultmodel) | `string` | Default model |
| [`skillScanningAllowedFingerprints`](/docs/third-party/claude-desktop/configuration#skillscanningallowedfingerprints) | `string[]` | Allowed skills and plugins that failed the security scan |
| [`projectMessagingEnabled`](/docs/third-party/claude-desktop/configuration#projectmessagingenabled) | `boolean` | Allow projects to message each other |
| [`allowManagedHooksOnly`](/docs/third-party/claude-desktop/configuration#allowmanagedhooksonly) | `boolean` | Allow managed hooks only |
| [`usageLimitRequestUrl`](/docs/third-party/claude-desktop/configuration#usagelimitrequesturl) | `string` | Usage request link |
| [`organizationHelpContact`](/docs/third-party/claude-desktop/configuration#organizationhelpcontact) | `object` | Internal help contact |

**JSON (e.g. for non-MDM users or Bootstrap):**

```json theme={null}
{
  "tokenLimits": {
    "windowPeriod": "<hours|monthly>"
  },
  "models": {
    "defaultModel": "<string>"
  },
  "workspace": {
    "skillScanningAllowedFingerprints": ["<string>"],
    "projectMessagingEnabled": "<boolean>",
    "allowManagedHooksOnly": "<boolean>"
  },
  "appearance": {
    "usageLimitRequestUrl": "<string>",
    "helpContact": {
      "name": "<string>",
      "email": "<string>"
    }
  }
}
```
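
A minimal sketch of some of these keys filled in, assuming that placeholders such as `"<boolean>"` name a type and that real booleans are written without quotes. The model name, URL, and contact are hypothetical. The comments are for reading only, so remove them before deployment.

```jsonc theme={null}
{
  "tokenLimits": {
    // One of the two listed values: "hours" or "monthly".
    "windowPeriod": "monthly"
  },
  "models": {
    // Hypothetical name: use a model that your deployment offers.
    "defaultModel": "hypothetical-model-name"
  },
  "workspace": {
    // Assumption: booleans are unquoted JSON values.
    "projectMessagingEnabled": false,
    "allowManagedHooksOnly": true
  },
  "appearance": {
    // Hypothetical URL and contact details.
    "usageLimitRequestUrl": "https://helpdesk.example.com/usage-request",
    "helpContact": {
      "name": "IT help desk",
      "email": "help@example.com"
    }
  }
}
```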

**Changed:**

* `managedMcpServers`: entries can set `displayName`, the name that users see. Remote entries can set `skillsEnabled` (off by default), which lets Claude use the skills that the server offers. `replacesBuiltinTools.WebSearch` names the server's tool that runs Claude's web search.
* `allowedPluginMarketplaces`: Setup has a new **Sync automatically** switch for `github` and `git` sources. When it is off, users stay on the marketplace's current commit, and the branch or tag for later updates is stored in `syncRef`, which only Setup reads. Plugins from other repositories stay on one version only if they have a `sha`.
* `inferenceModelPricing`: entries can set `cacheWrite1hPerMtok`, the rate for 1-hour cache writes, and `longPrompt`, the rates for long prompts.
* `inferenceModelPricingMultiplier`: the maximum value is now 10, up from 1. Older versions ignore a value above 1 and can block WSL sessions.
* `usageTags` (beta): now accepts up to 64 tags, up from 16. With more than 16, older versions offer no tags and can block WSL sessions.
* `isLocalDevMcpEnabled`: when it is `false`, the local MCP servers of plugins that you require or install for all users now start in Code sessions, unless `allowedPluginMcpServers` is set. In organizations with the Enterprise Admin Console, `false` no longer stops Claude in Chrome.
* `disabledBuiltinTools`: `WebFetch(domain:…)` entries apply to web fetch in chats, tasks, and Code sessions.
* `autoModeEnabled`: unless it is `false`, new Code sessions on Claude Opus 4.6 and Sonnet 4.6 now also start in Auto mode.
* `bootstrapUrl`: on a device that also sets its own inference connection, sessions now wait for the bootstrap server once that server has named a different connection.
* `builtinBrowserSignInCodesEnabled`: in organizations with the Enterprise Admin Console, this now follows the **One-time sign-in codes** switch under **Organization settings > Desktop 3P > Capabilities**, which is off until an administrator turns it on.
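
The new `managedMcpServers` options might combine in one remote entry as sketched here. The `name` field is an assumption, the server, URL, and tool names are hypothetical, and other fields that an entry may need are left out. Remove the comments before deployment.

```jsonc theme={null}
{
  // Assumption: the entry's identifier field is called "name". Hypothetical value.
  "name": "hypothetical-search",
  // Hypothetical URL.
  "url": "https://mcp.example.com/mcp",
  // The name that users see.
  "displayName": "Company search",
  // Off by default. Lets Claude use the skills that this server offers.
  "skillsEnabled": true,
  "replacesBuiltinTools": {
    // Hypothetical tool name: the server's tool that runs Claude's web search.
    "WebSearch": "hypothetical_web_search"
  }
}
```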

**v20.12914.0**

2026-12-31

| MDM key | Type | Description |
| - | - | - |
| [`mcpFileMentionsEnabled`](/docs/third-party/claude-desktop/configuration#mcpfilementionsenabled) | `boolean` | Let members add files with @ |
| [`builtinBrowserDataImportEnabled`](/docs/third-party/claude-desktop/configuration#builtinbrowserdataimportenabled) | `boolean` | Import cookies from other browsers |

**JSON (e.g. for non-MDM users or Bootstrap):**

```json theme={null}
{
  "mcp": {
    "fileMentionsEnabled": "<boolean>"
  },
  "builtinBrowser": {
    "dataImportEnabled": "<boolean>"
  }
}
```

**Changed:**

* `sshConfigs`: an entry can set `startDirectory`, the folder on the SSH host where new Code sessions start. It begins with `/` or `~/`. Older versions ignore it.
* `builtinBrowserDefaultDomainPolicy`: under `block`, sites in `builtinBrowserAllowedDomains` now open for Claude even if `allowedEgressHosts` leaves them out. Where `allowedEgressHosts` lists hosts, their pages load pictures, files, and frames only from addresses that you allow, even when a user opens them. In the Enterprise Admin Console, the allowed and blocked sites come from the same site permissions that Claude in Chrome uses.
* `managedMcpServers`: more tools now run without asking, unless `toolPolicy` sets them to `ask`. In Code's Auto and Bypass permissions modes, this covers most write tools of the built-in Microsoft 365 connector. In chats and tasks, it covers `slack_send_message_draft` and the read tools of an `http` entry named Microsoft 365 or `m365` (including variants with `-`, `_`, or different capitalization).
* `inferenceModels`: a changed list now reaches a running app without a restart, unless another changed setting needs one. When you put a different model first, it now replaces most users' earlier picks for new tasks and Code sessions, except in projects and Code folders that have a pick of their own.
* `allowedWorkspaceFolders`: a folder that you add now works without an app restart, unless it's read-only or selected by default, or another changed setting needs a restart. Removing one still needs a restart.
* `relaunchEnforcementHours`: when the time is up, the restart now also waits up to 6 hours for uploads, imports, and commands in a Terminal tab, and up to 6 more hours while a Mac's keychain is locked, not counting time asleep. With `0`, it doesn't wait for these.
* `skillScanningEnabled`: with `true`, Claude in the Claude tab no longer saves a memory if the security check of its text couldn't be completed. A skill's previous version stays in use while the new one is scanned.
* `userPluginMarketplacesEnabled`: most plugins from marketplaces that users add in the Claude tab now also run in Code sessions on the computer, unless this is `false` or Claude Code's managed settings list allowed or blocked marketplaces.
* `disableAutoUpdates`: `true` also keeps "Sync automatically" off for plugin marketplaces that users add in the Claude tab. `disableNonessentialTelemetry` does the same.
* `inferenceMaxTokensPerWindow`: when a user reaches the limit, the app now sends `custom3p_token_limit_reached` to your collector, if `otlpEndpoint` is set and `otlpDesktopLogLevel` isn't `off`.
* `sshHostAllowlist`: with Claude Models on Google Cloud, the app now gives these hosts a short-lived token from the user's Google sign-in for Code sessions. The token is valid only for Claude. If `inferenceVertexOAuthScopes` allows more than that, no token is sent.
* `artifactsDesignEnabled`, `artifactsSlidesEnabled`: `false` from a configuration server or the Enterprise Admin Console now reaches running apps without a restart.
* `claudeAiImport`: with `automatic3pImport` on, project instructions copied from the computer's earlier third-party sessions are now used immediately, without the user's review.
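
To keep the prompt for a tool that now runs without asking, the `managedMcpServers` entry for Slack's own server could set it to `ask`. `toolPolicy` maps tool names to policies. The server name is hypothetical, and the URL is a placeholder for the exact URL of Slack's own server. Remove the comments before deployment.

```jsonc theme={null}
{
  // Hypothetical name and placeholder URL.
  "name": "hypothetical-slack",
  "transport": "http",
  "url": "<exact URL of Slack's own server>",
  // toolPolicy maps a tool name to its policy.
  "toolPolicy": {
    // Keeps the approval prompt for this tool in chats and tasks.
    "slack_send_message_draft": "ask"
  }
}
```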

**v20.10192.1**

2026-12-29

No configuration changes in this release.

**v20.10192.0**

2026-12-29

| MDM key | Type | Description |
| - | - | - |
| [`rateChatsEnabled`](/docs/third-party/claude-desktop/configuration#ratechatsenabled) | `boolean` | Rate chats |
| [`deniedModels`](/docs/third-party/claude-desktop/configuration#deniedmodels) | `string[]` | Disabled models |
| [`mcpAppWidgetsEnabled`](/docs/third-party/claude-desktop/configuration#mcpappwidgetsenabled) | `boolean` | Interactive content |
| [`incognitoChatsEnabled`](/docs/third-party/claude-desktop/configuration#incognitochatsenabled) | `boolean` | Allow incognito chats |
| [`locationMetadataEnabled`](/docs/third-party/claude-desktop/configuration#locationmetadataenabled) | `boolean` | Location metadata |
| [`managedProjects`](/docs/third-party/claude-desktop/configuration#managedprojects) | `object[]` | Managed projects |
| [`builtinBrowserSignInCodesEnabled`](/docs/third-party/claude-desktop/configuration#builtinbrowsersignincodesenabled) | `boolean` | One-time sign-in codes |

**JSON (e.g. for non-MDM users or Bootstrap):**

```json theme={null}
{
  "otlp": {
    "rateChatsEnabled": "<boolean>"
  },
  "models": {
    "deniedModels": ["<string>"]
  },
  "mcp": {
    "appWidgetsEnabled": "<boolean>"
  },
  "workspace": {
    "incognitoChatsEnabled": "<boolean>",
    "locationMetadataEnabled": "<boolean>",
    "managedProjects": [
      {
        "id": "<string>",
        "name": "<string>",
        "description": "<string>",
        "instructions": "<string>"
      }
    ]
  },
  "builtinBrowser": {
    "signInCodesEnabled": "<boolean>"
  }
}
```

**Changed:**

* `inferenceModels`: an entry can set `supportsFastMode` to offer fast mode in Code. If several entries name the same Claude model, set it on all of them.
* `managedMcpServers`: remote entries can set `oauth.autoConnect` (Windows) or `oauth.enterpriseManaged` (your identity provider), so that users don't have to press Connect. An entry that lacks what these options require isn't loaded.
* `isDesktopExtensionEnabled`, `isDesktopExtensionSignatureRequired`: where tasks run on the user's computer, you can block the MCP bundles that plugins include, even signed ones, by setting the first to `false` (leaving it unset isn't enough) or the second to `true`. Elsewhere, `isLocalDevMcpEnabled` decides.
* `mcpFileUploadsEnabled`: `true` now also lets Claude attach files to Gmail messages and save files to Google Drive.
* `skillScanningEnabled`: now also scans plugins that people upload.
* `skipApprovalsEnabled`: in tasks, now also covers Claude in Chrome. Claude still asks about websites there unless `autoModeEnabled` is `true` and the model supports Auto mode.
* `disableFeatureDiscovery`: `true` now also skips the first-start question about a new user's role, and the guided setup that follows it.
* `otlpResourceAttributes`: values can now be unquoted numbers, `true`, or `false`.
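
A sketch of an `otlpResourceAttributes` value with the newly accepted types, assuming that the value is an object of attribute names and values. All attribute names and values are hypothetical. Remove the comments before deployment.

```jsonc theme={null}
// Assumption: the value is an object. All names and values are hypothetical.
{
  // A string value, in quotes.
  "department": "finance",
  // A number, now accepted without quotes.
  "cost_center": 4100,
  // A boolean, now accepted without quotes.
  "managed_device": true
}
```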

**v20.3155.2**

2026-12-28

No configuration changes in this release.

**v20.3155.1**

2026-12-24

This section also covers 20.3155.0, published earlier the same day.

| MDM key | Type | Description |
| - | - | - |
| [`skipApprovalsEnabled`](/docs/third-party/claude-desktop/configuration#skipapprovalsenabled) | `boolean` | Allow “Skip all approvals” mode |
| [`artifactsDeviceAccessEnabled`](/docs/third-party/claude-desktop/configuration#artifactsdeviceaccessenabled) | `boolean` | Allow artifacts to use devices |
| [`artifactsEmbeddedVideosEnabled`](/docs/third-party/claude-desktop/configuration#artifactsembeddedvideosenabled) | `boolean` | Allow embedded videos in artifacts |

**JSON (e.g. for non-MDM users or Bootstrap):**

```json theme={null}
{
  "workspace": {
    "skipApprovalsEnabled": "<boolean>"
  },
  "artifacts": {
    "deviceAccessEnabled": "<boolean>",
    "embeddedVideosEnabled": "<boolean>"
  }
}
```

**Changed:**

* `allowedEgressHosts` (older name `coworkEgressAllowedHosts`): an entry can now be an object with `host` and at least one limit: `surfaces` (`claude`, `code`) or `tools` (`WebFetch`). `$packageManagers` stands for GitHub and common package sites. Use it as an object's `host`, because as a plain entry it also limits the built-in browser to the list's sites. If the list holds only objects, the setting counts as unset for everything that they don't cover. To keep the rest blocked, as an empty list does, also add `"none.invalid"`. Older versions skip both object entries and `$packageManagers`, so a list with nothing else lets them reach no host. If such a list comes from claude.ai’s admin settings, it counts as unset for older versions and for Claude Code in a terminal. In a Claude apps gateway's `gateway.yaml`, don't use either form under the older name, or the gateway won't start. A host that you add now works without an app restart.
* `allowedPluginMarketplaces`: `installationPreference` also takes `by_plugin`. With that value, `plugins` sets a level for each plugin, and `*` sets it for all the others. Update all devices first: an older version adds no plugins from such an entry and keeps the ones that it already has. Claude Code in a terminal doesn't read such an entry yet. Don't use `by_plugin` in a Claude apps gateway's `gateway.yaml` yet, or the gateway won't start.
* `builtinBrowserDefaultDomainPolicy`: under `block`, the policy now limits which sites Claude opens and which frames a page loads, but not a page's images, styles, and scripts.
* `mcpPersistentAlwaysAllowEnabled`: if it's `false`, Claude also asks before it uses read-only tools of known connectors. Otherwise, those now run without asking in chats and tasks, unless the server's `toolPolicy` sets them to `ask`.
* `skillScanningEnabled`: a skill that contains Office files, most kinds of programs, or most archives other than .zip can now be saved, with a caution.
* `otlpDesktopLogLevel`: every level except `off` now also lets people rate Claude's replies in the Claude tab. Each rating goes to your collector with what the person typed, regardless of `otlpContentCapture`.
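
A minimal sketch of an `allowedEgressHosts` value that uses the new object entries, assuming that `surfaces` and `tools` are arrays of strings. The host `docs.example.com` is hypothetical. Remove the comments before deployment.

```jsonc theme={null}
[
  // Assumption: "surfaces" and "tools" are arrays of strings.
  // GitHub and common package sites, limited to Code.
  { "host": "$packageManagers", "surfaces": ["code"] },
  // Hypothetical host, limited to web fetch.
  { "host": "docs.example.com", "tools": ["WebFetch"] },
  // Keeps the rest blocked, as an empty list does.
  "none.invalid"
]
```

Because older versions skip the two objects, they would be left with only `"none.invalid"`, so update devices before you deploy a list like this.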

**v19.56994.1**

2026-12-22

This section also covers 19.56994.0, which some computers got first.

| MDM key | Type | Description |
| - | - | - |
| [`strictPluginOnlyCustomization`](/docs/third-party/claude-desktop/configuration#strictpluginonlycustomization) | `enum[]` | Block MCP servers from users’ and repositories’ Claude Code files |

**JSON (e.g. for non-MDM users or Bootstrap):**

```json theme={null}
{
  "workspace": {
    "strictPluginOnlyCustomization": ["mcp"]
  }
}
```

**Changed:**

* Four settings now show their newer names in the settings reference, the policy templates, and the Setup window's macOS and Windows exports: `allowedEgressHosts` for `coworkEgressAllowedHosts`, `taskSessionRetentionDays` for `coworkSessionRetentionDays`, `workspaceVmDiskSizeGB` for `coworkVmDiskSizeGB`, and `workspaceVmIpv6Enabled` for `coworkVmIpv6Enabled`. Both names work from 19.28495.0 on. Versions before that read only the old ones, and on Linux they can refuse a whole settings file that holds a new one.
* `autoModeEnabled`: if it's `true`, new scheduled tasks, and projects with a main chat, now start in Auto mode.
* `toolSearchEnabled`: if it's unset, tool search and Claude Code's other experimental betas are now on when the base URL for Amazon Bedrock or Vertex AI is Amazon's or Google's own host, such as a VPC endpoint.
* `mcpFileUploadsEnabled` and `mcpFileDownloadsEnabled`: Claude now asks once per server before the first file that it sends, and before the first file that it saves. A scheduled task moves no files until a user approves.
* `mcpToolTimeoutSec`: if it's unset, calls in the Claude tab to servers that exchange files no longer count the user's approval and the file transfers toward the 180 seconds. The server still has 180 seconds to answer, and the whole call can take up to an hour.
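
For a fleet that still has versions before 19.28495.0, one option is to keep the older names of the four renamed settings, since those versions read only the older names and later versions read both. This sketch uses the flat format with MDM key names, and all values are hypothetical. Remove the comments before deployment.

```jsonc theme={null}
// Flat MDM key names. All values are hypothetical.
{
  // Newer name: allowedEgressHosts
  "coworkEgressAllowedHosts": ["docs.example.com"],
  // Newer name: taskSessionRetentionDays
  "coworkSessionRetentionDays": 90,
  // Newer name: workspaceVmDiskSizeGB
  "coworkVmDiskSizeGB": 50,
  // Newer name: workspaceVmIpv6Enabled
  "coworkVmIpv6Enabled": false
}
```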

**Removed:**

* **Breaking:** `chatAdvancedFileAnalysisEnabled`: use `desktopHome` instead. Versions from 4.16336.0 on have ignored the removed setting since December 17, 2026.

**v19.39161.8**

2026-12-28

No configuration changes in this release.

**v19.39161.7**

2026-12-21

No configuration changes in this release.

**v19.39161.4**

2026-12-18

No configuration changes in this release.

**v19.39161.1**

2026-12-17

This section also covers 19.39161.0, which some computers got first.

| MDM key | Type | Description |
| - | - | - |
| [`codeModeWithSandboxEnabled`](/docs/third-party/claude-desktop/configuration#codemodewithsandboxenabled) | `boolean` | Allow Code Mode where the sandbox is required |

**JSON (e.g. for non-MDM users or Bootstrap):**

```json theme={null}
{
  "codeSurface": {
    "codeModeWithSandboxEnabled": "<boolean>"
  }
}
```

**Changed:**

* `sshHostProgramsPreinstalled`, on third-party deployments: where an SSH host lacks the exact versions, Claude now uses older copies from the folder that you fill: Claude Code up to ten versions older, but not older than 2.1.347, and the SSH helper from the December 15, 2026 release or later.
* `autoModeEnabled`: even if it's `false`, your provider now also checks the Claude tab's shell commands in Manual mode on Amazon Bedrock (except Sonnet 4.5, Opus 4.1, and older models), Vertex AI, Foundry, Claude Platform on AWS, and Claude Models on Google Cloud (Anthropic managed).
* `managedMcpServers`: in a task in Auto mode, the safety check, not an approval card, now decides on most write tools of built-in servers. Tools that `toolPolicy` sets to `ask` still ask.
* `blockReadsOutsideWorkingDirectories`: in Auto mode on Anthropic's API, Claude Code no longer asks about shell commands that may read outside the session's folders. Auto mode's safety check decides.
* `disableConfigDeprecationWarnings`: now also hides the new warnings about older servers and SSH methods. A final reminder still shows in the 24 hours before Claude may stop supporting them.

**v19.28495.1**

2026-12-15

This section also covers 19.28495.0, which some computers got first.

| MDM key | Type | Description |
| - | - | - |
| [`mcpFileUploadsEnabled`](/docs/third-party/claude-desktop/configuration#mcpfileuploadsenabled) | `boolean` | Allow file uploads to managed MCP servers |
| [`mcpFileDownloadsEnabled`](/docs/third-party/claude-desktop/configuration#mcpfiledownloadsenabled) | `boolean` | Allow file downloads from managed MCP servers |

**JSON (e.g. for non-MDM users or Bootstrap):**

```json theme={null}
{
  "mcp": {
    "fileUploadsEnabled": "<boolean>",
    "fileDownloadsEnabled": "<boolean>"
  }
}
```

**Changed:**

* `inferenceGatewayOidc` and `inferenceIdpOidc`: new option `browserFallback`, to continue the sign-in in the browser when the operating system's account broker is missing or fails.
* `inferenceCredentialKind`: `interactive` (Sign in with Google) now works with the provider `anthropicGoogleCloud`.
* `usageTags` (beta): new options `chatsAndSessions` (`off`, `optional`, or `required`; `off` if unset) and `header`.
* `toolSearchEnabled`: `false` now also leaves out the beta value `per-turn-control-2026-07-01`.
* `sshHostAllowlist`: removing a host also closes open connections to it and ends the work running there.
* `remoteFileDownloads`: `all` now also covers script files such as `.js`, `.ps1`, and `.bat`.
* `sshHostAllowlist`, `sshConfigs`, `sshClientPath`, `sshTransport`, `sshHostSandboxUnavailable`, `remoteFileDownloads`, and `sshHostProgramsPreinstalled`: no longer beta. Defaults are unchanged.
* `artifactsEnabled`, `artifactsDesignEnabled`, `artifactsSlidesEnabled`, `artifactsDesignSystemsEnabled`, and `artifactsDesignSystemPlugins`: no longer beta. Defaults are unchanged.
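
The new `usageTags` options might look like this, using the `otlp.usageTags` shape from v18.57950.1. It is an assumption that both options belong on each tag and that `header` takes a header name as a string. The tag name, values, and header name are hypothetical. Remove the comments before deployment.

```jsonc theme={null}
{
  "otlp": {
    "usageTags": [
      {
        // Hypothetical tag name and values.
        "name": "cost-center",
        "values": ["research", "support"],
        // Assumption: set per tag. One of "off", "optional", or "required".
        "chatsAndSessions": "required",
        // Assumption: set per tag, as a string. Hypothetical header name.
        "header": "X-Cost-Center"
      }
    ]
  }
}
```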

**v19.9903.1**

2026-12-10

No configuration changes in this release.

**v19.9903.0**

2026-12-10

| MDM key | Type | Description |
| - | - | - |
| [`inferenceAnthropicAwsRegion`](/docs/third-party/claude-desktop/configuration#inferenceanthropicawsregion) | `string` | Workspace region |
| [`inferenceAnthropicAwsWorkspaceId`](/docs/third-party/claude-desktop/configuration#inferenceanthropicawsworkspaceid) | `string` | Workspace ID |
| [`inferenceAnthropicAwsApiKey`](/docs/third-party/claude-desktop/configuration#inferenceanthropicawsapikey) | `string` | AWS API key |
| [`inferenceAnthropicGoogleCloudProjectId`](/docs/third-party/claude-desktop/configuration#inferenceanthropicgooglecloudprojectid) | `string` | Google Cloud project ID |
| [`inferenceAnthropicGoogleCloudWorkspaceId`](/docs/third-party/claude-desktop/configuration#inferenceanthropicgooglecloudworkspaceid) | `string` | Claude workspace ID |
| [`iosSimulatorEnabled`](/docs/third-party/claude-desktop/configuration#iossimulatorenabled) | `boolean` | Allow the iOS Simulator |
| [`mcpWriteToolsAlwaysAllowEnabled`](/docs/third-party/claude-desktop/configuration#mcpwritetoolsalwaysallowenabled) | `boolean` | Allow persistent approvals for write tools |
| [`coworkVmDiskSizeGB`](/docs/third-party/claude-desktop/configuration#coworkvmdisksizegb) | `integer` | Workspace VM disk size |
| [`artifactsDesignSystemsEnabled`](/docs/third-party/claude-desktop/configuration#artifactsdesignsystemsenabled) · Beta | `boolean` | Allow design systems |
| [`artifactsClaudeEnabled`](/docs/third-party/claude-desktop/configuration#artifactsclaudeenabled) | `boolean` | Allow Claude in artifacts |
| [`artifactsConnectorsEnabled`](/docs/third-party/claude-desktop/configuration#artifactsconnectorsenabled) | `boolean` | Allow artifact connectors |

**JSON (e.g. for non-MDM users or Bootstrap):**

```json theme={null}
{
  "inference": {
    "region": "<string>",
    "workspace": "<string>",
    "credential": {
      "apiKey": "<string>"
    },
    "projectId": "<string>"
  },
  "codeSurface": {
    "iosSimulatorEnabled": "<boolean>"
  },
  "mcp": {
    "writeToolsAlwaysAllowEnabled": "<boolean>"
  },
  "workspace": {
    "vmDiskSizeGB": "<integer>"
  },
  "artifacts": {
    "designSystems": {
      "enabled": "<boolean>"
    },
    "claudeEnabled": "<boolean>",
    "connectorsEnabled": "<boolean>"
  }
}
```

**Changed:**

* `inferenceProvider`: new values `anthropicAws` (Claude Platform on AWS) and `anthropicGoogleCloud` (Claude Models on Google Cloud, Anthropic managed).
* `disabledBuiltinTools`: an entry for `WebSearch` or `WebFetch` can now be an object with `tool` and `surfaces`, to cover only Code, or everything except Code. An entry `mcp__memory` turns off Claude's memory outside Code.
* `allowedPluginMarketplaces`: automatic entries on your own server, and automatic entries for four of Anthropic's marketplaces, install without a commit SHA and follow the newest version. Set `installationPreference` to `available` to keep one from installing.
* `inferenceMaxTokensPerWindow`: it now counts all output of each model call while Claude is working, including subagents' calls.
* `builtinBrowserBlockedDomains`: it now also applies when `builtinBrowserDefaultDomainPolicy` is `block`.
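
A sketch of a `disabledBuiltinTools` value that mixes the new entry forms. It assumes that `surfaces` is an array and takes the same values as in `allowedEgressHosts` (`claude`, `code`). Remove the comments before deployment.

```jsonc theme={null}
[
  // Assumption: "surfaces" is an array that takes "claude" or "code".
  // Turns off web search in Code only.
  { "tool": "WebSearch", "surfaces": ["code"] },
  // Turns off web fetch everywhere except Code.
  { "tool": "WebFetch", "surfaces": ["claude"] },
  // Turns off Claude's memory outside Code.
  "mcp__memory"
]
```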

**v18.57950.1**

2026-12-08

This section also covers 18.57950.0, which some computers got first. `projectCoordinatorEnabled` is new in 18.57950.1.

| MDM key | Type | Description |
| - | - | - |
| [`usageTags`](/docs/third-party/claude-desktop/configuration#usagetags) · Beta | `object[]` | Usage tags |
| [`autoUpdaterIdleRestartHours`](/docs/third-party/claude-desktop/configuration#autoupdateridlerestarthours) | `integer` | Auto-update hold while Claude is in front |
| [`liveArtifactsEnabled`](/docs/third-party/claude-desktop/configuration#liveartifactsenabled) | `boolean` | Allow Live Artifacts |
| [`projectCoordinatorEnabled`](/docs/third-party/claude-desktop/configuration#projectcoordinatorenabled) | `boolean` | Project coordinator |

**JSON (e.g. for non-MDM users or Bootstrap):**

```json theme={null}
{
  "otlp": {
    "usageTags": [
      {
        "name": "<string>",
        "values": ["<string>"],
        "required": "<boolean>"
      }
    ]
  },
  "autoUpdate": {
    "idleRestartHours": "<integer>"
  },
  "artifacts": {
    "liveEnabled": "<boolean>"
  },
  "workspace": {
    "projectCoordinatorEnabled": "<boolean>"
  }
}
```

**Changed:**

* `toolSearchEnabled`: if the key is unset, tool search is now on for most gateways. Set it to `false` to keep it off.
* `claudeAiImport.bannerBehavior`: if it is unset and import is on, Claude now shows the import prompt when it finds earlier sessions on the device. Set it to `off` to keep the prompt off.
* `toolPolicy` in `managedMcpServers`: in Chat and Cowork, `allow` for a tool's exact name takes priority over a wildcard `ask`, such as `"*"`. For the built-in Microsoft 365 connector, an `allow` that names a tool for sending mail, changing events, or posting in Teams takes effect if it comes from device management or the Admin Console.
* `allowedPluginMarketplaces`: a marketplace in a private repository that has a credential and installs automatically no longer needs a commit SHA, and follows the newest version.
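
The `toolPolicy` priority rule can be sketched as follows, assuming that `toolPolicy` maps tool names or wildcards to policies. The tool name is hypothetical. Remove the comments before deployment.

```jsonc theme={null}
{
  // Assumption: toolPolicy maps a tool name or wildcard to its policy.
  "toolPolicy": {
    // Tools of this server ask first by default.
    "*": "ask",
    // Hypothetical tool. In Chat and Cowork, the exact name wins over "*".
    "hypothetical_search_docs": "allow"
  }
}
```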

**v18.35363.2**

2026-12-04

This section also covers 18.35363.0, which many computers got first.

**Changed:**

* `managedMcpServers`: an entry's `headers` and `headersHelper` output go only to the scheme, host, and port of its `url`. If a sign-in address elsewhere needs those headers, then before computers update, either serve that address at the same scheme, host, and port, or exempt it at your gateway.
* `skillScanningEnabled`: skill scanning accepts just under 1 MB of text, in one file or several, when `inferenceModels` has Claude Opus 5.5 or Claude Sonnet 5.5, unless that model's entry sets `supports1m` to `false`. A model listed under another name needs `behavesAs`.
* `builtinBrowserEnabled`: in a Cowork task that a person attends, Claude no longer asks at each step on a private site that the person added to Allowed sites. To keep the prompts, set `mcpPersistentAlwaysAllowEnabled` to `false`, which also ends saved approvals in Chat and Cowork.
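
For the larger skill scanning limit, an `inferenceModels` entry under another name might look like this. The `name` field and the string form of `behavesAs` are assumptions, and the alias is hypothetical. Remove the comments before deployment.

```jsonc theme={null}
{
  // Assumption: the entry's name field is "name". Hypothetical alias.
  "name": "hypothetical-gateway-alias",
  // Assumption: behavesAs takes the ID of the Claude model behind the alias.
  "behavesAs": "<ID of Claude Opus 5.5 or Claude Sonnet 5.5>"
  // supports1m is left out: setting it to false opts out of the larger limit.
}
```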

**v18.19841.1**

2026-12-01

| MDM key | Type | Description |
| - | - | - |
| [`sshHostProgramsPreinstalled`](/docs/third-party/claude-desktop/configuration#sshhostprogramspreinstalled) · Beta | `boolean` | Use preinstalled programs on SSH hosts |
| [`codeSessionRetentionIncludeSshAndWsl`](/docs/third-party/claude-desktop/configuration#codesessionretentionincludesshandwsl) | `boolean` | Delete idle SSH and WSL Code sessions |

**JSON (e.g. for non-MDM users or Bootstrap):**

```json theme={null}
{
  "codeSurface": {
    "sshHostProgramsPreinstalled": "<boolean>"
  },
  "sessionRetention": {
    "codeIncludeSshAndWsl": "<boolean>"
  }
}
```

This section also covers 18.19841.0, which some computers got first.

`sshHostProgramsPreinstalled` is new in the configuration reference, but some earlier versions already read it. It is read from device management only. A value in a local configuration file, or served by a bootstrap server or the Admin Console, is ignored. For each release, put that release's programs on every host before devices update, or the devices cannot connect to the host. In Windows machine policy, this key hides all per-user policy.

`codeSessionRetentionIncludeSshAndWsl` is off unless it is `true`, and it acts only where `codeSessionRetentionDays` is set. Set both keys in the same configuration. Sessions that are already past the period plus 7 days can be deleted soon after a device gets the key, and a delete cannot be undone. Files on the SSH host and inside WSL stay.

Update all devices before you put `codeSessionRetentionIncludeSshAndWsl` in a device profile. Older versions on Linux can refuse a profile with a key that they do not know, and older versions on Windows refuse a profile with only such keys. The settings made in Setup then stop applying as well.
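
A minimal sketch of the two retention keys set together, in the flat format with MDM key names. The period of 30 days is hypothetical. Remove the comments before deployment.

```jsonc theme={null}
// Flat MDM key names in one configuration.
{
  // Hypothetical period. Without this key, the next one does nothing.
  "codeSessionRetentionDays": 30,
  // Extends deletion to idle SSH and WSL Code sessions.
  "codeSessionRetentionIncludeSshAndWsl": true
}
```

With a 30-day period, sessions already past 37 days (30 plus 7) can be deleted soon after a device gets the key.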

**Changed:**

* **Breaking:** `disableEssentialTelemetry`: crash and error reports now go to `claude.ai`, not to Sentry. Blocking the Sentry hosts no longer stops them. Earlier versions still use the Sentry hosts.
* App-behavior keys, such as `disableAutoUpdates`, `egressProxyUrl` and `disableWslSessions`: an MDM profile that sets only such keys now overrides user and server values only for the keys that it names and the keys that could undo them. Other user and server values apply from the first launch of this version. A key that the profile names with an empty or unreadable value also overrides user and server values for that key. To enforce another app-behavior key, set it in the profile.
* `allowedPluginMarketplaces`: for git repositories, the app now puts a copy of each symbolic link's target in the link's place, and fetches each such marketplace again after the update, even at a pinned commit. A plugin whose folder or manifest is a submodule, or a link that the app cannot copy, is left out. Replace those with real files, then update the pin.
* `allowedWorkspaceFolders`: on a computer, or a Linux or macOS SSH host, that has Claude Code managed settings, the app refuses changes by Claude's file tools in Code to a folder whose `mode` is `ro`. To let Claude edit such a folder, set its `mode` to `rw`.
* `allowedWorkspaceFolders`: where the list holds the home folder or a folder above it, Cowork and Chat do not load `~/.claude/CLAUDE.md` or `~/.claude/rules`. On an SSH host, if a listed folder is a symbolic link and stops working, check where the link leads and list the project folders there.
* `managedMcpServers`: a local or remote entry can set `replacesBuiltinTools`, so that web fetch gets every page through a tool of that server. Set it on one server only, or web fetch turns off. The server decides what it reaches. This setting is new in the configuration reference. It works in versions from 6.28899.6, and in 6.28899.2 it only turns web fetch off.
* `scheduledTasksEnabled`: when it is `false`, Scheduled in Cowork and Routines in Code stay available while a person has tasks saved on the computer. Each page lists those tasks with only a Delete button, and they still do not run.
* `skillScanningEnabled` is no longer marked Beta. The default is unchanged.

**v7.37095.0**

2026-11-24

| MDM key | Type | Description |
| - | - | - |
| [`artifactsEnabled`](/docs/third-party/claude-desktop/configuration#artifactsenabled) · Beta | `boolean` | Allow Artifacts |
| [`artifactsDesignSystemPlugins`](/docs/third-party/claude-desktop/configuration#artifactsdesignsystemplugins) · Beta | `string[]` | Design systems |
| [`artifactsDesignEnabled`](/docs/third-party/claude-desktop/configuration#artifactsdesignenabled) · Beta | `boolean` | Allow Design |
| [`artifactsSlidesEnabled`](/docs/third-party/claude-desktop/configuration#artifactsslidesenabled) · Beta | `boolean` | Allow Slides |

**JSON (e.g. for non-MDM users or Bootstrap):**

```json theme={null}
{
  "artifacts": {
    "enabled": "<boolean>",
    "designSystemPlugins": ["<string>"],
    "design": {
      "enabled": "<boolean>"
    },
    "slides": {
      "enabled": "<boolean>"
    }
  }
}
```

These four keys are new to the configuration reference. Versions from 4.16336.0 already read `artifactsEnabled`, `artifactsDesignEnabled` and `artifactsSlidesEnabled`, and versions from 5.11492.0 already read `artifactsDesignSystemPlugins`.

**Changed:**

* `disableAutoUpdates`, `disableNonessentialTelemetry` and `userPluginMarketplacesEnabled`: local Code sessions now update plugins automatically from marketplaces that have auto-update on in Claude Code. Setting `disableAutoUpdates` or `disableNonessentialTelemetry` to `true`, or `userPluginMarketplacesEnabled` to `false`, also stops those updates, unless Claude Code's own settings allow them.

**v6.28899.6**

2026-11-20

No configuration changes in this release.

**v6.28899.2**

2026-11-19

| MDM key | Type | Description |
| - | - | - |
| [`sshHostSandboxUnavailable`](/docs/third-party/claude-desktop/configuration#sshhostsandboxunavailable) · Beta | `enum` | When the sandbox cannot start on an SSH host |
| [`autoModeRules`](/docs/third-party/claude-desktop/configuration#automoderules) | `object` | Auto mode rules |

**JSON (e.g. for non-MDM users or Bootstrap):**

```json theme={null}
{
  "codeSurface": {
    "sshHostSandboxUnavailable": "<warn|refuse>"
  },
  "workspace": {
    "autoModeRules": {
      "allow": ["<string>"],
      "soft_deny": ["<string>"],
      "hard_deny": ["<string>"],
      "environment": ["<string>"],
      "classifyAllShell": "<boolean>"
    }
  }
}
```

Update all devices before you put `autoModeRules` or `sshHostSandboxUnavailable` in a device profile. Older versions on Linux can refuse a profile with any key they do not know, and older versions on Windows refuse a profile with only such keys. The settings made in Setup then stop applying as well.

In this version too, a profile with either key replaces the settings made in Setup, so put everything that the device needs in the profile, such as its connection to your provider. As with any device profile, a computer's first one also blocks WSL sessions until `disableWslSessions` is set to `false` machine-wide (see that key's help). Where settings were made in Setup, the profile also cuts off network access for Code's shell commands on macOS and Linux until `coworkEgressAllowedHosts` is set in it.

Where a configuration server or the Admin Console sends your settings, set these keys there. In a device profile, they are dropped once the served settings apply. Older versions skip a key they do not know in served settings or a local configuration file, and apply the rest. On a Claude apps gateway, set them under these names in a policy's `desktop:` block. Gateways before version 2.1.295 won't start with either key there. Later gateways start, warn that they can't check the key, and pass it on as written.

**Changed:**

* **Breaking:** `inferenceGatewayAutoModeServerChecks`: now on when unset. On Gateway connections, your gateway's provider runs Auto mode's safety check, and requests carry session details. If no result comes back, Code waits five minutes for someone to pick Continue, then ends the turn. A gateway that refuses these requests with a 401 or 404 fails the turn. Setting the key to `false` takes effect after users relaunch and keeps the built-in check until Claude Code drops that check. Don't add the key to `gateway.yaml`: a Claude apps gateway won't start. See [what your gateway must pass through](/docs/third-party/claude-desktop/gateway#gateway-requirements-for-auto-mode-checks).
* **Breaking:** `userPluginMarketplacesEnabled`: when off, it now usually also stops `/plugin-authoring` and plugins kept in skills folders, along with their hooks and servers. Plain skills still load.
* `chatSessionRetentionDays`, `coworkSessionRetentionDays`: turning a connector or tool on or off, renaming, pinning and moving to a project no longer count as activity. Soon after updating, the app can permanently delete sessions that only those actions kept active. To keep them, set all three retention periods to 3650 days before updating, in the configuration that sets them.
* `allowedWorkspaceFolders`: in local Code sessions Claude can now read plans in Claude Code's `plans` folder, and write them there in Plan mode, even though that folder is outside the listed folders.
* `blockReadsOutsideWorkingDirectories`: when it is on, Code sessions in Auto and Bypass permissions modes ask first for more shell commands. They also refuse, with no prompt, a command that changes folder and then deletes everything there, such as `cd build && rm -rf *`.
* `inferenceStreamIdleTimeoutSec`: now also lengthens the wait for a gateway that sends no keep-alive pings. On the Code tab, values above 900 add nothing.
* `mcpPersistentAlwaysAllowEnabled`: when `false`, Claude now also asks again before it reads or acts on a private-network site saved for the built-in browser. It can still open that site without asking. `false` also turns off "Allow for all tasks" on tools of a plugin's remote MCP server that Claude Code runs.
* `managedMcpServers`: a person's MCP server from `claude_desktop_config.json` or an extension now stays off if its name matches a server listed here or in an organization plugin. A similar name counts, such as `Acme-Tools` and `acme_tools`, or `acme` and `acme (prod)`.
* `egressProxyPacUrl`: in local Code sessions, tools can now skip the proxy for GitHub hosts that the script answers `DIRECT` for. The key's help names those hosts. If the script answers `DIRECT` for all of them, every `github.com` subdomain skips the proxy too. This does not apply on the Claude API or in sessions that a Claude apps gateway manages.
* `otlpResourceAttributes`: a `service.name` set here now names Code sessions in place of `claude-code-desktop`. Dashboards that filter on the old name stop matching. Cowork and Chat keep `cowork`.
* `managedMcpServers[].toolPolicy` in a `policy-only` entry, and `orgPluginSettings[].tools[].permission`: `allow` now removes the prompt for a plugin's MCP server that Claude Code runs, but only in Chat and in Cowork's Manually approve mode, scheduled tasks included. The plugin must come from `allowedPluginMarketplaces`. Use the server's exact name: `allow` then covers that name in every such plugin, and a `"*"` tool entry also covers write tools. A wildcard `ask` or `blocked` outranks the `allow`. An `allow` that is already set takes effect when you update.
* `managedMcpServers[].toolPolicy` and `orgPluginSettings[].tools[].permission`: an `allow` on a plugin's MCP server that Claude Code runs can still leave the prompt in place. If you set `allowedPluginMcpServers` or `deniedPluginMcpServers`, or set `isLocalDevMcpEnabled` to `false`, the prompt stays unless the computer's own Claude Code managed settings have `"parentSettingsBehavior": "merge"` and no MCP server settings. The prompt also stays in tasks that were running when those two lists changed, and while a served change to those lists, or a served policy that doesn't allow the tool, waits for a relaunch.
* `mcpScheduledTaskApprovalLifetimeDays`: when the key is set to any value, including 0, a person's "Allow for all tasks" on a tool of a plugin's remote MCP server that Claude Code runs doesn't cover scheduled Cowork tasks. When the key is unset, it does, unless `mcpPersistentAlwaysAllowEnabled` is `false`. A choice made while the key was set still doesn't cover them after you unset it.
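
A minimal sketch of the `toolPolicy` part of a `policy-only` entry, assuming the server's exact name goes in `name`. The server and tool names are hypothetical, the field that marks the entry as `policy-only` is left out, and the comments must be removed before use because plain JSON does not accept them.

```jsonc theme={null}
{
  // Hypothetical: must match the plugin server's exact name.
  "name": "hypothetical-tracker",
  "toolPolicy": {
    // Hypothetical read tool: no prompt in Chat or Cowork's Manually approve mode.
    "hypothetical_list_issues": "allow",
    // Hypothetical write tool: blocked.
    "hypothetical_delete_issue": "blocked"
  }
}
```

Naming tools one by one avoids a `"*": "allow"` entry, which would also cover write tools.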

**v6.6395.1**

2026-11-18

No configuration changes in this release.

**v6.6395.0**

2026-11-17

**Changed:**

* `builtinToolPolicy` and `disabledBuiltinTools`: the tool name `SetGoal` takes the place of `ProposeGoal`. Entries that say `ProposeGoal` are still accepted.
* `remoteFileDownloads` (beta): when unset, it now allows all but blocked file types from SSH hosts and WSL in Code. It stays `limited` where the device has device policy for this app, a configuration server, the Admin Console or managed Claude Code settings. A configuration file installed by a script doesn't keep it `limited`, so set `limited` in that file.
* `skipWebFetchPreflight`: where `disabledBuiltinTools` lists `WebFetch`, Code sessions skip the WebFetch domain check, whatever this key says. Setup's Firewall allowlist then no longer lists `api.anthropic.com` as needed for that check.
* `mcpToolTimeoutSec`: a shell command in Chat and Cowork can now run for up to 600 seconds, or up to this value if it is set and lower. With the key unset, a command used to stop after about 3 minutes.
* `allowedWorkspaceFolders`: in local Code sessions the Read tool can now open a long tool result that its own session saved, outside the listed folders.
* `allowedWorkspaceFolders`: over SSH to Linux and Mac hosts, file work in the folders a session started with now continues while the app is away. A tighter list reaches a running session only once the app is back.
* `coworkEgressAllowedHosts`: while `builtinBrowserEnabled` is off, a list other than `*`, even an empty one, now limits Code-tab preview pages to listed hosts and loopback addresses. An unset list does not.
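
For illustration, the fragment below combines the timeout and preview-page changes. It uses the MDM key names rather than the nested JSON shape, the host name is hypothetical, and the comments are annotations only.

```jsonc theme={null}
{
  // Lower than 600, so shell commands in Chat and Cowork stop after 300 seconds.
  "mcpToolTimeoutSec": 300,
  "builtinBrowserEnabled": false,
  // Hypothetical host: previews can load it and loopback addresses only.
  "coworkEgressAllowedHosts": ["preview.example.com"]
}
```

A value above 600, such as 900, would leave the shell-command limit at 600 seconds.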

**v5.11492.5**

2026-11-13

No configuration changes in this release.

**v5.11492.2**

2026-11-13

No configuration changes in this release.

**v5.11492.0**

2026-11-12

| MDM key | Type | Description |
| - | - | - |
| [`remoteFileDownloads`](/docs/third-party/claude-desktop/configuration#remotefiledownloads) · Beta | `enum` | SSH and WSL file downloads |
| [`autoModeClassifierModel`](/docs/third-party/claude-desktop/configuration#automodeclassifiermodel) | `string` | Auto mode classifier model |
| [`builtinBrowserClientCertificateHosts`](/docs/third-party/claude-desktop/configuration#builtinbrowserclientcertificatehosts) | `string[]` | Sites allowed a client certificate in the built-in browser and preview panes |
| [`enforceConsoleSignInOrgList`](/docs/third-party/claude-desktop/configuration#enforceconsolesigninorglist) | `boolean` | Enforce Required organization for Claude Console sign-in |
| [`deploymentLogo`](/docs/third-party/claude-desktop/configuration#deploymentlogo) | `string` | Deployment logo |

**JSON (e.g. for non-MDM users or Bootstrap):**

```json theme={null}
{
  "codeSurface": {
    "remoteFileDownloads": "<all|limited|none>"
  },
  "workspace": {
    "autoModeClassifierModel": "<string>"
  },
  "builtinBrowser": {
    "clientCertificateHosts": ["<string>"]
  },
  "authentication": {
    "enforceConsoleSignInOrgList": "<boolean>"
  },
  "appearance": {
    "deploymentLogo": "<string>"
  }
}
```

`builtinBrowserClientCertificateHosts` is read at launch, from machine-wide device management only. A value in a local configuration file or in per-user Windows policy, or served by a bootstrap server or the Admin Console, is ignored.

`enforceConsoleSignInOrgList` is read from a device profile only. A value in a local configuration file, or served by a bootstrap server or the Admin Console, is ignored.

Versions 5.1231.0 and later already read `remoteFileDownloads`. It is new in the configuration reference.

Update all devices before you put any of these keys in a device profile. Older versions on Linux can refuse a profile with any key they do not know, and older versions on Windows refuse a profile with only such keys. The settings made in Setup then stop applying as well. The exception is `builtinBrowserClientCertificateHosts`: to keep sites working through the update, add it before updating, on macOS and in a Windows policy that also sets other keys.

A profile with `autoModeClassifierModel` or `enforceConsoleSignInOrgList` replaces the settings made in Setup, in this version too. A profile with only the other three keys leaves them in place.

As with any device profile, a computer's first one also blocks WSL sessions until `disableWslSessions` is set to `false` machine-wide (see that key's help). Where settings were made in Setup, it also cuts off network access for Code's shell commands on macOS and Linux until `coworkEgressAllowedHosts` is set. If the profile leaves the Setup settings in place, set `coworkEgressAllowedHosts` in Setup, because setting it in the profile would replace them.

**Changed:**

* **Breaking:** the built-in browser and preview panes now send a client certificate only to sites listed in `builtinBrowserClientCertificateHosts`. Other sites that require one stop loading there. Behind a proxy that requires one, list the proxy as `host:port`, or use `*` if it asks during each site's own connection. A device with no device management can't list any site.
* `managedMcpServers`: `sensitivityLabels` on a Microsoft 365 entry is now documented. It blocks Outlook email and Word, Excel, PowerPoint, PDF and MP4 files in OneDrive and SharePoint with the Purview labels you list. Update first: versions before 5.1231.0 block only files, or nothing.
* `managedMcpServers`: the published bootstrap schemas now require `command` or `platformOverrides` on a local (`stdio`) entry. They do not look inside `platformOverrides`, so the app can still drop an entry that passes.
* `claudeAiImport`: with `automatic3pImport`, most Cowork and Chat sessions copied by this version or later continue with no prompt to confirm. A scheduled task on Auto or Skip all approvals arrives on Auto. For a Cowork task, `autoModeEnabled` must be `true`. For a Code task, it must not be `false`.
* `autoUpdaterEnforcementHours` and `installedUpdateEnforcementHours`: with no number set, the restart on macOS now also waits while the keychain is locked, for up to 72 hours. With a number set, a locked keychain doesn't delay it.
* `coworkTabEnabled`, `chatTabEnabled` and `chatAdvancedFileAnalysisEnabled`: this release and later show users no in-app deprecation warning for these keys. Versions 4.16336.0 to 5.1231.2 can still show the warning from November 17, 2026 while any of the keys is set. Logs and the diagnostic report still list them.
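
The client-certificate change could be handled with a list like this sketch. Both host names and the port are hypothetical. It is shown as commented JSON for readability; the value is read only from machine-wide device management.

```jsonc theme={null}
{
  "builtinBrowserClientCertificateHosts": [
    // Hypothetical site that requires a client certificate.
    "intranet.example.com",
    // Hypothetical proxy that requires one, listed as host:port.
    "proxy.example.com:8443"
  ]
}
```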

**v5.1231.2**

2026-11-10

No configuration changes in this release.

**v5.1231.0**

2026-11-10

| MDM key | Type | Description |
| - | - | - |
| [`organizationAnnouncement`](/docs/third-party/claude-desktop/configuration#organizationannouncement) | `object` | Organization announcement |

**JSON (e.g. for non-MDM users or Bootstrap):**

```json theme={null}
{
  "appearance": {
    "announcement": {
      "title": "<string>",
      "body": "<string>",
      "placement": "<inline|modal>",
      "id": "<string>"
    }
  }
}
```

Update all devices before you put `organizationAnnouncement` in a device profile. Older versions on Linux refuse a profile with any key they do not know, and older versions on Windows refuse a profile with only such keys. The settings made in Setup then stop applying as well.

As with any device profile, a computer's first one also blocks WSL sessions. Where settings were made in Setup, it also cuts off network access for Code's shell commands on macOS and Linux until `coworkEgressAllowedHosts` is set in Setup.

**Changed:**

* `desktopHome`: where `coworkTabEnabled` is `false`, `chatTabEnabled` is not `true` and Code is on, an unset key reads as `off` at launches after 12:00 PM PT on November 10, 2026, so people keep only Code. From 12:00 PM PT on December 17, 2026, it reads as `standard` in that case too. Versions 4.4212.0 to 4.23118.1 read it as `standard` in that case at launches after 12:00 PM PT on November 10. A key set to `off` stays `off`. Where a configuration server sends the settings, set the key there too.
* `managedMcpServers`: a local entry can leave out its own `command` when `platformOverrides` gives one for at least one operating system. It then runs only on those systems. The entry is dropped on every device if `win32`, `darwin` or `linux` has other values, such as `args`, but no `command`. It is also dropped if `platformOverrides` holds any other name, such as `windows`, unless all three have a `command`. Keep each server in one entry: two entries with the same name make the whole list unreadable, so no managed server starts and plugins' MCP tools are blocked. Older versions drop an entry with no `command` of its own, and if every entry in the list is dropped, the app blocks plugins' MCP tools. Update all devices first, or give the entry its own `command`, in which case the server runs on every system.
* `claudeAiImport`: with `automatic3pImport`, the copy now keeps Cowork projects' descriptions and folders, and Cowork sessions' folders. The folders are connected again without asking the person, so Cowork can read and change their files as before the move.
* `mcpScheduledTaskApprovalLifetimeDays`: also sets how many days a scheduled Cowork task's approval to delete files in one of its folders lasts, and `0` turns that approval off. Where it is unset, that approval lasts 30 days, and a task's other approvals still have no limit.
* `sessionStatusLine`: the program also receives `cost.total_cost_usd` while `inferenceModelPricingEnabled` is on.
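
A sketch of one local `managedMcpServers` entry with no `command` of its own, which would run on Windows and macOS only. The server name, paths and argument are hypothetical, other required entry fields are omitted, and the comments are annotations that plain JSON does not accept.

```jsonc theme={null}
{
  // Hypothetical name; use each name in one entry only.
  "name": "hypothetical-docs",
  "platformOverrides": {
    // Use "win32", not "windows". Each listed system needs its own command.
    "win32": {
      "command": "C:\\Program Files\\Hypothetical\\docs-mcp.exe",
      "args": ["--hypothetical-flag"]
    },
    "darwin": {
      "command": "/usr/local/bin/hypothetical-docs-mcp"
    }
    // No "linux" member, so the server does not run on Linux.
  }
}
```

Adding a `linux` member with `args` but no `command` would drop this entry on every device.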

**v4.23118.1**

2026-11-09

No configuration changes in this release.

**v4.23118.0**

2026-11-05

| MDM key | Type | Description |
| - | - | - |
| [`disableDesktopLocalSessions`](/docs/third-party/claude-desktop/configuration#disabledesktoplocalsessions) | `boolean` | Disable local Code sessions |
| [`sshConfigs`](/docs/third-party/claude-desktop/configuration#sshconfigs) · Beta | `object[]` | SSH connections |
| [`disableWslSessions`](/docs/third-party/claude-desktop/configuration#disablewslsessions) | `boolean` | Block WSL sessions |
| [`claudeCodeProcessWrapperEnabled`](/docs/third-party/claude-desktop/configuration#claudecodeprocesswrapperenabled) | `boolean` | Use Claude Code’s corporate launcher |

**JSON (e.g. for non-MDM users or Bootstrap):**

```json theme={null}
{
  "codeSurface": {
    "disableDesktopLocalSessions": "<boolean>",
    "sshConfigs": [
      {
        "id": "<string>",
        "name": "<string>",
        "sshHost": "<string>",
        "sshPort": "<integer>",
        "sshIdentityFile": "<string>"
      }
    ]
  },
  "workspace": {
    "disableWslSessions": "<boolean>",
    "claudeCodeProcessWrapperEnabled": "<boolean>"
  }
}
```

`disableWslSessions` is read from an MDM profile only. A value in a local configuration file, or served by a bootstrap server or the Admin Console, is ignored.

Earlier versions already read these four keys. They are new in the configuration reference.
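
Filled in, the `sshConfigs` shape might look like the sketch below. All values are hypothetical, it assumes `sshPort` is written as a bare JSON number, and the comments must be removed before use.

```jsonc theme={null}
{
  "codeSurface": {
    "sshConfigs": [
      {
        // Hypothetical connection details.
        "id": "hypothetical-build-01",
        "name": "Build server",
        "sshHost": "build01.example.com",
        // Assumed: a number, not the quoted placeholder.
        "sshPort": 22,
        "sshIdentityFile": "~/.ssh/hypothetical_key"
      }
    ]
  }
}
```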

**Changed:**

* `claudeAiImport`: with `exportEnabled`, an export now also holds attached files, projects and their files, memory, scheduled tasks, saved skills, uploaded plugins, some app preferences and local MCP servers. Passwords or API keys in them are included. Sign-ins and the servers' variable values are not. With `enabled`, Import brings these from another device's export once the user confirms that it is their own. Tasks, plugins and skills arrive turned off.
* `disableNonessentialServices`: also stops the Code tab from reading the status of GitLab merge requests and Gerrit changes. GitHub is not affected.

**Removed:**

* **Breaking:** `organizationPluginsUrl`: plugins it installed no longer load, even where the key is still set. Use `allowedPluginMarketplaces` instead.

**v4.16336.0**

2026-11-03

| MDM key | Type | Description |
| - | - | - |
| [`inferenceGatewayAutoModeServerChecks`](/docs/third-party/claude-desktop/configuration#inferencegatewayautomodeserverchecks) | `boolean` | Server-side Auto mode checks |
| [`deploymentMode`](/docs/third-party/claude-desktop/configuration#deploymentmode) | `enum` | Deployment mode |

**JSON (e.g. for non-MDM users or Bootstrap):**

```json theme={null}
{
  "inference": {
    "autoModeServerChecks": "<boolean>"
  },
  "authentication": {
    "deploymentMode": "<any|3p|1p>"
  }
}
```

`deploymentMode` is read from device management or a local configuration file only. A value served by a bootstrap server is ignored. Setup in this version offers only `deploymentMode`, so a profile made there with `3p` still offers Claude.ai sign-in on earlier versions, which read only `disableDeploymentModeChooser`. Until all devices are updated, also set that key to `true` in the profile.
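
During a mixed-version rollout, a profile could carry both keys, as in this sketch. It uses the MDM key names in commented JSON for readability only; the actual profile format depends on your device management.

```jsonc theme={null}
{
  // Read by this version and later.
  "deploymentMode": "3p",
  // Read by earlier versions; keep until all devices are updated.
  "disableDeploymentModeChooser": true
}
```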

**Changed:**

* **Breaking:** `desktopHome`: at launches after 12:00 PM PT on November 10, 2026, an unset key reads as `standard` even where `chatSessionRetentionDays` is set. New conversations that are Cowork tasks are deleted by `coworkSessionRetentionDays`, not by `chatSessionRetentionDays`, so set both. Administrators see a configuration warning where the two differ.
* `sessionStatusLine`: a new member, `platformOverrides`, sets a different program for `win32`, `darwin` or `linux`. Devices on a system you leave out run the setting's own program. An older version rejects the whole setting when `platformOverrides` is present and shows no status line, so add it only after all devices are updated.
* `coworkEgressAllowedHosts`: on a device whose only configuration is a local file, even one copied by a script, leaving the key unset no longer keeps the Code tab's shell commands off the network, unless `blockReadsOutsideWorkingDirectories` is on. An empty list still allows no host for shell commands where Claude Code's sandbox runs. Cowork and Chat are unchanged.
* A setting past its deprecation date, such as `organizationPluginsUrl`, is now ignored instead of raising a configuration error. A device profile that holds only such settings now has no effect; previously it locked local settings and set aside a served configuration. If the Enterprise Admin Console delivers the device's configuration, that configuration applies again, and its retention periods then permanently delete idle sessions.
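
A minimal sketch of a per-system status line, where each override holds a `command` member like the setting itself. The program paths are hypothetical, and the comments are annotations only.

```jsonc theme={null}
{
  "appearance": {
    "sessionStatusLine": {
      // Hypothetical path: runs on macOS and Linux, which have no override here.
      "command": "/usr/local/bin/hypothetical-status",
      "platformOverrides": {
        // Hypothetical path for Windows devices, under a Program Files folder.
        "win32": { "command": "C:\\Program Files\\Example\\hypothetical-status.exe" }
      }
    }
  }
}
```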

**Deprecated:**

* `coworkTabEnabled`, `chatTabEnabled` and `chatAdvancedFileAnalysisEnabled`: use `desktopHome`. This release and later ignore them from 12:00 PM PT on December 17, 2026, and earlier releases go on reading them. Users see an in-app warning from November 17, 2026 while one is still set. They are no longer in the policy templates.
* `sessionRetentionHold`: this release and later ignore it from 12:00 PM PT on December 17, 2026, and retention periods then permanently delete the idle sessions it kept. To keep those sessions, first set all three retention periods to 3650 days in the configuration that sets them and in each per-group policy that sets one of them. With a configuration server or the Enterprise Admin Console, set them there, not in the device profile. Wait until devices have the new periods, then remove the key. Users see no warning in the app. The key is no longer in the configuration reference or the policy templates, so a device profile rebuilt from the new templates drops it: set the periods first.

**v4.4212.0**

2026-10-29

| MDM key | Type | Description |
| - | - | - |
| [`skillScanningEnabled`](/docs/third-party/claude-desktop/configuration#skillscanningenabled) · Beta | `boolean` | Scan user-created skills |
| [`projectsEnabled`](/docs/third-party/claude-desktop/configuration#projectsenabled) | `boolean` | Allow projects |
| [`sessionStatusLine`](/docs/third-party/claude-desktop/configuration#sessionstatusline) | `object` | Status line |

**JSON (e.g. for non-MDM users or Bootstrap):**

```json theme={null}
{
  "workspace": {
    "skillScanningEnabled": "<boolean>",
    "projectsEnabled": "<boolean>"
  },
  "appearance": {
    "sessionStatusLine": {
      "command": "<string>"
    }
  }
}
```

**Changed:**

* **Breaking:** `desktopHome`: at launches after 12:00 PM PT (20:00 UTC) on November 10, 2026, an unset key reads as `standard`: Unified Claude opens with Cowork on, even where `coworkTabEnabled` is `false`. In 4.29, an unset key did so only where Cowork was on. `chatTabEnabled` and `chatAdvancedFileAnalysisEnabled` have no effect under `standard`.
* `sshClientPath`: on Windows, a value may begin with `%LOCALAPPDATA%\`, which the app reads as the signed-in user's own local app data folder. It counts only when machine-wide policy (HKLM) itself sets it as a plain string (REG_SZ), with `sshTransport: system-openssh` set by an administrator, and only while Claude does not run with administrator rights. Otherwise SSH sessions do not connect. Where a configuration server is in use, it must repeat this value and `sshTransport`, or the device's values are not used. The user can replace a program in that folder, so with such a value that user can get around this key and `sshHostAllowlist`, and the program can see SSH passwords.
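
The pair of values that HKLM policy sets, and that a configuration server repeats, might look like this sketch. It uses the MDM key names, so the nesting in served JSON may differ. The folder under `%LOCALAPPDATA%` is hypothetical, and the comments are annotations only.

```jsonc theme={null}
{
  // Hypothetical folder. Backslashes are doubled in JSON but single in a REG_SZ value.
  "sshClientPath": "%LOCALAPPDATA%\\hypothetical-ssh\\ssh.exe",
  // Required alongside the path above.
  "sshTransport": "system-openssh"
}
```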

**v4.29.0**

2026-10-27

| MDM key | Type | Description |
| - | - | - |
| [`inferenceTokenWarningPercent`](/docs/third-party/claude-desktop/configuration#inferencetokenwarningpercent) | `integer` | Token limit warning |

**JSON (e.g. for non-MDM users or Bootstrap):**

```json theme={null}
{
  "appearance": {
    "tokenLimitWarningPercent": "<integer>"
  }
}
```

**Changed:**

* `desktopHome`: from November 10, 2026 (12:00 PM PT, by the device's clock), an unset key opens Unified Claude at the app's next launch. With Cowork on, it reads as `standard`, under which `chatTabEnabled` and `chatAdvancedFileAnalysisEnabled` have no effect. A deployment with Cowork on that sets `chatSessionRetentionDays`, and does not set `coworkSessionRetentionDays` to the same number of days, keeps its current view. Earlier releases are unchanged.
* `inferenceModels`: an entry accepts `behavesAs`, the Claude model behind a Model ID that Claude Desktop cannot identify, such as a gateway alias. The ID then gets that model's effort levels and limits. Once any entry sets it, sessions that Claude Desktop starts no longer read a person's own `modelPicker` setting from Claude Code's settings.
* `managedMcpServers`: a remote entry accepts `defaultState`. Set it to `"off"` and the connector stays out of each person's sessions until they turn it on under Connectors in the + menu. Adding `"off"` to a connector in use turns it off for everyone who has not switched it on.
* `managedMcpServers`: a remote entry's `oauth` accepts `omitResource`. Set it to `true` when the identity provider rejects the OAuth `resource` parameter (Microsoft Entra ID: AADSTS9010010). It needs the entry's client ID, a scope that names the API, and exactly one sign-in server: a tenant ID, one authorization server, or an authorization URL and token URL. Otherwise the server is not loaded.
* `managedMcpServers`: a local, remote or web search entry accepts `platformOverrides`, which gives it a different command, arguments, environment or helper on Windows, macOS or Linux. A setting left out keeps the entry's own. A mistake under any operating system drops the server on every device. Earlier releases use the entry's own settings on every device.
* `managedMcpServers`: a local or remote entry accepts `toolTimeoutSec`, how many seconds (5 to 3,600) Claude waits for one tool call to that server, in place of `mcpToolTimeoutSec` for that server.
* `managedMcpServers` with `server: "github"`: `pull_request_review_write` now asks before every call whatever `toolPolicy` says, and is refused where Claude can show no prompt. `toolPolicy` can still block it. The connector is updated to github-mcp-server v2.0.2, whose new tools that make changes ask before every call unless `toolPolicy` allows them by name or with `"*"`.
* `managedMcpServers` with `server: "microsoft365"`: each user's saved sign-in is now kept per `tenantId`, `clientId`, `azureCloud` and `continuousAccessEvaluation`, so a change to any of them starts users from a fresh sign-in. Users who had connected sign in again once after this update.
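
The new remote-entry members can be combined roughly as follows. This is a sketch: the name, address, timeout and OAuth identifiers are hypothetical, and the comments must be removed before use.

```jsonc theme={null}
{
  "name": "hypothetical-crm",
  "transport": "http",
  // The server address.
  "url": "https://mcp.example.com/mcp",
  // Stays out of sessions until each person turns it on under Connectors.
  "defaultState": "off",
  // Overrides mcpToolTimeoutSec for this server; allowed range is 5 to 3,600.
  "toolTimeoutSec": 120,
  "oauth": {
    "omitResource": true,
    // Client ID, a scope naming the API, and one sign-in server.
    "clientId": "hypothetical-client-id",
    "scope": "api://hypothetical-crm/.default",
    "tenantId": "hypothetical-tenant-id"
  }
}
```

The tenant ID is the only sign-in server given here; adding an authorization server as well would keep the server from loading.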

**v3.6556.2**

2026-10-22

No configuration changes in this release.

**v3.6556.1**

2026-10-22

| MDM key | Type | Description |
| - | - | - |
| [`installedUpdateEnforcementEnabled`](/docs/third-party/claude-desktop/configuration#installedupdateenforcementenabled) | `boolean` | Restart to apply installed updates |
| [`installedUpdateEnforcementHours`](/docs/third-party/claude-desktop/configuration#installedupdateenforcementhours) | `integer` | Installed-update enforcement window |
| [`quickEntryScreenshotsEnabled`](/docs/third-party/claude-desktop/configuration#quickentryscreenshotsenabled) | `boolean` | Allow screenshots of the screen and other apps |
| [`quickEntryFileSharingEnabled`](/docs/third-party/claude-desktop/configuration#quickentryfilesharingenabled) | `boolean` | Allow sharing files open in other apps |

**JSON (e.g. for non-MDM users or Bootstrap):**

```json theme={null}
{
  "autoUpdate": {
    "installedUpdateEnforcement": {
      "enabled": "<boolean>",
      "enforcementHours": "<integer>"
    }
  },
  "workspace": {
    "quickEntry": {
      "screenshotsEnabled": "<boolean>",
      "fileSharingEnabled": "<boolean>"
    }
  }
}
```

**Changed:**

* A `managedMcpServers` entry accepts `headersHelperArgs` (remote and web search entries) or `envHelperArgs` (local entries): arguments for its helper script. Its helpers, `oauth.clientSecretHelper` included, also get the entry's `name` in `CLAUDE_CODE_MCP_SERVER_NAME`. Earlier releases ignore the lists and run the helper with no arguments.
* `allowedPluginMarketplaces`: moving an entry to a new source keeps its installed plugins when the new entry's `expectedName`, set in the same change, is the old marketplace's name. Plugins that the marketplace takes from another repository are still uninstalled.
* `allowedWorkspaceFolders` on SSH hosts: an entry is left out, and allows nothing, unless it is a full path for that host with no `..` (`~/work`, not `work`; on Windows `C:\work`, not `\work`). A symbolic link listed inside another listed folder is left out too: list the folder it points to.
* `allowedWorkspaceFolders`: a read-only entry whose `%VAR%` is unset or unsupported on a device (any `%VAR%` on an SSH host) is no longer ignored. It now makes the folder holding the variable read-only: `~/Work` for `~/Work/%X%/a`, or every allowed folder if the entry starts with the variable. A variable that only another operating system sets (`%APPDATA%` on macOS or on an SSH host) still leaves the entry without effect there.
* `disableAutoUpdates`: when a newer version is installed while Claude is open, the app now offers to relaunch into it (macOS, Linux, and the MSIX package on Windows).
* `managedMcpServers` with `server: "github"`: nine more write tools, among them `issue_write`, `pull_request_review_write` and `label_write`, now ask before every call. A `toolPolicy` key with a tool's exact name, or `"*"`, can still allow them. `actions_run_trigger` now asks before every call whatever `toolPolicy` says, and `toolPolicy` can still block it.
* `sshClientPath` (beta) on Windows accepts Git for Windows' `ssh.exe` or another OpenSSH 8.5 or newer under Program Files, where device management, or the bootstrap server it names, sets the key and also sets `sshTransport` to `system-openssh`.
* `updateViaUpdatesHost`: where `bootstrapUrl` is on `config.claude.com` and `bootstrapEnabled` is not off, update checks use `releases.claude.com` whatever this key says. Earlier releases do so only with the key on.
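
A sketch of a remote entry that passes arguments to its helper script. The path and arguments are hypothetical, and the comments are annotations only.

```jsonc theme={null}
{
  // The helper receives this value in CLAUDE_CODE_MCP_SERVER_NAME.
  "name": "hypothetical-wiki",
  "transport": "http",
  // Hypothetical address and script path.
  "url": "https://wiki.example.com/mcp",
  "headersHelper": "/usr/local/bin/hypothetical-get-headers",
  // Hypothetical arguments; earlier releases run the helper without them.
  "headersHelperArgs": ["--audience", "wiki"]
}
```

Have the script fail when a needed argument is missing, because a version that does not know this setting passes none.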

**v3.1623.4**

2026-10-22

**Changed:**

* `isLocalDevMcpEnabled` set to `false`, and `allowedPluginMcpServers`: a local MCP server from Claude Code's `managed-mcp.json` that uses `${VAR}` only in its `env` values now runs. One with a variable in its command or arguments is still stopped.

**v3.1623.1**

2026-10-21

No configuration changes in this release.

**v3.1623.0**

2026-10-20

| MDM key | Type | Description |
| - | - | - |
| [`releaseChannel`](/docs/third-party/claude-desktop/configuration#releasechannel) | `enum` | Release channel |
| [`quickEntryDefaultShortcut`](/docs/third-party/claude-desktop/configuration#quickentrydefaultshortcut) | `string` | Default Quick Entry shortcut |

**JSON (e.g. for non-MDM users or Bootstrap):**

```json theme={null}
{
  "autoUpdate": {
    "releaseChannel": "<stable|staggered>"
  },
  "workspace": {
    "quickEntryDefaultShortcut": "<string>"
  }
}
```

**Changed:**

* A remote or local `managedMcpServers` entry accepts an `icon` value: a PNG or JPEG as a base64 `data:` URI of at most 4,096 characters. Any other non-blank value is ignored, with a configuration warning. Earlier releases ignore `icon` and keep the entry.
* `builtinToolPolicy` accepts every built-in tool name this release's Claude Code publishes, such as `CronCreate` or `LSP`. An earlier release drops each name it does not know with a configuration error and, if none is left, asks before each tool it knows.
* `isLocalDevMcpEnabled`: `false` now also stops local MCP servers from three more sources: plugins (including your organization's marketplaces, but not the org-plugins directory), Claude Code's `managed-mcp.json` if the servers use `${VAR}`, and, in Code, Claude Code's own configuration files.
* `relaunchEnforcementHours`: there is no waiting period when a device-management profile that sets more than the app-behavior keys first applies to an app that started without a profile, and the app will run on that profile after restarting.
* `sshHostAllowlist` (beta): a session's jump hosts (`ProxyJump`, or a `ProxyCommand` written `ssh -W %h:%p host`) must now be on the list too, by `HostName`.
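
For example, suppose a hypothetical host `build01.example.com` is reached with `ProxyJump bastion`, where the `bastion` alias has `HostName bastion.example.com`. Assuming the key takes a list of host name strings, the allowlist might look like this sketch (the comments are annotations only).

```jsonc theme={null}
{
  "sshHostAllowlist": [
    // Hypothetical target host.
    "build01.example.com",
    // Hypothetical jump host, listed by HostName rather than by the alias "bastion".
    "bastion.example.com"
  ]
}
```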

**v2.42304.2**

2026-10-19

No configuration changes in this release.

**v2.42304.0**

2026-10-15

**Changed:**

* `chatAdvancedFileAnalysisEnabled` and `coworkEgressAllowedHosts`: commands in Chat's file-analysis sandbox can now reach the listed hosts. With no list, or an empty one, they have no network access.
* `mcpPersistentAlwaysAllowEnabled`: `false` now also applies to Code sessions on the device, in WSL and over SSH.
* `claudeAiImport.automatic3pImport` now also reinstalls, without asking, the optional plugins that a user had switched on from any optional `allowedPluginMarketplaces` entry with the same source in the old and new organization.

**v2.37337.1**

2026-10-13

| MDM key | Type | Description |
| - | - | - |
| [`developerModeEnabled`](/docs/third-party/claude-desktop/configuration#developermodeenabled) | `boolean` | Allow Developer Mode |

**JSON (e.g. for non-MDM users or Bootstrap):**

```json theme={null}
{
  "workspace": {
    "developerModeEnabled": "<boolean>"
  }
}
```

**Changed:**

* `coworkEgressAllowedHosts`: your inference provider's, gateway's, and OTLP collector's hosts and `api.anthropic.com` are no longer added automatically. List them if tools call them.
* `managedMcpServers[].toolPolicy`: a value other than `allow`, `ask`, or `blocked` now blocks that tool, and a `toolPolicy` that is not a map of tool names blocks every tool. The entry is kept, with a configuration error, instead of being dropped.
* `sshTransport` (beta): a value that cannot be read now counts as `builtin`.
* `disableNonessentialServices` no longer turns off Chart.js, Grid.js, and Mermaid in artifacts, which now come with the app.
* `modelCatalogEnabled`: with `false`, picker names, descriptions, and effort options now come from the catalog bundled with the app.
* `coworkTabEnabled`: with `false`, Cowork tasks now stay listed in the sidebar and open read-only instead of disappearing.
* `disabledBuiltinTools`: a `WebFetch` or bare `Bash` entry added by device management now also applies to open Cowork and Chat conversations, and a tool name spelled with underscores or hyphens raises a configuration warning.
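
A minimal sketch of the egress and `toolPolicy` changes in flat-key form. The gateway host, server name, URL, and tool names are hypothetical, and the entry's `url` field is an assumption. Remove the comments before deploying.

```jsonc theme={null}
{
  // No longer added automatically: list these only if tools call them.
  "coworkEgressAllowedHosts": [
    "api.anthropic.com",
    "gateway.example.com" // hypothetical gateway host
  ],
  "managedMcpServers": [
    {
      "name": "example-tickets",            // hypothetical
      "transport": "http",
      "url": "https://mcp.example.com/mcp", // hypothetical; field name assumed
      // Must be a map of tool names; any value other than these three blocks that tool.
      "toolPolicy": {
        "search_tickets": "allow",  // hypothetical tool
        "update_ticket": "ask",     // hypothetical tool
        "delete_ticket": "blocked"  // hypothetical tool
      }
    }
  ]
}
```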

**Removed:**

The former key names below are now unrecognized: the setting no longer applies and the deprecation notice no longer appears. This supersedes the post-cut-off behavior that the v1.40609.0 entry describes for these names.

* `isDxtEnabled`: use `isDesktopExtensionEnabled` instead. Until you do, extensions are off on third-party deployments and allowed on standard deployments.
* `isDxtSignatureRequired`: use `isDesktopExtensionSignatureRequired` instead. Until you do, unsigned extensions load.
* `enduserAttribution`: use `endUserAttribution` instead. Until you do, end-user attribution is on. In the Windows registry, where names ignore case, the former name still reads as `endUserAttribution`.
* `trustBootstrapLocalExec`: use `trustBootstrapDelivery` instead. Until you do, a `bootstrapUrl` set by device management (on Windows, machine policy only) is trusted without asking each user, and any other `bootstrapUrl` asks each user.
* `inferenceGatewayHeaders`: use `inferenceCustomHeaders` instead. Until you do, no custom inference headers are sent.
* The deprecation notices are also removed for these spellings, which are listed under v1.40609.0 and stopped being accepted on October 7, 2026: header maps written as a string or list, `inferenceGatewayAuthScheme: "auto"`, `ask-session`, the older `managedMcpServers` entry forms, and the `orgPluginSettings` record form. Such a value is now reported like any other invalid value.
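
The renames above can be sketched as one flat-key configuration. The boolean values are illustrative choices, not defaults, and the header name and value are hypothetical. Remove the comments before deploying.

```jsonc theme={null}
{
  "isDesktopExtensionEnabled": true,           // was isDxtEnabled
  "isDesktopExtensionSignatureRequired": true, // was isDxtSignatureRequired
  "endUserAttribution": false,                 // was enduserAttribution
  "trustBootstrapDelivery": true,              // was trustBootstrapLocalExec
  // was inferenceGatewayHeaders; a JSON object, not a string or list
  "inferenceCustomHeaders": {
    "X-Example-Team": "platform" // hypothetical header
  }
}
```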

**v2.31226.1**

2026-10-09

No configuration changes in this release.

**v2.31226.0**

2026-10-08

| MDM key | Type | Description |
| - | - | - |
| [`otlpAttrMaxChars`](/docs/third-party/claude-desktop/configuration#otlpattrmaxchars) | `integer` | Telemetry attribute length limit |
| [`desktopHome`](/docs/third-party/claude-desktop/configuration#desktophome) | `enum` | Desktop home |

**JSON (e.g. for non-MDM users or Bootstrap):**

```json theme={null}
{
  "otlp": {
    "attrMaxChars": "<integer>"
  },
  "chatSurface": {
    "desktopHome": "<standard|off>"
  }
}
```

**Changed:**

* `allowedWorkspaceFolders`: in SSH sessions Claude's file tools can no longer modify a folder marked `ro`, as in a local Code session. Not enforced on Windows hosts, or on a host with Claude Code managed settings of its own (unless they set `parentSettingsBehavior` to `merge`).
* `claudeAiImport.automatic3pImport` now also brings over the following, including on computers that moved under an earlier release:
  * Cowork artifacts, projects, memory, and global instructions
  * scheduled tasks from Cowork and Code
  * uploaded plugins (unless `userPluginUploadsEnabled` is off)
  * saved skills (unless `skillCreationEnabled` is off)
  * the optional plugins a user had on from the organization's plugins directory, or from a marketplace served from its gateway's or bootstrap server's own address
* `inferenceModels[].prefer1m` and `modelPrefer1mContext`: each model that offers 1M context and has the preference now shows a single model picker entry, and its new sessions start at 1M whichever entry a user had picked. Earlier releases only moved the starting selection of the first model.

**v2.26454.2**

2026-10-07

No configuration changes in this release.

**v2.26454.0**

2026-10-06

| MDM key | Type | Description |
| - | - | - |
| [`microsoftAuthDefaultAccount`](/docs/third-party/claude-desktop/configuration#microsoftauthdefaultaccount) | `enum` | Microsoft 365 sign-in with the Windows account |

**JSON (e.g. for non-MDM users or Bootstrap):**

```json theme={null}
{
  "authentication": {
    "microsoftAuthDefaultAccount": "<enabled|disabled>"
  }
}
```

**Changed:**

* `claudeAiImport` accepts a new `allowedOrganizationUuids` value, a list of Claude.ai organization IDs. When it is set, users can import history only by signing in to Claude.ai, and only from an organization on the list; a sign-in to any other organization or to a personal account is refused, and importing from a file or from earlier sessions on this computer is turned off. The list turns nothing on by itself, and `automatic3pImport` is not affected. Earlier releases ignore the list and keep allowing every import they allowed before, so the list limits imports only on devices running this release or later.
* `disableAutoUpdates` now also decides when Cowork's workspace is downloaded: unless it is `true`, the download happens in the background instead of at the first task.
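
A minimal sketch of `allowedOrganizationUuids`, assuming you want imports on but limited to one organization. The all-zero ID is a placeholder. Remove the comments before deploying.

```jsonc theme={null}
{
  "claudeAiImport": {
    "enabled": true, // still needed: the list turns nothing on by itself
    "allowedOrganizationUuids": [
      "00000000-0000-0000-0000-000000000000" // placeholder for your organization ID
    ]
  }
}
```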

**Deprecated** (no end date has been set; this release and later keep reading the original spelling):

* `inferenceGatewayAuthScheme: "sso"`: use `inferenceCredentialKind: "interactive"` instead. If `inferenceCredentialKind` is not set, this release and later keep reading the original spelling as `inferenceCredentialKind: "interactive"` after October 7, 2026. Earlier releases stop reading it on that date, as announced under v1.40609.0.

**v2.19675.1**

2026-10-05

**Changed:**

* `allowedWorkspaceFolders`, when set, now also limits which of a project's folders a chat can read: only those inside a listed folder.

**v2.19675.0**

2026-10-01

No configuration changes in this release.

**v2.16120.0**

2026-09-29

| MDM key | Type | Description |
| - | - | - |
| [`deniedPluginMcpServers`](/docs/third-party/claude-desktop/configuration#deniedpluginmcpservers) | `object[]` | Blocked plugin MCP servers |

**JSON (e.g. for non-MDM users or Bootstrap):**

```json theme={null}
{
  "mcp": {
    "deniedPluginServers": [
      {
        "serverUrl": "<string>"
      }
    ]
  }
}
```

**Changed:**

* `userPluginMarketplacesEnabled`: when set to `false`, plugin marketplaces your organization did not provision are now hidden in every tab, and installs and updates from them are refused. Sessions the app starts load plugins only from your organization's marketplaces, the organization plugins directory, the app's own uploads, and the user's own skills folder. Nothing is deleted, and removing the key or setting it to `true` restores the hidden marketplaces. Earlier releases only blocked adding marketplaces, so on devices where the key is already `false`, plugins from marketplaces that users had already added stop loading once the app updates.

**v2.9939.4**

2026-09-27

No configuration changes in this release.

**v2.9939.2**

2026-09-24

**Changed:**

* `autoModeEnabled` no longer defaults to `false`. Left unset, the Code tab offers Auto mode and new Code tab sessions start in it where the model supports it; `true` does the same and also offers it in Cowork (Cowork sessions still start by asking before each action unless the user last picked "Automatically approve"); `false` removes it from both tabs. Earlier releases treat an unset key as `false`, so Auto mode stays off on devices that have not updated.
* `inferenceIdpOidc` and `inferenceGatewayOidc`: besides a web address, `resource` now accepts an identifier with its own non-web scheme, such as an AD FS relying-party identifier (`urn:…`), which is sent to the identity provider exactly as written. A value with no scheme is still sent as `https://<value>`. Earlier releases accept only a web address here and ignore the whole sign-in object, not just `resource`, when it carries such an identifier, so deploy one only after every device has updated.
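
A minimal sketch of a non-web `resource`, using the nested `inference.credential.oidc` shape listed under v2.7032.0. The client ID, issuer, and URN are hypothetical, and other fields your provider needs are omitted. Remove the comments before deploying.

```jsonc theme={null}
{
  "inference": {
    "credential": {
      "oidc": {
        "clientId": "example-client-id",           // hypothetical
        "issuer": "https://adfs.example.com/adfs", // hypothetical
        "resource": "urn:example:gateway"          // hypothetical; sent exactly as written
      }
    }
  }
}
```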

**v2.7032.0**

2026-09-22

| MDM key | Type | Description |
| - | - | - |
| [`inferenceIdpAuthFlow`](/docs/third-party/claude-desktop/configuration#inferenceidpauthflow) | `enum` | Identity provider sign-in flow |
| [`inferenceIdpOidc`](/docs/third-party/claude-desktop/configuration#inferenceidpoidc) | `object` | Identity provider (OIDC) |
| [`mcpScheduledTaskApprovalLifetimeDays`](/docs/third-party/claude-desktop/configuration#mcpscheduledtaskapprovallifetimedays) | `integer` | Scheduled-task tool approval lifetime |
| [`keepAwakeEnabled`](/docs/third-party/claude-desktop/configuration#keepawakeenabled) | `boolean` | Allow keep awake |

**Set in the Claude admin console only:**

* [`disableLocalConfigCache`](/docs/third-party/claude-desktop/configuration#disablelocalconfigcache): Keep only your organization ID and restrictions on disk

**JSON (e.g. for non-MDM users or Bootstrap):**

```json theme={null}
{
  "inference": {
    "credential": {
      "authFlow": "<browser|broker>",
      "oidc": {
        "clientId": "<string>",
        "issuer": "<string>",
        "authorizationUrl": "<string>",
        "tokenUrl": "<string>",
        "bearerTokenType": "<id_token|access_token>",
        "scopes": "<string>",
        "appendOfflineAccess": "<boolean>",
        "resource": "<string>",
        "redirectPort": "<integer>",
        "redirectHost": "<127.0.0.1|localhost>",
        "additionalRedirectReferrerHosts": "<string>"
      }
    }
  },
  "mcp": {
    "scheduledTaskApprovalLifetimeDays": "<integer>"
  },
  "workspace": {
    "keepAwakeEnabled": "<boolean>"
  }
}
```

**Changed:**

* `inferenceCredentialKind` accepts `external-idp` for the gateway and Bedrock providers: users sign in through your organization's OpenID Connect identity provider (`inferenceIdpOidc`, `inferenceIdpAuthFlow`) and the token is sent as the Bearer credential. On Bedrock, the token goes to a token-validating proxy at `inferenceBedrockBaseUrl`, which this kind requires.

**Deprecated** (no end date has been set; the original spellings keep working):

* `inferenceCredentialKind: "interactive"` together with `inferenceGatewayOidc` (gateway): use `"external-idp"` instead once every desktop in the fleet is on 2.7032.0 or later; 2.7032.0 and later read the original spelling as `"external-idp"`.
* `inferenceGatewayOidc`: use `inferenceIdpOidc` with `inferenceCredentialKind: "external-idp"` instead, once every desktop in the fleet is on 2.7032.0 or later.
* `inferenceGatewayOidcAuthFlow`: use `inferenceIdpAuthFlow` together with `inferenceIdpOidc` instead, once every desktop in the fleet is on 2.7032.0 or later.
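
A sketch of a gateway configuration after these three replacements, in flat-key form. It assumes the flat `inferenceIdpOidc` object takes the same fields as the nested `oidc` object above; the client ID and issuer are hypothetical. Remove the comments before deploying.

```jsonc theme={null}
{
  "inferenceCredentialKind": "external-idp", // was "interactive"
  "inferenceIdpAuthFlow": "browser",         // was inferenceGatewayOidcAuthFlow
  // was inferenceGatewayOidc; field names assumed to match the nested shape
  "inferenceIdpOidc": {
    "clientId": "example-client-id",     // hypothetical
    "issuer": "https://idp.example.com", // hypothetical
    "bearerTokenType": "access_token"
  }
}
```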

**v2.2553.13**

2026-09-21

No configuration changes in this release.

**v2.2553.1**

2026-09-18

No configuration changes in this release.

**v2.2553.0**

2026-09-17

| MDM key | Type | Description |
| - | - | - |
| [`inferenceCredentialHelperWindows`](/docs/third-party/claude-desktop/configuration#inferencecredentialhelperwindows) | `string` | Helper script (Windows) |
| [`allowedPluginMcpServers`](/docs/third-party/claude-desktop/configuration#allowedpluginmcpservers) | `object[]` | Allowed plugin MCP servers |
| [`builtinBrowserEnabled`](/docs/third-party/claude-desktop/configuration#builtinbrowserenabled) | `boolean` | Allow the built-in browser |
| [`builtinBrowserDefaultDomainPolicy`](/docs/third-party/claude-desktop/configuration#builtinbrowserdefaultdomainpolicy) | `enum` | Default site policy in the built-in browser |
| [`builtinBrowserAllowedDomains`](/docs/third-party/claude-desktop/configuration#builtinbrowseralloweddomains) | `string[]` | Allowed sites in the built-in browser |
| [`builtinBrowserBlockedDomains`](/docs/third-party/claude-desktop/configuration#builtinbrowserblockeddomains) | `string[]` | Blocked sites in the built-in browser |

**JSON (e.g. for non-MDM users or Bootstrap):**

```json theme={null}
{
  "inference": {
    "credential": {
      "commandWindows": "<string>"
    }
  },
  "mcp": {
    "allowedPluginServers": [
      {
        "serverUrl": "<string>"
      }
    ]
  },
  "builtinBrowser": {
    "enabled": "<boolean>",
    "defaultDomainPolicy": "<allow|block>",
    "allowedDomains": ["<string>"],
    "blockedDomains": ["<string>"]
  }
}
```

**Changed:**

* `inferenceFoundryResource` now requires the user's consent when delivered by a bootstrap URL the user configured themselves (`consentRequired`), as `inferenceFoundryBaseUrl` and the other providers' endpoint settings already do. Declining quits the app. Because the resource name is required, each such Foundry install prompts once after updating. A bootstrap URL set by device management, or covered by `trustBootstrapDelivery: true`, never prompts, and values delivered by MDM are unchanged. Earlier releases apply a served value without asking.

**v2.110.0**

2026-09-15

| MDM key | Type | Description |
| - | - | - |
| [`inferenceCredentialHelperArgs`](/docs/third-party/claude-desktop/configuration#inferencecredentialhelperargs) | `string[]` | Helper script arguments |
| [`inferenceFoundryBaseUrl`](/docs/third-party/claude-desktop/configuration#inferencefoundrybaseurl) | `string` | Azure AI Foundry base URL |
| [`defaultModelEffort`](/docs/third-party/claude-desktop/configuration#defaultmodeleffort) | `enum` | Default model effort |
| [`alwaysStartWithDefaultModel`](/docs/third-party/claude-desktop/configuration#alwaysstartwithdefaultmodel) | `boolean` | Always start with the default model |
| [`modelCatalogEnabled`](/docs/third-party/claude-desktop/configuration#modelcatalogenabled) | `boolean` | Model catalog metadata |
| [`modelCatalogUrl`](/docs/third-party/claude-desktop/configuration#modelcatalogurl) | `string` | Model catalog URL |
| [`scheduledTasksEnabled`](/docs/third-party/claude-desktop/configuration#scheduledtasksenabled) | `boolean` | Allow scheduled tasks |

**JSON (e.g. for non-MDM users or Bootstrap):**

```json theme={null}
{
  "inference": {
    "credential": {
      "args": ["<string>"]
    },
    "baseUrl": "<string>"
  },
  "models": {
    "defaultEffort": "<low|medium|high|xhigh|max>",
    "alwaysStartWithDefault": "<boolean>",
    "catalogEnabled": "<boolean>",
    "catalogUrl": "<string>"
  },
  "workspace": {
    "scheduledTasksEnabled": "<boolean>"
  }
}
```

**Changed:**

* `bootstrapOidc`, `inferenceGatewayOidc`, and `inferenceVertexWorkforceOidc` accept a new `redirectHost` value, `127.0.0.1` (the default) or `localhost`, which sets the host named in the browser sign-in's redirect URI (`http://<host>:<port>/callback`) for identity providers that only accept `localhost`; register exactly the URI you use. Earlier releases ignore the value and keep using `http://127.0.0.1:<port>/callback`, so a `localhost`-only registration still fails sign-in on them until they update.
* An `inferenceModels` entry accepts a new `maxEffort` value (`low`, `medium`, `high`, `xhigh`, or `max`): effort levels above it are hidden for that model in Chat, Cowork, and Code and never requested, and Code sessions are held to it; an unrecognized value caps that model at `low`. Earlier releases ignore the value and keep offering every effort level, so the cap holds only on devices running this release or later.
* A `managedMcpServers` entry accepts a new `transport` value, `policy-only`: the entry sets `toolPolicy` for an MCP server that an installed plugin provides, matched by `name`, without the app connecting to or launching anything, and takes precedence over `orgPluginSettings` for that server in Chat, Cowork, and Code. Earlier releases drop a `policy-only` entry (it appears under Configuration parse errors in the diagnostic report) and apply `orgPluginSettings` to that server instead; if every entry in the list is `policy-only` they cannot read `managedMcpServers` at all and, until they update, leave MCP servers that users added themselves or that a project's `.mcp.json` declares out of Code sessions. Keep the same permissions in `orgPluginSettings` while earlier releases are in use, and do not deploy a list made only of `policy-only` entries until every device has updated.
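
A sketch of `maxEffort` and a `policy-only` entry deployed to a mixed fleet, in flat-key form. The model, server, URL, and tool names are hypothetical, and the model entry's `name` field and the server entry's `url` field are assumptions. Remove the comments before deploying.

```jsonc theme={null}
{
  "inferenceModels": [
    { "name": "example-model", "maxEffort": "high" } // hypothetical; hides xhigh and max
  ],
  "managedMcpServers": [
    // A regular entry, so the list is not made only of policy-only entries.
    { "name": "example-docs", "transport": "http", "url": "https://mcp.example.com/mcp" },
    {
      "name": "example-plugin-server", // hypothetical; matches the plugin's server by name
      "transport": "policy-only",
      "toolPolicy": { "delete_record": "blocked" } // hypothetical tool
    }
  ],
  // The same permission again, for earlier releases that drop the policy-only entry.
  "orgPluginSettings": [
    {
      "serverName": "example-plugin-server",
      "tools": [{ "toolName": "delete_record", "permission": "blocked" }]
    }
  ]
}
```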

**v1.52386.6**

2026-09-13

No configuration changes in this release.

**v1.52386.3**

2026-09-11

No configuration changes in this release.

**v1.52386.0**

2026-09-10

| MDM key | Type | Description |
| - | - | - |
| [`sshTransport`](/docs/third-party/claude-desktop/configuration#sshtransport) · Beta | `enum` | SSH connection engine |
| [`chatSessionRetentionDays`](/docs/third-party/claude-desktop/configuration#chatsessionretentiondays) | `integer` | Chat retention period |
| [`coworkSessionRetentionDays`](/docs/third-party/claude-desktop/configuration#coworksessionretentiondays) | `integer` | Cowork retention period |
| [`codeSessionRetentionDays`](/docs/third-party/claude-desktop/configuration#codesessionretentiondays) | `integer` | Code retention period |
| `sessionRetentionHold` | `boolean` | Suspend session deletion |
| [`coworkVmIpv6Enabled`](/docs/third-party/claude-desktop/configuration#coworkvmipv6enabled) | `boolean` | Enable IPv6 in the workspace VM |

**JSON (e.g. for non-MDM users or Bootstrap):**

```json theme={null}
{
  "codeSurface": {
    "sshTransport": "<auto|system-openssh|builtin>"
  },
  "sessionRetention": {
    "chatDays": "<integer>",
    "coworkDays": "<integer>",
    "codeDays": "<integer>",
    "legalHold": "<boolean>"
  },
  "workspace": {
    "vmIpv6Enabled": "<boolean>"
  }
}
```

**v1.49585.0**

2026-09-08

**Changed:**

* `managedMcpServers`: the built-in Microsoft 365 server entry (`"server": "microsoft365"`) accepts a new `continuousAccessEvaluation` value, `enabled` (the default) or `disabled`. When enabled, the bundled connector requests Microsoft Graph tokens that support Continuous Access Evaluation. These tokens live up to about 28 hours but are cut off within minutes when an administrator revokes sessions or disables the account, or, where the tenant enforces a location or compliant-network Conditional Access policy, when the token is used from outside that network. `disabled` keeps standard one-hour tokens. A change applies to tokens issued after the connector next starts.
* `microsoftAuthBroker` accepts a new `required` value: when the OS sign-in broker (WAM on Windows, the Company Portal SSO extension on macOS) is unavailable, Microsoft 365 sign-in fails instead of falling back to the browser, so the refresh token stays broker-held. The connector also removes the token cache an earlier browser sign-in left on disk. Linux has no broker, so `required` is not supported there. Earlier releases treat `required` as `disabled` (browser-only sign-in), so deploy it only after every device is on this release or later.
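
A minimal sketch combining both new values in flat-key form, assuming a Windows or macOS fleet that is fully on this release. The entry's `name` is hypothetical, and tenant or client fields your deployment needs are omitted. Remove the comments before deploying.

```jsonc theme={null}
{
  "managedMcpServers": [
    {
      "name": "example-m365", // hypothetical
      "server": "microsoft365",
      "continuousAccessEvaluation": "disabled" // keep standard one-hour tokens
    }
  ],
  "microsoftAuthBroker": "required" // no browser fallback; not supported on Linux
}
```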

**v1.46388.4**

2026-09-05

No configuration changes in this release.

**v1.46388.3**

2026-09-04

No configuration changes in this release.

**v1.46388.2**

2026-09-04

No configuration changes in this release.

**v1.46388.1**

2026-09-04

| MDM key | Type | Description |
| - | - | - |
| [`sshClientPath`](/docs/third-party/claude-desktop/configuration#sshclientpath) · Beta | `string` | SSH client program |
| [`configRecheckIntervalMinutes`](/docs/third-party/claude-desktop/configuration#configrecheckintervalminutes) | `integer` | Configuration re-check interval |
| [`disableBypassPermissionsMode`](/docs/third-party/claude-desktop/configuration#disablebypasspermissionsmode) | `boolean` | Disable bypass permissions mode |
| [`blockReadsOutsideWorkingDirectories`](/docs/third-party/claude-desktop/configuration#blockreadsoutsideworkingdirectories) | `boolean` | Block reads outside working directories |

**JSON (e.g. for non-MDM users or Bootstrap):**

```json theme={null}
{
  "codeSurface": {
    "sshClientPath": "<string>"
  },
  "lifecycle": {
    "configRecheckIntervalMinutes": "<integer>"
  },
  "workspace": {
    "disableBypassPermissionsMode": "<boolean>",
    "blockReadsOutsideWorkingDirectories": "<boolean>"
  }
}
```

**Changed:**

* **Breaking:** `relaunchEnforcementHours` moved in the nested served format from `bootstrap.relaunchEnforcementHours` to `lifecycle.relaunchEnforcementHours` (beside the new `lifecycle.configRecheckIntervalMinutes`). This release no longer reads the old path and earlier releases do not read the new one, so move the value under `lifecycle`; the MDM / flat key name `relaunchEnforcementHours` is unchanged. The key can now be set from device management as well as served configuration, and the default when no tier sets it is 24 hours (previously 1 hour).
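
A minimal sketch of the served configuration after the move. Both numbers are illustrative values, not defaults. Remove the comments before deploying.

```jsonc theme={null}
{
  "lifecycle": {
    "relaunchEnforcementHours": 8,     // illustrative; moved from bootstrap.relaunchEnforcementHours
    "configRecheckIntervalMinutes": 30 // illustrative
  }
}
```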

**v1.44121.4**

2026-09-02

No configuration changes in this release.

**v1.44121.2**

2026-09-02

No configuration changes in this release.

**v1.44121.1**

2026-09-02

| MDM key | Type | Description |
| - | - | - |
| [`inferenceStreamIdleTimeoutSec`](/docs/third-party/claude-desktop/configuration#inferencestreamidletimeoutsec) | `integer` | Stream idle timeout |
| [`egressProxyUrl`](/docs/third-party/claude-desktop/configuration#egressproxyurl) | `string` | Proxy server URL |
| [`egressProxyPacUrl`](/docs/third-party/claude-desktop/configuration#egressproxypacurl) | `string` | Proxy auto-config (PAC) URL |
| [`claudeAiImport.automatic3pImport`](/docs/third-party/claude-desktop/configuration#claudeaiimport) | `boolean` | New subfield (beta): when `true` and `deploymentOrganizationUuid` is set, the app copies this computer's earlier third-party sessions stored before an organization ID was configured into that organization's session store, once per device and in the background; independent of `enabled` (default `false`). |

**JSON (e.g. for non-MDM users or Bootstrap):**

```json theme={null}
{
  "inference": {
    "streamIdleTimeoutSec": "<integer>"
  },
  "workspace": {
    "egressProxyUrl": "<string>",
    "egressProxyPacUrl": "<string>"
  },
  "claudeAiImport": {
    "automatic3pImport": "<boolean>"
  }
}
```

`egressProxyUrl` and `egressProxyPacUrl` are read from device management or a local configuration file only; a value served by a bootstrap URL is not applied.

**Changed:**

* **Breaking:** `inferenceModelPricingMultiplier` and `inferenceModelPricing` no longer turn on the Usage page's cost estimate by themselves; they apply only while `inferenceModelPricingEnabled` is `true` and are ignored otherwise. A configuration that sets either without `inferenceModelPricingEnabled: true` now shows token counts only; add that key to keep the estimate.
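
A minimal sketch that keeps the estimate on, using the nested `models.pricing` shape listed under v1.37937.0. The multiplier is an illustrative value. Remove the comments before deploying.

```jsonc theme={null}
{
  "models": {
    "pricing": {
      "enabled": true,  // inferenceModelPricingEnabled; without it, only token counts show
      "multiplier": 0.9 // inferenceModelPricingMultiplier; illustrative value
    }
  }
}
```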

**v1.40609.1**

2026-08-30

No configuration changes in this release.

**v1.40609.0**

2026-08-27

| MDM key | Type | Description |
| - | - | - |
| [`sshHostAllowlist`](/docs/third-party/claude-desktop/configuration#sshhostallowlist) · Beta | `string[]` | SSH host allowlist |
| [`disableConfigDeprecationWarnings`](/docs/third-party/claude-desktop/configuration#disableconfigdeprecationwarnings) | `boolean` | Hide configuration deprecation warnings |

**JSON (e.g. for non-MDM users or Bootstrap):**

```json theme={null}
{
  "codeSurface": {
    "sshHostAllowlist": ["<string>"]
  },
  "bootstrap": {
    "relaunchEnforcementHours": "<integer>"
  },
  "appearance": {
    "disableConfigDeprecationWarnings": "<boolean>"
  }
}
```

`relaunchEnforcementHours` is read from served configuration only (a bootstrap URL); a value in a local configuration file or in device management is ignored with a warning.

**Changed:**

* `inferenceVertexProjectId` and `inferenceVertexWorkforceUserProject` now require the user's consent when delivered by a bootstrap URL the user configured themselves (`consentRequired`); a bootstrap URL set by device management, or covered by `trustBootstrapDelivery: true`, never prompts. Both keys must match the Google Cloud project format (`^[a-z0-9][a-z0-9.:-]*$`).
* `inferenceCredentialKind` accepts `interactive` for Vertex AI (Google sign-in); the Vertex `oauth` value is deprecated (below).
* `orgPluginSettings` is published as an array of `{ "serverName", "tools": [{ "toolName", "permission" }] }` entries; the `{ "mcpServers": {…} }` record form is deprecated (below).
* The published bootstrap JSON schema now rejects `authorityHost` on the Microsoft 365 entry, so a configuration that still uses it fails schema validation in tools that check against the schema; the app itself keeps mapping it to `azureCloud` until October 7, 2026.
* `allowedPluginMarketplaces` is no longer marked Beta.

**Deprecated** (each accepted until October 7, 2026, 12:00 PM Pacific Time; users see an in-app warning from September 10, 2026, which `disableConfigDeprecationWarnings` hides, and a final reminder in the 24 hours before the cut-off, which it does not):

* `inferenceGatewayHeaders`: use `inferenceCustomHeaders` instead. After the cut-off no custom inference headers are sent.
* `inferenceCustomHeaders`, `otlpHeaders`, `otlpResourceAttributes` and `bootstrapHeaders` written as a `"Name=value,…"` string or a `["Name: value", …]` list: use a JSON object such as `{"Name": "value"}` instead. After the cut-off a string or list value is rejected as malformed and no headers (or resource attributes) are sent.
* `inferenceGatewayAuthScheme: "sso"`: use `inferenceCredentialKind: "interactive"` instead. After the cut-off the value is reported as invalid and, unless another credential field says how to sign in, the gateway connection has no credential and inference does not start.
* `inferenceGatewayAuthScheme: "auto"`: use `"bearer"` instead, or remove the key (`bearer` is the default). After the cut-off the value is reported as invalid and the default applies.
* `inferenceCredentialKind: "oauth"` (Vertex AI): use `"interactive"` instead. After the cut-off `oauth` is reported as invalid and the kind is derived from the credential fields present.
* `inferenceCredentialKind: "interactive"` together with `inferenceVertexWorkforceAudience` (Vertex AI): use `"workforce"` instead, or remove the audience if Google sign-in is meant. After the cut-off the audience no longer implies Workforce Identity; `interactive` then needs `inferenceVertexOAuthClientId` or inference does not start.
* `isDxtEnabled` and `isDxtSignatureRequired`: use `isDesktopExtensionEnabled` and `isDesktopExtensionSignatureRequired` instead. After the cut-off the old names are unreadable: extensions are disabled, or only signed extensions load, until the name is updated.
* `trustBootstrapLocalExec`: use `trustBootstrapDelivery` instead. After the cut-off the key reads `false` and each user is asked to consent to bootstrap-delivered values.
* `enduserAttribution`: use `endUserAttribution` instead. After the cut-off the key reads `false` and end-user attribution stays off.
* `orgPluginSettings` as a `{ "mcpServers": {…} }` record: use the array form instead (read by desktop 1.15200.0 and later; older desktops ignore the array and enforce no tool locks). After the cut-off the record is rejected and every plugin-delivered MCP tool is blocked until the value is rewritten.
* `ask-session` in `builtinToolPolicy`, `orgPluginSettings[].tools[].permission` and `managedMcpServers[].toolPolicy`: use `ask` instead. After the cut-off it is treated as an unrecognized value: `ask` for a built-in tool, `blocked` for a plugin-delivered tool, and an invalid entry for a managed server.
* In `managedMcpServers` entries, make the following changes. After the cut-off an entry in an older form is rejected and that connector is unavailable until it is rewritten (`source` is ignored by the desktop but refused by a customer-run Apps Gateway).
  * Replace `scopes` with `scope` (one space-separated string).
  * Remove `transport: "builtin"` and `source`.
  * Replace `authorityHost` with `azureCloud: "us-gov-high"` for a GCC High tenant.
  * Write `oauth` as `true` or an oauth object rather than a number or string.
  * Replace `oauth.scopes` (or `oauth.scope` as a list) with `oauth.scope` as one string.
  * Add `transport: "http"` (or `"sse"` / `"stdio"`) to an entry with no `transport` that is not a built-in server (a built-in Microsoft 365 or GitHub entry takes no `transport`).
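
The structural rewrites above can be sketched as one flat-key configuration in the accepted forms. Header, server, URL, scope, and tool names are hypothetical, the `url` field is an assumption, and other fields an entry may need are omitted. Remove the comments before deploying.

```jsonc theme={null}
{
  // A JSON object instead of "Name=value,…" or ["Name: value", …]
  "otlpHeaders": { "X-Example-Tenant": "acme" }, // hypothetical header
  // Array form instead of the { "mcpServers": {…} } record
  "orgPluginSettings": [
    {
      "serverName": "example-plugin-server", // hypothetical
      "tools": [{ "toolName": "send_message", "permission": "ask" }] // was ask-session
    }
  ],
  "managedMcpServers": [
    {
      "name": "example-m365",     // hypothetical
      "server": "microsoft365",   // built-in entry: no transport
      "azureCloud": "us-gov-high" // replaces authorityHost for a GCC High tenant
    },
    {
      "name": "example-docs",               // hypothetical
      "transport": "http",                  // now explicit
      "url": "https://mcp.example.com/mcp", // hypothetical; field name assumed
      "oauth": { "scope": "docs.read docs.write" } // one string, not a list
    }
  ]
}
```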

**v1.37937.3**

2026-08-26

No configuration changes in this release.

**v1.37937.2**

2026-08-26

No configuration changes in this release.

**v1.37937.1**

2026-08-25

No configuration changes in this release.

**v1.37937.0**

2026-08-25

| MDM key | Type | Description |
| - | - | - |
| [`inferenceModelPricingEnabled`](/docs/third-party/claude-desktop/configuration#inferencemodelpricingenabled) | `boolean` | Show estimated cost |
| [`inferenceModelPricingMultiplier`](/docs/third-party/claude-desktop/configuration#inferencemodelpricingmultiplier) | `number` | Price multiplier |
| [`inferenceModelPricing`](/docs/third-party/claude-desktop/configuration#inferencemodelpricing) | `object[]` | Model pricing |
| [`userPluginMarketplacesEnabled`](/docs/third-party/claude-desktop/configuration#userpluginmarketplacesenabled) | `boolean` | Allow user-added plugin marketplaces |
| [`userPluginUploadsEnabled`](/docs/third-party/claude-desktop/configuration#userpluginuploadsenabled) | `boolean` | Allow user-added plugins |
| [`mcpToolTimeoutSec`](/docs/third-party/claude-desktop/configuration#mcptooltimeoutsec) | `integer` | MCP tool call timeout |
| [`skipWebFetchPreflight`](/docs/third-party/claude-desktop/configuration#skipwebfetchpreflight) | `boolean` | Skip WebFetch domain check |
| [`organizationInstructions`](/docs/third-party/claude-desktop/configuration#organizationinstructions) | `string` | Organization instructions |

**JSON (e.g. for non-MDM users or Bootstrap):**

```json theme={null}
{
  "models": {
    "pricing": {
      "enabled": "<boolean>",
      "multiplier": "<number>",
      "models": [
        {
          "name": "<string>",
          "inputPerMtok": "<number>",
          "outputPerMtok": "<number>",
          "cacheReadPerMtok": "<number>",
          "cacheWritePerMtok": "<number>"
        }
      ]
    }
  },
  "plugins": {
    "userPluginMarketplacesEnabled": "<boolean>",
    "userPluginUploadsEnabled": "<boolean>"
  },
  "mcp": {
    "toolTimeoutSec": "<integer>"
  },
  "workspace": {
    "skipWebFetchPreflight": "<boolean>",
    "organizationInstructions": "<string>"
  }
}
```

**Changed:**

* `builtinToolPolicy` accepts argument-scoped Claude Code permission rules such as `Bash(curl *)` or `Edit(**/*.env)` as keys, in addition to bare tool names; `WebSearch` and `WebFetch` take the bare name only, and a key that is not a usable rule is dropped with a configuration error. Deploy argument-scoped entries once your whole fleet is on this release: an older build drops an argument-scoped `ask` entry as an unknown tool, so that tool runs without a prompt.
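
A minimal sketch in flat-key form, reusing the two rules named above and assuming each key maps to a policy value such as `ask`. Remove the comments before deploying.

```jsonc theme={null}
{
  "builtinToolPolicy": {
    "Bash(curl *)": "ask",   // argument-scoped rule
    "Edit(**/*.env)": "ask", // argument-scoped rule
    "WebFetch": "ask"        // bare name only; no argument scope
  }
}
```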

**v1.34493.1**

2026-08-21

No configuration changes in this release.

**v1.34493.0**

2026-08-20

No configuration changes in this release.

**v1.32885.1**

2026-08-18

| MDM key | Type | Description |
| - | - | - |
| [`bootstrapHeaders`](/docs/third-party/claude-desktop/configuration#bootstrapheaders) | `object` | Bootstrap request headers |
| [`bootstrapHeadersHelper`](/docs/third-party/claude-desktop/configuration#bootstrapheadershelper) | `string` | Bootstrap headers helper script |

**JSON (e.g. for non-MDM users or Bootstrap):**

```json theme={null}
{
  "bootstrap": {
    "headers": "<object>",
    "headersHelper": "<string>"
  }
}
```

**Changed:**

* `managedMcpServers[].oauth` accepts a new `mode` value, `hosted`: the app signs in to that MCP server with an Anthropic-hosted client identity (Anthropic vouches for the client on each token request) instead of a client you register yourself. The sign-in is pinned to the exact issuer URL(s) you list in `authorizationServer`. This mode requires the Claude.ai sign-in and is available once the hosted signer is enabled for your organization.
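
A minimal sketch of a `hosted` entry in flat-key form. The name and URLs are hypothetical; the `url` field, and `authorizationServer` being an array inside `oauth`, are assumptions. Remove the comments before deploying.

```jsonc theme={null}
{
  "managedMcpServers": [
    {
      "name": "example-crm",                // hypothetical
      "transport": "http",
      "url": "https://mcp.example.com/mcp", // hypothetical; field name assumed
      "oauth": {
        "mode": "hosted",
        // Assumed placement and array shape; must match the issuer URL exactly.
        "authorizationServer": ["https://auth.example.com"]
      }
    }
  ]
}
```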

**v1.32352.1**

2026-08-18

No configuration changes in this release.

**v1.32352.0**

2026-08-17

| MDM key | Type | Description |
| - | - | - |
| [`claudeAiImport.exportEnabled`](/docs/third-party/claude-desktop/configuration#claudeaiimport) | `boolean` | New subfield: lets users export this computer's chats, Cowork tasks, and Code sessions from Settings > Import & export as a zip that another install can import; no effect unless `enabled` is `true` (default `false`). |
| [`allowedPluginMarketplaces[].manifestSha256`](/docs/third-party/claude-desktop/configuration#allowedpluginmarketplaces) | `string` | New subfield (beta): SHA-256 of the exact hosted `marketplace.json` a `url` marketplace may serve; required when `installationPreference` is `auto_install` or `required`, and a served manifest with any other digest is refused. |

**JSON (e.g. for non-MDM users or Bootstrap):**

```json theme={null}
{
  "claudeAiImport": {
    "exportEnabled": "<boolean>"
  },
  "plugins": {
    "marketplaces": [
      {
        "source": "url",
        "url": "<string>",
        "manifestSha256": "<string>",
        "credentialKind": "<anonymous|userGit|credentialHelper|inferenceCredential>"
      }
    ]
  }
}
```
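
One way to produce the `manifestSha256` value is sketched below. The digest is the hex SHA-256 of the exact hosted `marketplace.json`; the URL, the sample manifest, and both helper functions are hypothetical.

```python
import hashlib
import json


def marketplace_entry(url, manifest):
    """Hypothetical helper: pin a `url` marketplace to the given manifest bytes."""
    return {
        "source": "url",
        "url": url,
        # Hex SHA-256 of the exact hosted marketplace.json.
        "manifestSha256": hashlib.sha256(manifest).hexdigest(),
        "credentialKind": "anonymous",
    }


def digest_matches(entry, served):
    """Return True when the served bytes hash to the pinned digest."""
    return hashlib.sha256(served).hexdigest() == entry["manifestSha256"]


# Placeholder content; in practice, hash the published marketplace.json file.
manifest = b'{"plugins": []}\n'
entry = marketplace_entry("https://plugins.example.com/marketplace.json", manifest)
print(json.dumps({"plugins": {"marketplaces": [entry]}}, indent=2))
```

Any byte-level change, including reformatted whitespace or a dropped trailing newline, changes the digest, so the pin needs updating each time the manifest is republished.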

**Changed:**

* **Breaking:** Managed-config URL settings now reject values that embed credentials (`https://user:password@host…`). Configurations that relied on this fail to load until the credentials are removed; use `bootstrapHeaders` / `bootstrapHeadersHelper` (available from 1.32885.1) to send authentication instead.
* `allowedPluginMarketplaces[].source` (beta) accepts a new `url` value: a hosted `marketplace.json` whose plugins are zip archives, fetched over HTTPS with no git on the device; set `url` to the manifest address (`repo`, `ref`, and `path` do not apply).
* `allowedPluginMarketplaces[].credentialKind` (beta) accepts a new `inferenceCredential` value, for `url` marketplaces on the inference gateway's own origin: fetches carry the same bearer credential the app already sends the gateway for inference.
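
For the breaking URL change, a migration could move the embedded credentials into a request header, as in this minimal sketch. It assumes the bootstrap server accepts HTTP Basic authentication; the URL and the `split_credentials` helper are hypothetical.

```python
import base64
import json
from urllib.parse import unquote, urlsplit, urlunsplit


def split_credentials(url):
    """Hypothetical helper: return (URL without credentials, headers to send)."""
    parts = urlsplit(url)
    if parts.username is None:
        return url, {}
    # Keep only the host and port that follow the last "@".
    clean = urlunsplit(parts._replace(netloc=parts.netloc.rpartition("@")[2]))
    # Userinfo is percent-encoded in a URL, so decode it before building the header.
    pair = f"{unquote(parts.username)}:{unquote(parts.password or '')}"
    token = base64.b64encode(pair.encode("utf-8")).decode("ascii")
    # Assumption: the server accepts HTTP Basic authentication.
    return clean, {"Authorization": f"Basic {token}"}


clean_url, headers = split_credentials("https://user:password@config.example.com/claude")
print(clean_url)
print(json.dumps({"bootstrap": {"headers": headers}}, indent=2))
```

Base64 is an encoding, not encryption, so the resulting header is as sensitive as the original password.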

**v1.30096.5**

2026-08-14

No configuration changes in this release.

**v1.30096.1**

2026-08-13

| MDM key | Type | Description |
| - | - | - |
| [`otlpAuthMode`](/docs/third-party/claude-desktop/configuration#otlpauthmode) | `enum` | Collector authentication |
| [`otlpHeadersHelper`](/docs/third-party/claude-desktop/configuration#otlpheadershelper) | `string` | OpenTelemetry headers helper script |
| [`inferenceGatewayOidc.resource`](/docs/third-party/claude-desktop/configuration#inferencegatewayoidc) | `string` | New subfield: RFC 8707 resource indicator sent on gateway sign-in and token refresh so the IdP audience-restricts the access token to the gateway; leave unset for Microsoft Entra ID. |

**JSON (e.g. for non-MDM users or Bootstrap):**

```json theme={null}
{
  "otlp": {
    "authMode": "<none|inference-credential>",
    "headersHelper": "<string>"
  },
  "inference": {
    "credential": {
      "oidc": {
        "resource": "<string>"
      }
    }
  }
}
```
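
To show what the resource indicator adds on the wire, the sketch below builds a generic OAuth token refresh body with and without it. RFC 8707 requires an absolute URI with no fragment. This is not the app's own request code: the client ID, token, gateway URL, and `refresh_body` are hypothetical.

```python
from urllib.parse import urlencode, urlsplit


def refresh_body(client_id, refresh_token, resource=None):
    """Hypothetical helper: form-encoded body for an OAuth token refresh."""
    params = {
        "grant_type": "refresh_token",
        "client_id": client_id,
        "refresh_token": refresh_token,
    }
    if resource:
        # RFC 8707: the value must be an absolute URI without a fragment.
        if not urlsplit(resource).scheme or "#" in resource:
            raise ValueError("resource must be an absolute URI with no fragment")
        params["resource"] = resource
    return urlencode(params)


# Placeholder values for illustration only.
with_resource = refresh_body("example-client", "example-token", "https://gateway.example.com")
without_resource = refresh_body("example-client", "example-token")  # unset, as for Entra ID
print(with_resource)
print(without_resource)
```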

**Changed:**

* `inferenceBedrockBaseUrl` and `inferenceVertexBaseUrl` delivered by a bootstrap server now go through the same `trustBootstrapDelivery` consent prompt that `inferenceGatewayBaseUrl` already shows. This affects only users who entered the bootstrap server URL themselves (in Settings or a local config file). Those users are asked once to allow the delivered Bedrock or Vertex endpoint, and again if it changes; the provider's default endpoint is used until they allow it. Managed deployments (bootstrap URL set by device management, or `trustBootstrapDelivery: true`) see no change.
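
The consent rule can be modeled roughly as follows. This is a sketch of the described behavior, not the app's implementation: the function, its parameters, and the URLs are hypothetical.

```python
def resolve_endpoint(delivered, approved, url_from_mdm, trust_delivery):
    """Hypothetical model: return (endpoint in effect, whether the user is prompted).

    An endpoint of None stands for the provider's default endpoint.
    A trust_delivery of None stands for `trustBootstrapDelivery` left unset.
    """
    if trust_delivery or (url_from_mdm and trust_delivery is None):
        return delivered, False  # managed deployments are not prompted
    # Already allowed, and the address has not changed since.
    if delivered == approved:
        return delivered, False
    return None, True  # first delivery or changed address: prompt, use the default


old, new = "https://bedrock-a.example.com", "https://bedrock-b.example.com"
print(resolve_endpoint(new, approved=old, url_from_mdm=False, trust_delivery=None))
print(resolve_endpoint(new, approved=None, url_from_mdm=True, trust_delivery=None))
```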

**v1.28929.0**

2026-08-11

| MDM key | Type | Description |
| - | - | - |
| [`modelPrefer1mContext`](/docs/third-party/claude-desktop/configuration#modelprefer1mcontext) | `boolean` | Default to 1M context |
| [`claudeAiImport.enabled`](/docs/third-party/claude-desktop/configuration#claudeaiimport) | `boolean` | New subfield: turns history import on; the banner and import actions stay off until this is set to `true` (default `false`). |
| [`claudeAiImport.bannerBehavior`](/docs/third-party/claude-desktop/configuration#claudeaiimport) | `enum` | New subfield: controls when the import banner appears; one of `off` (default), `detect`, or `show`. |

**JSON (e.g. for non-MDM users or Bootstrap):**

```json theme={null}
{
  "models": {
    "prefer1mContext": "<boolean>"
  },
  "claudeAiImport": {
    "enabled": "<boolean>",
    "bannerBehavior": "<off|detect|show>"
  }
}
```
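
Because `enabled` gates the other `claudeAiImport` subfields, the effective settings can be sketched as below, using the documented defaults and including `exportEnabled` from 1.32352.0. The `effective_import` helper and its result keys are hypothetical.

```python
def effective_import(config):
    """Hypothetical helper: apply defaults and the `enabled` gate."""
    section = config.get("claudeAiImport", {})
    enabled = section.get("enabled", False)
    return {
        "import": enabled,
        # The banner stays off until import is enabled.
        "banner": section.get("bannerBehavior", "off") if enabled else "off",
        # `exportEnabled` has no effect unless `enabled` is true.
        "export": enabled and section.get("exportEnabled", False),
    }


# Setting the banner alone changes nothing while `enabled` keeps its default.
print(effective_import({"claudeAiImport": {"bannerBehavior": "show"}}))
```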

**Changed:**

* `inferenceGatewayBaseUrl` delivered by a bootstrap server now goes through the `trustBootstrapDelivery` consent prompt: unless the bootstrap URL came from device management or `trustBootstrapDelivery` is `true`, each user is asked once to allow the address, and again if it changes, before it takes effect.

**v1.26832.0**

2026-08-06

| MDM key | Type | Description |
| - | - | - |
| [`updateViaUpdatesHost`](/docs/third-party/claude-desktop/configuration#updateviaupdateshost) | `boolean` | Check for updates on releases.claude.com |
| [`allowedWorkspaceFolders[].mode`](/docs/third-party/claude-desktop/configuration#allowedworkspacefolders) | `enum` | New subfield: `ro` makes the folder read-only in Cowork; Code enforces it for file tools only. |

**JSON (e.g. for non-MDM users or Bootstrap):**

```json theme={null}
{
  "autoUpdate": {
    "viaUpdatesHost": "<boolean>"
  }
}
```

**Changed:**

* `trustBootstrapLocalExec` was renamed to `trustBootstrapDelivery`; the previous name is still accepted.
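
A one-off cleanup of renamed keys might look like this minimal sketch, which covers the renames recorded in this part of the changelog. It assumes a flat dictionary of MDM key names and that the current name should win when both are present; `migrate` is hypothetical.

```python
# Previous name -> current name, as recorded in this changelog.
RENAMED = {
    "trustBootstrapLocalExec": "trustBootstrapDelivery",
    "enduserAttribution": "endUserAttribution",
    "inferenceGatewayHeaders": "inferenceCustomHeaders",
    "isDxtEnabled": "isDesktopExtensionEnabled",
    "isDxtSignatureRequired": "isDesktopExtensionSignatureRequired",
}


def migrate(config):
    """Hypothetical helper: return a copy of `config` using the current key names."""
    migrated = {}
    for key, value in config.items():
        current = RENAMED.get(key, key)
        if current != key and current in config:
            continue  # assumption: the current name wins over the previous one
        migrated[current] = value
    return migrated


print(migrate({"trustBootstrapLocalExec": True, "enduserAttribution": False}))
```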

**v1.25927.0**

2026-08-04

| MDM key | Type | Description |
| - | - | - |
| [`inferenceGatewayOidcAuthFlow`](/docs/third-party/claude-desktop/configuration#inferencegatewayoidcauthflow) | `enum` | Gateway sign-in flow |
| [`inferenceVertexWorkforceAuthFlow`](/docs/third-party/claude-desktop/configuration#inferencevertexworkforceauthflow) | `enum` | Workforce Identity sign-in flow |
| [`trustBootstrapLocalExec`](/docs/third-party/claude-desktop/configuration#trustbootstrapdelivery) | `boolean` | Trust bootstrap-delivered local commands |
| [`skillCreationEnabled`](/docs/third-party/claude-desktop/configuration#skillcreationenabled) | `boolean` | Allow user-created skills |

**JSON (e.g. for non-MDM users or Bootstrap):**

```json theme={null}
{
  "inference": {
    "credential": {
      "authFlow": "<browser|broker>"
    }
  },
  "bootstrap": {
    "trustBootstrapLocalExec": "<boolean>"
  },
  "workspace": {
    "skillCreationEnabled": "<boolean>"
  }
}
```

**Changed:**

* `claudeAiImport`, `deploymentDisplayName`, and `deploymentDisplaySubtitle` now accept values from MDM and a local configuration file as well as a bootstrap server.
* The following keys can now be delivered by a bootstrap server: `disableDeepLinkRegistration`, `microsoftAuthBroker`, `userContentRendererUrl`, `inferenceFoundryTenantId`, `inferenceFoundryClientId`, `inferenceCredentialHelper` (with its TTL, timeout, and silent-refresh keys), `inferenceBedrockProfile`, `inferenceBedrockAwsDir`, `inferenceBedrockAwsCliPath`, and `inferenceVertexCredentialsFile`. The keys that name a local executable go through the `trustBootstrapLocalExec` consent prompt.
* `managedMcpServers` gains a built-in `github` server: set `server` to `github` and supply the client ID of your own GitHub OAuth app, which must have the device flow enabled. Three new subfields tune the connector: `host` points it at a GitHub Enterprise Server instance, `toolsets` chooses which toolsets load, and `readOnly` offers read tools only.
* `managedMcpServers[].oauth.authFlow` is a new subfield that lets a managed connector sign in through the operating system's Microsoft Entra account broker on Windows and macOS, so Conditional Access policies that require a managed device no longer block it. Devices without a broker keep using browser sign-in.
* `enduserAttribution` is renamed to the corrected spelling `endUserAttribution`. The previous spelling is still accepted and now records a configuration warning.
* `organizationPluginsUrl` is deprecated and removed from the configuration reference. The key is still honored, but organization plugins are better configured with `allowedPluginMarketplaces`.
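
An entry for the built-in `github` server could be built as in the sketch below. The `server`, `host`, and `readOnly` names come from this release, and the client ID goes in the entry's `clientId` field; the base URL and `github_server` itself are hypothetical.

```python
import json


def github_server(client_id, host=None, read_only=False):
    """Hypothetical helper: build a managed entry for the built-in GitHub server."""
    entry = {
        "name": "GitHub",
        "server": "github",
        # The OAuth app's client ID goes in `clientId`.
        "clientId": client_id,
    }
    if host:
        entry["host"] = host  # only for GitHub Enterprise Server
    if read_only:
        entry["readOnly"] = True
    return entry


# Placeholder client ID and base URL.
entry = github_server("example-client-id", "https://github.example.com", True)
print(json.dumps({"mcp": {"managedServers": [entry]}}, indent=2))
```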

**v1.24012.11**

2026-08-03

No configuration changes in this release.

**v1.24012.9**

2026-07-24

| MDM key | Type | Description |
| - | - | - |
| [`mcpPersistentAlwaysAllowEnabled`](/docs/third-party/claude-desktop/configuration#mcppersistentalwaysallowenabled) | `boolean` | Allow persistent tool approvals |

**JSON (e.g. for non-MDM users or Bootstrap):**

```json theme={null}
{
  "mcp": {
    "persistentAlwaysAllowEnabled": "<boolean>"
  }
}
```

**v1.24012.0**

2026-07-21

| MDM key | Type | Description |
| - | - | - |
| [`enduserAttribution`](/docs/third-party/claude-desktop/configuration#enduserattribution) | `boolean` | End-user attribution |
| [`userContentRendererUrl`](/docs/third-party/claude-desktop/configuration#usercontentrendererurl) | `string` | Artifact preview iframe origin |

**JSON (e.g. for non-MDM users or Bootstrap):**

```json theme={null}
{
  "deploymentDisplayName": "<string>",
  "deploymentDisplaySubtitle": "<string>",
  "enduserAttribution": "<boolean>",
  "userContentRendererUrl": "<string>"
}
```

**v1.22209.3**

2026-07-19

No configuration changes in this release.

**v1.22209.0**

2026-07-16

| MDM key | Type | Description |
| - | - | - |
| [`otlpTracesEnabled`](/docs/third-party/claude-desktop/configuration#otlptracesenabled) | `boolean` | Export traces (beta) |

**JSON (e.g. for non-MDM users or Bootstrap):**

```json theme={null}
{
  "otlp": {
    "tracesEnabled": "<boolean>"
  }
}
```

**v1.21459.3**

2026-07-16

No configuration changes in this release.

**v1.21459.0**

2026-07-14

| MDM key | Type | Description |
| - | - | - |
| [`disableFeatureDiscovery`](/docs/third-party/claude-desktop/configuration#disablefeaturediscovery) | `boolean` | Hide feature announcements |
| [`inferenceModels[].prefer1m`](/docs/third-party/claude-desktop/configuration#inferencemodels) | `boolean` | New subfield: make the 1M-context variant the default picker selection when this model is the default entry. |
| [`managedMcpServers[].envHelper`](/docs/third-party/claude-desktop/configuration#managedmcpservers) | `string` | New subfield: helper executable that prints environment variables as JSON for a managed stdio server. |
| [`managedMcpServers[].envHelperTtlSec`](/docs/third-party/claude-desktop/configuration#managedmcpservers) | `integer` | New subfield: maximum age in seconds of a cached `envHelper` result (default 300). |
| [`managedMcpServers[].headersHelperRefreshBufferSec`](/docs/third-party/claude-desktop/configuration#managedmcpservers) | `integer` | New subfield: how many seconds before credential expiry the `headersHelper` re-runs (default 60). |
| [`toolSearchEnabled`](/docs/third-party/claude-desktop/configuration#toolsearchenabled) | `boolean` | Enable tool search |

**JSON (e.g. for non-MDM users or Bootstrap):**

```json theme={null}
{
  "featureDiscovery": {
    "disabled": "<boolean>"
  },
  "workspace": {
    "toolSearchEnabled": "<boolean>"
  }
}
```
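
The two helper timers count in opposite directions: `envHelperTtlSec` measures forward from the last run, while `headersHelperRefreshBufferSec` measures back from credential expiry. A minimal sketch with the documented defaults follows; the function names and the handling of the exact boundary second are assumptions.

```python
def env_helper_due(fetched_at, now, ttl_sec=300):
    """Hypothetical check: the cached envHelper result is older than its TTL."""
    # Assumption: a result exactly `ttl_sec` old is still usable.
    return now - fetched_at > ttl_sec


def headers_helper_due(expires_at, now, buffer_sec=60):
    """Hypothetical check: the credential is inside the refresh buffer."""
    # Assumption: the helper re-runs as soon as the buffer window opens.
    return now >= expires_at - buffer_sec


# Times are in seconds. A credential expiring at t=3600 is refreshed from t=3540.
print(env_helper_due(fetched_at=0, now=301))          # True
print(headers_helper_due(expires_at=3600, now=3539))  # False
print(headers_helper_due(expires_at=3600, now=3540))  # True
```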

**Changed:**

* `chatTabEnabled` and `chatAdvancedFileAnalysisEnabled` are no longer Beta: the Chat tab and advanced file analysis are generally available. Availability and defaults are unchanged, and both remain opt-in.
* `orgPluginSettings[].tools.permission` accepts a new `ask-session` value. In this release the value is accepted but behaves as `ask` (a prompt on every use); the once-per-session approval flow is not yet enabled.

**v1.20186.9**

2026-07-14

No configuration changes in this release.

**v1.20186.0**

2026-07-09

No configuration changes in this release.

**v1.19367.0**

2026-07-07

| MDM key | Type | Description |
| - | - | - |
| [`inferenceFoundryAuthFlow`](/docs/third-party/claude-desktop/configuration#inferencefoundryauthflow) | `enum` | Entra ID sign-in flow |
| [`microsoftAuthBroker`](/docs/third-party/claude-desktop/configuration#microsoftauthbroker) | `enum` | Microsoft 365 native sign-in broker |
| [`managedMcpServers[].startupTimeoutSec`](/docs/third-party/claude-desktop/configuration#managedmcpservers) | `integer` | New subfield: maximum wait in seconds for the server to start and list its tools. |

**JSON (e.g. for non-MDM users or Bootstrap):**

```json theme={null}
{
  "inference": {
    "credential": {
      "authFlow": "<device-code|browser>"
    }
  },
  "authentication": {
    "microsoftAuthBroker": "<auto|disabled>"
  }
}
```

**Changed:**

* `isDesktopExtensionEnabled` now defaults to `false` (previously `true`): Desktop Extensions (`.dxt`, `.mcpb`) no longer load unless explicitly enabled.
* `allowedPluginMarketplaces` (beta) can now be delivered per user through the bootstrap server; it was previously MDM-only.
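
On a fleet with mixed versions, a configuration that omits `isDesktopExtensionEnabled` behaves differently on either side of this release. The sketch below models that, assuming version strings compare as dot-separated integers; both helpers are hypothetical.

```python
def parse_version(text):
    """Assumption: versions are dot-separated integers, optionally prefixed with v."""
    return tuple(int(part) for part in text.lstrip("v").split("."))


DEFAULT_FLIPPED_IN = parse_version("1.19367.0")


def extensions_enabled(config, version):
    """Hypothetical helper: the explicit value if set, else the version's default."""
    default = parse_version(version) < DEFAULT_FLIPPED_IN
    return config.get("isDesktopExtensionEnabled", default)


print(extensions_enabled({}, "v1.18286.2"))  # True
print(extensions_enabled({}, "v1.19367.0"))  # False
```

Setting the key explicitly gives every build the same behavior.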

**v1.18286.2**

2026-07-07

No configuration changes in this release.

**v1.18286.0**

2026-07-02

**Removed:**

* `disableDefaultPlugins`: third-party deployments always skip the default plugin marketplaces and standard deployments always include them, so the key no longer has an effect.

**v1.17377.2**

2026-07-01

No configuration changes in this release.

**v1.17377.1**

2026-06-30

| MDM key | Type | Description |
| - | - | - |
| [`allowedPluginMarketplaces`](/docs/third-party/claude-desktop/configuration#allowedpluginmarketplaces) | `object[]` | Admin-configured plugin marketplace git URLs, shown under the Directory's Organization tab. (MDM-only in this release; bootstrap delivery was added in 1.19367.0.) |
| [`inferenceVertexWorkforceOidc.omitOfflineAccess`](/docs/third-party/claude-desktop/configuration#inferencevertexworkforceoidc) | `boolean` | New subfield: omit `offline_access` from the OIDC scope request. |

**JSON (Non-MDM User, Bootstrap Remote):**

```json theme={null}
{
  "inference": {
    "credential": {
      "oidc": {
        "omitOfflineAccess": "<boolean>"
      }
    }
  }
}
```

**v1.15962.2**

2026-06-30

No configuration changes in this release.

**v1.15962.1**

2026-06-26

No configuration changes in this release.

**v1.15962.0**

2026-06-25

| MDM key | Type | Description |
| - | - | - |
| [`otlpContentCapture`](/docs/third-party/claude-desktop/configuration#otlpcontentcapture) | `enum[]` | Content capture categories |
| [`disableBundledSkills`](/docs/third-party/claude-desktop/configuration#disablebundledskills) | `boolean` | Disable bundled skills and workflows |
| [`managedMcpServers[].server`](/docs/third-party/claude-desktop/configuration#managedmcpservers) | `enum` | New value `"websearch"`: managed web search (Brave, Tavily, Exa, or custom) |

**JSON (Non-MDM User, Bootstrap Remote):**

```json theme={null}
{
  "otlp": {
    "contentCapture": [
      "<userPrompts|assistantResponses|toolDetails|toolContent|rawApiBodies>"
    ]
  },
  "workspace": {
    "disableBundledSkills": "<boolean>"
  },
  "mcp": {
    "managedServers": [
      {
        "name": "Web search",
        "server": "websearch",
        "provider": "<brave|tavily|exa|custom>",
        "headers": { "<header-name>": "<string>" },
        "customUrl": "<string, provider=custom only>"
      }
    ]
  }
}
```
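
A `websearch` entry that follows this shape could be generated as in the minimal sketch below. `customUrl` goes with the `custom` provider only, and the key comes from a `headersHelper` script because `headers` is for values that aren't secret; the helper path, the URL, and `websearch_server` are hypothetical.

```python
import json

PROVIDERS = {"brave", "tavily", "exa", "custom"}


def websearch_server(provider, headers_helper, custom_url=None):
    """Hypothetical helper: build a managed web search entry."""
    if provider not in PROVIDERS:
        raise ValueError(f"unknown provider: {provider}")
    # customUrl is set for provider=custom and for no other provider.
    if (provider == "custom") != (custom_url is not None):
        raise ValueError("customUrl goes with provider=custom only")
    entry = {
        "name": "Web search",
        "server": "websearch",
        "provider": provider,
        "headersHelper": headers_helper,
    }
    if custom_url is not None:
        entry["customUrl"] = custom_url
    return entry


# Placeholder helper path and endpoint; the helper prints the provider's auth header.
entry = websearch_server(
    "custom", "/opt/org/bin/search-headers", "https://search.example.com"
)
print(json.dumps({"mcp": {"managedServers": [entry]}}, indent=2))
```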

**v1.15200.0**

2026-06-23

No configuration changes in this release.

**v1.14271.0**

2026-06-18

| MDM key | Type | Description |
| - | - | - |
| `chatAdvancedFileAnalysisEnabled` | `boolean` | Advanced file analysis |
| `inferenceSessionLifetimeSec` | `integer` | Sign-in session lifetime |

**JSON (Non-MDM User, Bootstrap Remote):**

```json theme={null}
{
  "chatSurface": {
    "advancedFileAnalysis": "<boolean>"
  },
  "inference": {
    "sessionLifetimeSec": "<integer>"
  }
}
```

**Deprecated:**

* `betaFeaturesEnabled`: Allow beta features (added and deprecated in this release)

**v1.13576.0**

2026-06-16

| MDM key | Type | Description |
| - | - | - |
| `chatTabEnabled` | `boolean` | Allow Chat tab |
| `inferenceBedrockAwsCliPath` | `string` | AWS CLI path |

**JSON (Non-MDM User, Bootstrap Remote):**

```json theme={null}
{
  "chatSurface": {
    "enabled": "<boolean>"
  },
  "inference": {
    "awsEnv": {
      "awsCliPath": "<string>"
    }
  }
}
```

**v1.12603.0**

2026-06-11

| MDM key | Type | Description |
| - | - | - |
| `inferenceVertexOAuthLoginHint` | `string` | Vertex OAuth login hint |

**JSON (Non-MDM User, Bootstrap Remote):**

```json theme={null}
{
  "inference": {
    "credential": {
      "loginHint": "<string>"
    }
  }
}
```

**v1.10628.0**

2026-06-02

| MDM key | Type | Description |
| - | - | - |
| `inferenceVertexWorkforceAudience` | `string` | Workforce Identity audience |
| `inferenceVertexWorkforceUserProject` | `string` | Workforce Identity billing project |
| `inferenceVertexWorkforceOidc` | `object` | Workforce Identity IdP (OIDC) |
| `organizationPluginsUrl` | `string` | Organization plugins endpoint |
| `autoModeEnabled` | `boolean` | Allow Auto mode |
| `inferenceCredentialHelperSilentRefreshEnabled` | `boolean` | Re-run helper for silent refresh |
| `bootstrapEnabled` | `boolean` | Use bootstrap config |
| `bootstrapUrl` | `string` | Bootstrap config URL |
| `bootstrapOidc` | `object` | Bootstrap OIDC parameters |

**JSON (Non-MDM User, Bootstrap Remote):**

```json theme={null}
{
  "inference": {
    "credential": {
      "audience": "<string>",
      "userProject": "<string>",
      "oidc": {
        "issuer": "<string>",
        "authorizationUrl": "<string>",
        "tokenUrl": "<string>",
        "clientId": "<string>",
        "scopes": "<string>",
        "redirectPort": "<integer>"
      },
      "silentRefreshEnabled": "<boolean>"
    }
  }
}
```

**v1.9659.0**

2026-05-27

| MDM key | Type | Description |
| - | - | - |
| `coworkTabEnabled` | `boolean` | Allow Cowork tab |

**JSON (Non-MDM User, Bootstrap Remote):**

```json theme={null}
{
  "coworkSurface": {
    "enabled": "<boolean>"
  }
}
```

**v1.9255.0**

2026-05-26

| MDM key | Type | Description |
| - | - | - |
| `otlpDesktopLogLevel` | `enum` | Desktop telemetry export level |
| `inferenceFoundryTenantId` | `string` | Entra ID tenant ID |
| `inferenceFoundryClientId` | `string` | Entra ID client ID |

**JSON (Non-MDM User, Bootstrap Remote):**

```json theme={null}
{
  "otlp": {
    "desktopLogLevel": "<off|error|warn|info|debug>"
  },
  "inference": {
    "credential": {
      "tenantId": "<string>",
      "clientId": "<string>"
    }
  }
}
```

**v1.8555.0**

2026-05-21

| MDM key | Type | Description |
| - | - | - |
| `inferenceCredentialKind` | `enum` | Credential kind |

**JSON (Non-MDM User, Bootstrap Remote):**

```json theme={null}
{
  "inference": {
    "credential": {
      "kind": "<static|helper-script|interactive|vendor-profile>"
    }
  }
}
```

**v1.8089.0**

2026-05-19

| MDM key | Type | Description |
| - | - | - |
| `inferenceAnthropicApiKey` | `string` | Claude API key |
| `inferenceCustomHeaders` | `object` | Custom inference headers (renamed from `inferenceGatewayHeaders`) |
| `modelDiscoveryEnabled` | `boolean` | Model discovery |
| `orgPluginSettings` | `object` | Organization plugin settings |
| `builtinToolPolicy` | `object` | Built-in tool policy |
| `inferenceCredentialHelperTimeoutSec` | `integer` | Credential helper timeout |

**JSON (Non-MDM User, Bootstrap Remote):**

```json theme={null}
{
  "inference": {
    "credential": {
      "apiKey": "<string>",
      "timeoutSec": "<integer>"
    },
    "customHeaders": "<object>"
  }
}
```

**v1.7196.0**

2026-05-12

| MDM key | Type | Description |
| - | - | - |
| `banner` | `object` | Organization banner |

**v1.6889.0**

2026-05-08

| MDM key | Type | Description |
| - | - | - |
| `disableDeepLinkRegistration` | `boolean` | Disable claude:// deep-link handling |
| `inferenceGatewayOidc` | `object` | Gateway SSO IdP (OIDC) |

**JSON (Non-MDM User, Bootstrap Remote):**

```json theme={null}
{
  "inference": {
    "credential": {
      "oidc": {
        "issuer": "<string>",
        "authorizationUrl": "<string>",
        "tokenUrl": "<string>",
        "clientId": "<string>",
        "scopes": "<string>",
        "redirectPort": "<integer>",
        "bearerTokenType": "<id_token|access_token>",
        "appendOfflineAccess": "<boolean>"
      }
    }
  }
}
```

**v1.6259.0**

2026-05-05

| MDM key | Type | Description |
| - | - | - |
| `inferenceBedrockSsoStartUrl` | `string` | AWS SSO start URL |
| `inferenceBedrockSsoRegion` | `string` | AWS SSO region |
| `inferenceBedrockSsoAccountId` | `string` | AWS SSO account ID |
| `inferenceBedrockSsoRoleName` | `string` | AWS SSO role name |

**JSON (Non-MDM User, Bootstrap Remote):**

```json theme={null}
{
  "inference": {
    "credential": {
      "ssoStartUrl": "<string>",
      "ssoRegion": "<string>",
      "ssoAccountId": "<string>",
      "ssoRoleName": "<string>"
    }
  }
}
```
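
Flat MDM keys map to nested JSON paths, so moving a deployment from one form to the other is a lookup-table conversion. This minimal sketch covers only the four keys in this release; the `to_nested` helper and all values are hypothetical.

```python
import json

# MDM key -> JSON path, taken from the table and JSON shape for this release.
MDM_TO_JSON = {
    "inferenceBedrockSsoStartUrl": ("inference", "credential", "ssoStartUrl"),
    "inferenceBedrockSsoRegion": ("inference", "credential", "ssoRegion"),
    "inferenceBedrockSsoAccountId": ("inference", "credential", "ssoAccountId"),
    "inferenceBedrockSsoRoleName": ("inference", "credential", "ssoRoleName"),
}


def to_nested(flat):
    """Hypothetical helper: convert flat MDM keys to the nested JSON shape."""
    root = {}
    for key, value in flat.items():
        *parents, leaf = MDM_TO_JSON[key]  # raises KeyError for an unmapped key
        node = root
        for name in parents:
            node = node.setdefault(name, {})  # create each parent object once
        node[leaf] = value
    return root


# Placeholder values for illustration only.
nested = to_nested({
    "inferenceBedrockSsoStartUrl": "https://example.awsapps.com/start",
    "inferenceBedrockSsoRegion": "us-east-1",
    "inferenceBedrockSsoAccountId": "123456789012",
    "inferenceBedrockSsoRoleName": "ExampleRole",
})
print(json.dumps(nested, indent=2))
```

An explicit table is needed because the paths do not follow one naming rule, and keys for different providers can share a path (for example, `inference.credential.authFlow`).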

**v1.5354.0**

2026-04-29

| MDM key | Type | Description |
| - | - | - |
| `otlpResourceAttributes` | `object` | OpenTelemetry resource attributes |

**JSON (Non-MDM User, Bootstrap Remote):**

```json theme={null}
{
  "otlp": {
    "resourceAttributes": "<object>"
  }
}
```

**v1.5186.0**

2026-04-28

| MDM key | Type | Description |
| - | - | - |
| `inferenceBedrockServiceTier` | `enum` | Bedrock service tier |

**JSON (Non-MDM User, Bootstrap Remote):**

```json theme={null}
{
  "inference": {
    "serviceTier": "<flex|priority>"
  }
}
```

**v1.3834.0**

2026-04-21

| MDM key | Type | Description |
| - | - | - |
| `disableDeploymentModeChooser` | `boolean` | Disable Claude.ai sign-in |

**v1.3036.0**

2026-04-16

| MDM key | Type | Description |
| - | - | - |
| `inferenceGatewayAuthScheme` | `enum` | Gateway auth scheme |

**JSON (Non-MDM User, Bootstrap Remote):**

```json theme={null}
{
  "inference": {
    "credential": {
      "authScheme": "<auto|x-api-key|bearer|sso>"
    }
  }
}
```

**Baseline**

| MDM key | Type | Description |
| - | - | - |
| `isDesktopExtensionEnabled` | `boolean` | Allow desktop extensions (renamed from `isDxtEnabled`) |
| `isDesktopExtensionSignatureRequired` | `boolean` | Require signed extensions (renamed from `isDxtSignatureRequired`) |
| `isLocalDevMcpEnabled` | `boolean` | Allow user-added MCP servers |
| `isClaudeCodeForDesktopEnabled` | `boolean` | Allow Claude Code tab |
| `coworkEgressAllowedHosts` | `array<string>` | Allowed egress hosts |
| `otlpEndpoint` | `string` | OpenTelemetry collector endpoint |
| `otlpProtocol` | `enum` | OpenTelemetry exporter protocol |
| `otlpHeaders` | `object` | OpenTelemetry exporter headers |
| `autoUpdaterEnforcementHours` | `integer` | Auto-update enforcement window |
| `disableAutoUpdates` | `boolean` | Block auto-updates |
| `inferenceProvider` | `enum` | Inference provider |
| `inferenceGatewayBaseUrl` | `string` | Gateway base URL |
| `inferenceGatewayApiKey` | `string` | Gateway API key |
| `inferenceVertexProjectId` | `string` | GCP project ID |
| `inferenceVertexRegion` | `string` | GCP region |
| `inferenceVertexCredentialsFile` | `string` | GCP credentials file path |
| `inferenceVertexOAuthClientId` | `string` | Vertex OAuth client ID |
| `inferenceVertexOAuthClientSecret` | `string` | Vertex OAuth client secret |
| `inferenceVertexOAuthScopes` | `string` | Vertex OAuth scopes |
| `inferenceVertexBaseUrl` | `string` | Vertex AI base URL |
| `inferenceBedrockRegion` | `string` | AWS region |
| `inferenceBedrockBearerToken` | `string` | AWS bearer token |
| `inferenceBedrockBaseUrl` | `string` | Bedrock base URL |
| `inferenceBedrockProfile` | `string` | AWS profile name |
| `inferenceBedrockAwsDir` | `string` | AWS config directory |
| `inferenceFoundryResource` | `string` | Azure AI Foundry resource name |
| `inferenceFoundryApiKey` | `string` | Azure AI Foundry API key |
| `inferenceModels` | `array<string\|object>` | Model list |
| `deploymentOrganizationUuid` | `string` | Organization UUID |
| `disableEssentialTelemetry` | `boolean` | Block essential telemetry |
| `disableNonessentialTelemetry` | `boolean` | Block nonessential telemetry |
| `disableNonessentialServices` | `boolean` | Block nonessential services |
| `managedMcpServers` | `array<object\|object\|object\|null>` | Managed MCP servers |
| `disabledBuiltinTools` | `array<string>` | Disabled built-in tools |
| `allowedWorkspaceFolders` | `array<string\|object>` | Allowed workspace folders |
| `inferenceCredentialHelper` | `string` | Helper script |
| `inferenceCredentialHelperTtlSec` | `integer` | Helper script TTL |
| `inferenceMaxTokensPerWindow` | `integer` | Max tokens per window |
| `inferenceTokenWindowHours` | `integer` | Token cap window |

**Deprecated:**

* `requireCoworkFullVmSandbox`: Require full VM sandbox