# Configuration implementation
Source: https://claude.com/docs/third-party/claude-desktop/configuration-format

Compare where Claude Desktop on 3P reads configuration in each kind of deployment, and learn how to write values for a profile, the registry, or the Linux file.

In every kind of deployment, you configure Claude Desktop on third-party (3P) with the keys in the [configuration reference](/docs/third-party/claude-desktop/configuration). Where you set the keys, how the keys reach the app, and how you write their values differ between a device's own configuration and the Enterprise Admin Console.

> [!NOTE]
>
> To choose how configuration reaches your devices, see [Choose a configuration delivery model](/docs/third-party/claude-desktop/installation#choose-a-configuration-delivery-model).

## How configuration differs by deployment

Each kind of deployment stores and delivers the configuration differently.

| Aspect | [Configuration on the device](#configuration-on-the-device) | [Enterprise Admin Console](#configuration-from-the-enterprise-admin-console) |
| - | - | - |
| Where the configuration lives | In an MDM profile or registry policy, in the local configuration file, or on a bootstrap server that the device points to | In your organization's settings on claude.ai, which Anthropic hosts |
| How it reaches the app | The app reads it at launch, or fetches it from your bootstrap server | Each user signs in with their work account, and the app downloads the settings that apply to them |
| What an MDM profile does | Carries the full configuration, or the bootstrap keys | You don't need one. A profile on the device can still decide some settings, or keep the device off the console. See [What an MDM profile does alongside the Enterprise Admin Console](#what-an-mdm-profile-does-alongside-the-enterprise-admin-console) |
| How you write values | Strings in a macOS profile or the Windows registry. JSON in the Linux file or a bootstrap response | Fields on the console's pages, an imported file, or JSON in an Admin API request |
| Where to go next | [Deploy with MDM](/docs/third-party/claude-desktop/mdm), [Deploy with a bootstrap server](/docs/third-party/claude-desktop/bootstrap) | [Deploy with Enterprise Admin Console](/docs/third-party/claude-desktop/admin-console) |

## Configuration on the device

> [!TIP]
>
> Most settings are easier to configure in the [in-app configuration window](/docs/third-party/claude-desktop/in-app-configuration) (**Developer → Configure Third-Party Inference…**), which validates values, shows per-provider requirements, and exports directly to `.mobileconfig` or `.reg`. To write an MDM profile, registry policy, or bootstrap response yourself, start with [Where Claude Desktop reads configuration on a device](#where-claude-desktop-reads-configuration-on-a-device).

### Where Claude Desktop reads configuration on a device

Claude Desktop reads a managed location and a local location on each platform.

| Platform | Managed (MDM) location | Local (user) location |
| - | - | - |
| macOS | `/Library/Managed Preferences/com.anthropic.claudefordesktop.plist` (machine), `/Library/Managed Preferences/<user>/com.anthropic.claudefordesktop.plist` (user) | `~/Library/Application Support/Claude-3p/configLibrary/` |
| Windows | `HKLM\SOFTWARE\Policies\Claude` (machine), `HKCU\SOFTWARE\Policies\Claude` (user) | `%LOCALAPPDATA%\Claude-3p\configLibrary\` |
| Linux | `/etc/claude-desktop/managed-settings.json` | `~/.config/Claude-3p/configLibrary/` |

The local location is a directory: `_meta.json` records which saved configuration is applied, and each saved configuration is an `<id>.json` file alongside it. The in-app configuration window writes to this directory. Where the app can use the device's secure storage, API keys in these files are encrypted for the OS user account that saved them (see [Unreadable saved API keys](/docs/third-party/claude-desktop/data-storage#unreadable-saved-api-keys)). The app doesn't read an exported **JSON config** file that you copy into this directory. Load that file with **Import configuration…** in the configuration window instead.
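
To see which configurations a device has saved locally, you can list this directory. The minimal sketch below uses the paths from the table. The helper names are hypothetical, and it assumes that every `.json` file other than `_meta.json` is a saved configuration. It reads only file names, not file contents.

```python
import os
import sys
from pathlib import Path


def local_config_dir(platform: str = sys.platform) -> Path:
    """Hypothetical helper: return the local configLibrary directory for a platform."""
    if platform == "darwin":
        base = Path.home() / "Library" / "Application Support"
    elif platform == "win32":
        base = Path(os.environ["LOCALAPPDATA"])
    else:
        base = Path.home() / ".config"  # Linux
    return base / "Claude-3p" / "configLibrary"


def saved_configuration_ids(directory: Path) -> list[str]:
    """Hypothetical helper: list the <id> part of each <id>.json file."""
    if not directory.is_dir():
        return []
    # Assumption: every .json file except _meta.json is a saved configuration.
    return sorted(p.stem for p in directory.glob("*.json") if p.name != "_meta.json")


if __name__ == "__main__":
    print(saved_configuration_ids(local_config_dir()))
```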

### Which configuration source applies on a device

When a device has more than one source, these rules decide which values the app uses:

* **A managed source and a local file**: when a managed source sets any key other than [app-behavior keys](/docs/third-party/claude-desktop/mdm#update-keys-and-managed-precedence), the managed configuration takes effect and locally written values are ignored.
* **A managed source that sets only [app-behavior keys](/docs/third-party/claude-desktop/mdm#update-keys-and-managed-precedence)**: the configuration stays local and user-editable, except for the keys that Claude Desktop takes from the managed source alone.
* **A bootstrap response**: when a response is available, it is the effective configuration. A key that the server can set but your response omits is treated as unset, not inherited from the profile. When a profile sets only app-behavior keys, the app ignores the response's values for the keys that it takes from the profile alone. The app also ignores any key in a response that the [configuration reference](/docs/third-party/claude-desktop/configuration) labels **MDM only**, so set those keys in the profile or the local file.
* **Two macOS managed profiles**: put every key in the machine profile.
* **Two Windows policy hives**: the hives aren't merged. When machine policy is present under `HKLM\SOFTWARE\Policies\Claude`, the app ignores `HKCU\SOFTWARE\Policies\Claude` entirely.
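
The rules for a managed source, a local file, and the two Windows hives can be modeled roughly as follows. This is a sketch of the rules as stated, not the app's own logic. The function names and `exampleBehaviorKey` are hypothetical, and you supply the key sets. Machine policy is present when any `REG_SZ`, `REG_EXPAND_SZ`, or `REG_DWORD` value sits directly under `HKLM\SOFTWARE\Policies\Claude`, so pass only those values as `hklm`. The sketch drops the local value of a managed-only key, which the app takes from the managed source alone.

```python
def pick_windows_policy(hklm: dict, hkcu: dict) -> dict:
    """Hypothetical helper: the hives are never merged, and machine policy wins."""
    # hklm holds the REG_SZ, REG_EXPAND_SZ, and REG_DWORD values directly under
    # the key. Any one of them means machine policy is present.
    return hklm if hklm else hkcu


def resolve(managed: dict, local: dict, app_behavior: set, managed_only: set) -> dict:
    """Hypothetical helper: combine a managed source and a local file."""
    if not managed:
        return dict(local)  # No managed source: the local file applies.
    if any(key not in app_behavior for key in managed):
        return dict(managed)  # Any other key: local values are ignored.
    # Only app-behavior keys: stay local, except for the managed-only keys.
    # Managed-only keys come from the managed source alone.
    effective = {k: v for k, v in local.items() if k not in managed_only}
    effective.update({k: v for k, v in managed.items() if k in managed_only})
    return effective


behavior = {"exampleBehaviorKey"}  # Hypothetical app-behavior key.
local = {"inferenceProvider": "vertex"}

# The managed source sets only an app-behavior key, so the local provider is kept.
print(resolve({"exampleBehaviorKey": True}, local, behavior, behavior))
# The managed source sets another key, so it replaces the local file entirely.
print(resolve({"inferenceProvider": "gateway"}, local, behavior, behavior))
```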

[Deploy the configuration](/docs/third-party/claude-desktop/mdm#4-deploy-the-configuration) has the exact rules for managed sources. For a bootstrap response, see also [Keys that require user consent](/docs/third-party/claude-desktop/bootstrap#keys-that-require-user-consent) and [Origin pinning](/docs/third-party/claude-desktop/bootstrap#origin-pinning).
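
The bootstrap rule is easy to misread as a merge, so a minimal sketch may help. It shows that a key the response omits stays unset even when the device has a value for it. The function name and `exampleMdmOnlyKey` are hypothetical, the example assumes that the server can set `inferenceGatewayBaseUrl`, and user consent and origin pinning are left out.

```python
def apply_bootstrap(
    response: dict,
    device: dict,
    mdm_only: set,
    profile_alone: frozenset = frozenset(),
) -> dict:
    """Hypothetical helper: compute the configuration when a response is available.

    Pass profile_alone only when the profile sets nothing but app-behavior keys.
    """
    from_device = mdm_only | profile_alone
    # The response is the configuration, minus the keys the app ignores in it.
    effective = {k: v for k, v in response.items() if k not in from_device}
    # Only the ignored keys come from the device. Nothing else is inherited.
    effective.update({k: v for k, v in device.items() if k in from_device})
    return effective


device = {
    # Assumption: the server can set this key, so it isn't inherited.
    "inferenceGatewayBaseUrl": "https://gateway.example.com",
    "exampleMdmOnlyKey": "from-profile",  # Hypothetical MDM-only key.
}
response = {"inferenceProvider": "gateway", "exampleMdmOnlyKey": "from-server"}

effective = apply_bootstrap(response, device, mdm_only={"exampleMdmOnlyKey"})
print(effective)
```

Under these assumptions, the result has no `inferenceGatewayBaseUrl`, so the response has to include every server-settable key that the device needs.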

> [!NOTE]
>
> Claude Desktop on 3P reads the same managed-configuration sources as standard Claude Desktop but ignores keys scoped to standard deployments, except [`forceLoginOrgUUID`](/docs/cowork/hipaa-setup#what-each-claude-desktop-key-does), as described under [Keep a device on its managed profile](/docs/third-party/claude-desktop/admin-console-sign-in#keep-a-device-on-its-managed-profile).

### When a configuration change on a device takes effect

Configuration takes effect **at launch**, so fully quit and reopen the app after any change.

A running app also notices a changed managed configuration at its next re-check ([`configRecheckIntervalMinutes`](/docs/third-party/claude-desktop/configuration#configrecheckintervalminutes), 10 minutes by default). For most settings, the app then prompts the user to restart, and requires the restart after [`relaunchEnforcementHours`](/docs/third-party/claude-desktop/configuration#relaunchenforcementhours) (24 hours by default). The re-check of a managed configuration requires Claude Desktop 1.46388.1 or later.

The same re-check and restart window apply to a changed bootstrap response. See [How it works](/docs/third-party/claude-desktop/bootstrap#how-it-works) and [Availability](/docs/third-party/claude-desktop/bootstrap#availability).
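
To plan a rollout, you can estimate how long a running app may keep its old settings. This rough sketch uses the two defaults. It assumes that the app keeps running and re-checks on schedule, and that the restart window counts from the re-check that notices the change. The function name and the sample date are hypothetical.

```python
from datetime import datetime, timedelta


def latest_times(
    changed_at: datetime,
    recheck_minutes: int = 10,     # configRecheckIntervalMinutes default
    enforcement_hours: int = 24,   # relaunchEnforcementHours default
) -> tuple[datetime, datetime]:
    """Hypothetical helper: return (noticed_by, restart_required_by)."""
    # Worst case: the change lands just after a re-check.
    noticed_by = changed_at + timedelta(minutes=recheck_minutes)
    # Assumption: the restart window starts when the app notices the change.
    restart_required_by = noticed_by + timedelta(hours=enforcement_hours)
    return noticed_by, restart_required_by


noticed, required = latest_times(datetime(2025, 1, 6, 9, 0))
print(noticed)   # 2025-01-06 09:10:00
print(required)  # 2025-01-07 09:10:00
```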

### Value types in a profile or registry policy

In a plist or registry source, every value can be a **string**, even booleans and arrays. The app also reads a native boolean or integer (`<true/>`, `<false/>`, or `<integer>` in a profile, `REG_DWORD` in the registry), which is what its own export writes. [The Linux file](#the-linux-configuration-file) and a [bootstrap response](/docs/third-party/claude-desktop/bootstrap#response-schema) take JSON values. Each key's entry in the [configuration reference](/docs/third-party/claude-desktop/configuration) gives the key's type and the values or fields it accepts.

| Documented type | What to write | Example |
| - | - | - |
| string | Plain string | `vertex` |
| boolean | `"true"` or `"false"` (or `1` / `0`) | `"true"` |
| enum | One of the values the key's entry lists, as a plain string | `gateway` |
| integer | Decimal string | `"3600"` |
| number | Decimal string | `"0.85"` |
| string\[] (JSON) | JSON array **encoded as a string** | `["claude-sonnet-5","claude-opus-5"]` |
| enum\[] (JSON) | JSON array of values the key's entry lists, **encoded as a string** | `["userPrompts","toolDetails"]` |
| object: name → value (JSON) | JSON object mapping name to value, as a string | `{"X-Org-Id":"team1"}` |
| object (JSON) | JSON object with the fields the key's entry lists, as a string | see [`inferenceIdpOidc`](/docs/third-party/claude-desktop/configuration#inferenceidpoidc) |
| object\[] (JSON) | JSON array of objects, as a string | see [`managedMcpServers`](/docs/third-party/claude-desktop/configuration#managedmcpservers) |
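
If you generate profiles or policies with a script, the table can be sketched as one encoding function. The function name is hypothetical, and the sketch assumes that the quotation marks in examples such as `"true"` and `"3600"` only mark the value as a string and aren't part of the stored text.

```python
import json


def to_policy_string(value) -> str:
    """Hypothetical helper: encode a value as a plist <string> or REG_SZ text."""
    # Check bool before int, because bool is a subclass of int in Python.
    if isinstance(value, bool):
        return "true" if value else "false"
    if isinstance(value, (int, float)):
        return str(value)  # Decimal text for ordinary values such as 3600 or 0.85.
    if isinstance(value, str):
        return value  # string and enum values are written as-is.
    if isinstance(value, (list, dict)):
        return json.dumps(value, separators=(",", ":"))  # One JSON document.
    raise TypeError(f"unsupported value type: {type(value).__name__}")


# Assumption: the stored text has no surrounding quotation marks.
print(to_policy_string(True))                            # true
print(to_policy_string(3600))                            # 3600
print(to_policy_string(["userPrompts", "toolDetails"]))  # ["userPrompts","toolDetails"]
print(to_policy_string({"X-Org-Id": "team1"}))           # {"X-Org-Id":"team1"}
```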

> [!NOTE]
>
> Array- and object-typed keys such as `inferenceModels`, `inferenceGatewayOidc`, `managedMcpServers`, `allowedEgressHosts`, and `otlpHeaders` are single keys whose value is a whole JSON document. The portable encoding is a JSON string, which works on every platform. In a `.mobileconfig` that is a single `<string>` element containing `[...]` or `{...}`, and on Windows a `REG_SZ` value. A macOS profile may instead carry the value as a native `<array>` or `<dict>`, which the app reads as the equivalent JSON. Separate keys with dotted names, such as `inferenceGatewayOidc.clientId`, are never read.
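
As a minimal sketch of the two macOS encodings, the snippet below writes one object-typed key as a JSON string and as a native `<dict>`, using Python's standard `plistlib` module. It produces only the key and value pairs, not a complete `.mobileconfig` with its payload wrapper, and the header value is a placeholder.

```python
import json
import plistlib

headers = {"X-Tenant-Id": "acme"}  # Placeholder header value.

# Portable form: one <string> element that holds the whole JSON document.
portable = {"inferenceCustomHeaders": json.dumps(headers, separators=(",", ":"))}
# macOS-only form: a native <dict>, which the app reads as the equivalent JSON.
native = {"inferenceCustomHeaders": headers}

portable_xml = plistlib.dumps(portable).decode("utf-8")
native_xml = plistlib.dumps(native).decode("utf-8")
print(portable_xml)
print(native_xml)
```

Both forms set a single key named `inferenceCustomHeaders`. The string form is the one you can reuse unchanged on other platforms.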

On Windows, write registry values as `REG_SZ`, directly under the policy key rather than nested in a subkey (the app never reads subkeys). `REG_DWORD` is also accepted for boolean and integer keys and is read as its decimal value. Avoid `REG_EXPAND_SZ`: a value of that type makes the app treat machine policy as present, but the app can't read the value. The app doesn't read `REG_QWORD`, `REG_MULTI_SZ`, or `REG_BINARY` values, and a configuration key written as one of those value types counts as unset.
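
In a `.reg` file, the quotation marks inside a JSON string need escaping, which is easy to get wrong by hand. This sketch builds the text of a machine policy with every value directly under the policy key. The helper names and sample values are hypothetical, and it isn't necessarily what the app's own export writes.

```python
import json

POLICY_KEY = r"HKEY_LOCAL_MACHINE\SOFTWARE\Policies\Claude"


def reg_line(name: str, value) -> str:
    """Hypothetical helper: format one value as REG_DWORD or REG_SZ."""
    if isinstance(value, int):  # Includes bool. Assumes 0 <= value <= 0xFFFFFFFF.
        return f'"{name}"=dword:{int(value):08x}'
    text = value if isinstance(value, str) else json.dumps(value, separators=(",", ":"))
    # In .reg syntax, escape backslashes first, then quotation marks.
    escaped = text.replace("\\", "\\\\").replace('"', '\\"')
    return f'"{name}"="{escaped}"'


def reg_file(settings: dict) -> str:
    """Hypothetical helper: put every value directly under the policy key."""
    lines = ["Windows Registry Editor Version 5.00", "", f"[{POLICY_KEY}]"]
    lines += [reg_line(name, value) for name, value in settings.items()]
    return "\r\n".join(lines) + "\r\n"


policy = reg_file({
    "inferenceProvider": "gateway",
    "inferenceCustomHeaders": {"X-Tenant-Id": "acme"},
    "configRecheckIntervalMinutes": "10",  # Decimal string, written as REG_SZ.
})
print(policy)
```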

### The Linux configuration file

The managed source on Linux is a single JSON file, `/etc/claude-desktop/managed-settings.json`.

To use a configuration built in the [in-app configuration window](/docs/third-party/claude-desktop/in-app-configuration#apply-locally-or-export-for-a-fleet), click **Export**, choose **JSON config**, and save that file at this path without editing it. The one exception is setting up `sshHostProgramsPreinstalled`: its keys go at their nested places in the export, as [its instructions](/docs/third-party/claude-desktop/ssh-hosts#turn-on-sshhostprogramspreinstalled) describe. Older versions of Claude Desktop reject the exported file, so update the app on the device first.

To write the file yourself, put keys at the top level exactly as named in the [reference](/docs/third-party/claude-desktop/configuration), with no wrapper object and no nesting:

```json
{
  "inferenceProvider": "gateway",
  "inferenceGatewayBaseUrl": "https://gateway.example.com",
  "inferenceGatewayApiKey": "sk-example",
  "inferenceCustomHeaders": { "X-Tenant-Id": "acme" }
}
```

Because the file is real JSON, array- and object-typed keys use native JSON values. String-encoded values are also accepted, so a profile generated for another platform can be reused.
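
String-encoded values work as they are, but native values are easier to review. This minimal sketch converts values taken from another platform's profile into native JSON. The function name is hypothetical, and it assumes that you list the array- and object-typed keys yourself from the reference.

```python
import json


def to_native(settings: dict, json_keys: set) -> dict:
    """Hypothetical helper: decode string-encoded arrays and objects."""
    return {
        key: json.loads(value) if key in json_keys and isinstance(value, str) else value
        for key, value in settings.items()
    }


from_profile = {
    "inferenceProvider": "gateway",
    "inferenceCustomHeaders": '{"X-Tenant-Id":"acme"}',  # String-encoded object.
}
# Assumption: you supply the set of array- and object-typed keys.
native = to_native(from_profile, json_keys={"inferenceCustomHeaders"})
print(json.dumps(native, indent=2))  # Top-level keys, no wrapper object.
```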

The app honors the file only when the user it configures can't edit it:

* `managed-settings.json` must be a regular file (not a symlink), owned by root, readable by the users it configures, and not group- or world-writable.
* `/etc/claude-desktop` itself must be a directory (not a symlink), owned by root, and not group- or world-writable.
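
You can approximate these checks before you launch the app. The sketch below follows the two rules as written and isn't the app's own validator. The function names are hypothetical, and it assumes that you run it as the user being configured rather than as root, so that the readability test is meaningful.

```python
import os
import stat


def mode_problems(mode: int, uid: int, want_dir: bool) -> list[str]:
    """Hypothetical helper: check file type, owner, and write permissions."""
    found = []
    if want_dir and not stat.S_ISDIR(mode):
        found.append("not a directory")
    if not want_dir and not stat.S_ISREG(mode):
        found.append("not a regular file")
    if uid != 0:
        found.append("not owned by root")
    if mode & (stat.S_IWGRP | stat.S_IWOTH):
        found.append("group- or world-writable")
    return found


def check(path: str, want_dir: bool) -> list[str]:
    """Hypothetical helper: list the problems found for one path."""
    try:
        info = os.lstat(path)  # lstat doesn't follow symlinks, so they fail the type check.
    except OSError as error:
        return [f"can't inspect: {error.strerror}"]
    found = mode_problems(info.st_mode, info.st_uid, want_dir)
    # Assumption: the current user is the one the file configures.
    if not want_dir and not os.access(path, os.R_OK):
        found.append("not readable by the current user")
    return found


if __name__ == "__main__":
    for path, want_dir in [
        ("/etc/claude-desktop", True),
        ("/etc/claude-desktop/managed-settings.json", False),
    ]:
        print(path, check(path, want_dir) or "ok")
```

For example, a root-owned file with mode `0644` in a root-owned directory with mode `0755` passes these checks.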

A file that fails these checks is rejected: none of its settings are applied, the app still treats the device as managed, and local settings are also disabled until the file is fixed and the app is relaunched. The reason is logged to `main.log` in the app's logs directory, `~/.config/Claude/logs/` (or `~/.config/Claude-3p/logs/` once the app is running in 3P mode). Search the log for `managed-settings.json`. The same log names any key that fails schema validation.
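
A short sketch of that search, covering both log directories, might look like this. The function name is hypothetical, and it assumes that `main.log` is UTF-8 text.

```python
from pathlib import Path


def matching_lines(log_path: Path, needle: str = "managed-settings.json") -> list[str]:
    """Hypothetical helper: return the log lines that mention the managed file."""
    if not log_path.is_file():
        return []
    # Assumption: the log is UTF-8 text. Undecodable bytes are replaced.
    with log_path.open(encoding="utf-8", errors="replace") as log:
        return [line.rstrip("\n") for line in log if needle in line]


if __name__ == "__main__":
    for app_dir in ("Claude", "Claude-3p"):
        log_path = Path.home() / ".config" / app_dir / "logs" / "main.log"
        for line in matching_lines(log_path):
            print(f"{log_path}: {line}")
```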

There is no per-user managed location on Linux. Per-user configuration goes through the in-app configuration window, which writes to the local `configLibrary` directory listed under [Where Claude Desktop reads configuration on a device](#where-claude-desktop-reads-configuration-on-a-device).

## Configuration from the Enterprise Admin Console

From the [Enterprise Admin Console](/docs/third-party/claude-desktop/admin-console), administrators edit the configuration in a browser, and no MDM profile or bootstrap server is needed.

* **Where you edit it**: each field in the **Desktop 3P** section of **Organization settings** on [claude.ai](https://claude.ai) sets one of the documented configuration keys. A [permission policy](/docs/third-party/claude-desktop/admin-console#per-group-permission-policies) sets the settings that differ for one group of users. The console can't set keys that Anthropic fills in from your organization's settings, such as its name. For what else it can't set, see [Keep secrets out of the console](/docs/third-party/claude-desktop/admin-console#keep-secrets-out-of-the-console) and [Limitations](/docs/third-party/claude-desktop/admin-console#limitations).
* **How the app gets it**: the app downloads the configuration from `api.anthropic.com` at every launch, and can't connect to your inference provider until the download succeeds. [Configuration kept on devices](/docs/third-party/claude-desktop/admin-console-data#configuration-kept-on-devices) covers the parts of the last download that each device keeps and applies until the new download succeeds.
* **How you write values**: enter each value in its field, [import a configuration file](/docs/third-party/claude-desktop/admin-console-migration#start-from-an-existing-configuration-file), or replace the whole configuration as one nested JSON document with the [Admin API](/docs/third-party/claude-desktop/admin-console-api). A value set in the console needs no approval from the user.
* **When a change takes effect**: see [Configuration updates](/docs/third-party/claude-desktop/admin-console#configuration-updates).

### What an MDM profile does alongside the Enterprise Admin Console

The result depends on which keys the profile sets:

* **A key that [restricts the deployment mode](/docs/third-party/claude-desktop/mdm#restrict-a-device-to-one-deployment-mode)**: the app ignores the console. A device that already moved to the console's configuration stops using that configuration at its next launch.
* **Only [app-behavior keys](/docs/third-party/claude-desktop/mdm#update-keys-and-managed-precedence)**: the console's configuration applies, except for the keys that Claude Desktop takes from the profile alone.
* **Any key other than [app-behavior keys](/docs/third-party/claude-desktop/mdm#update-keys-and-managed-precedence)**: the device uses the profile's configuration until its user moves the device to the console's configuration by signing in, which requires Claude Desktop 2.37337.0 or later. After the move, the app takes only a few keys from the profile, even where the console leaves a setting unset.

[Which settings apply on a device with a managed profile](/docs/third-party/claude-desktop/admin-console-migration#which-settings-apply-on-a-device-with-a-managed-profile) lists the keys that the app takes from the profile, and [Keep a device on its managed profile](/docs/third-party/claude-desktop/admin-console-sign-in#keep-a-device-on-its-managed-profile) covers the keys that prevent or limit the move.
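
The three cases can be sketched as one decision about which configuration is the main source. This is a rough model, not the app's own logic. The function name and the `example…` keys are hypothetical, you supply the key sets from the linked pages, and the sketch assumes that a mode-restricting key is checked first. It leaves out the few keys that the app still takes from the profile when the console applies.

```python
MIN_MOVE_VERSION = (2, 37337, 0)  # Version required to move to the console.


def main_source(
    profile_keys: set,
    mode_restricting: set,
    app_behavior: set,
    signed_in: bool,
    version: tuple,
) -> str:
    """Hypothetical helper: return "device" or "console"."""
    # Assumption: a mode-restricting key is checked before the other cases.
    if profile_keys & mode_restricting:
        return "device"
    if profile_keys <= app_behavior:
        return "console"  # No profile, or only app-behavior keys.
    # Any other key: the profile applies until the user moves the device by signing in.
    moved = signed_in and version >= MIN_MOVE_VERSION
    return "console" if moved else "device"


restricting = {"exampleModeKey"}   # Hypothetical mode-restricting key.
behavior = {"exampleBehaviorKey"}  # Hypothetical app-behavior key.

print(main_source({"inferenceProvider"}, restricting, behavior, False, (2, 37337, 0)))  # device
print(main_source({"inferenceProvider"}, restricting, behavior, True, (2, 37337, 0)))   # console
```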