# Connect to Box
Source: https://claude.com/docs/third-party/claude-desktop/connectors-box

Give Claude access to your organization's Box content through Box's remote MCP server, with an OAuth client a Box admin creates and a client secret helper script on each device.

When Claude Desktop is deployed on third-party inference, Claude can work with your organization's Box content through Box's remote MCP server at `https://mcp.box.com`. The device talks to Box directly. No Box data or tokens pass through Anthropic's infrastructure.

What Claude reads becomes part of the conversation, which goes to your inference provider. See [Data handling by provider](/docs/third-party/claude-desktop/overview#data-handling-by-provider).

## How the connection works

Box's MCP server requires an OAuth client that a Box admin creates, and Box's token endpoint requires that client's secret. The Enterprise Admin Console stores client secrets only for Google Desktop-app clients, so for Box each device supplies the secret through a helper script, as described under [Where the client secret goes](/docs/third-party/claude-desktop/mcp-sign-in#where-the-client-secret-goes). That page also explains each **OAuth** field.
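
To show where the secret enters the flow, here is a minimal sketch of a standard OAuth authorization code exchange that reads the secret from a helper script. It is an illustration rather than Claude Desktop's implementation, which may send additional parameters. The function name `exchange_box_code` is hypothetical, the `https://api.box.com/oauth2/token` endpoint is assumed from Box's OAuth API, and the `sed` extraction assumes the secret contains no quote characters.

```bash
# Hypothetical sketch: trade an authorization code for tokens.
# Usage: exchange_box_code HELPER_PATH CLIENT_ID AUTH_CODE
exchange_box_code() {
  helper=$1
  client_id=$2
  code=$3

  # Run the helper and pull the clientSecret value out of its JSON output.
  # Assumption: the secret contains no double quotes.
  secret=$("$helper" | sed -n 's/.*"clientSecret": *"\([^"]*\)".*/\1/p')
  if [ -z "$secret" ]; then
    echo "helper returned no client secret" >&2
    return 1
  fi

  # Assumption: Box's token endpoint. The form body carries the client secret.
  curl -sS https://api.box.com/oauth2/token \
    --data-urlencode "grant_type=authorization_code" \
    --data-urlencode "code=$code" \
    --data-urlencode "client_id=$client_id" \
    --data-urlencode "client_secret=$secret"
}
```

In this sketch, a helper that prints no secret stops the exchange before any request reaches Box.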

## Set up the Box server

**1. Create the client in Box**

In the Box Admin Console, create integration credentials for the Box MCP server as described in Box's [remote MCP server guide](https://developer.box.com/guides/box-mcp/remote). Set the redirect URI to `http://127.0.0.1:53280/callback`, then copy the generated client ID and client secret.

**2. Install the secret helper script on every device**

Write a script that prints the client secret as the JSON object `{"clientSecret": "…"}` and nothing else on stdout (the full contract is under [Where the client secret goes](/docs/third-party/claude-desktop/mcp-sign-in#where-the-client-secret-goes)). On macOS, save the script (for example at `/opt/corp/bin/box-mcp-secret`) and mark it executable:

```bash
#!/bin/sh
# Print only the JSON object on stdout.
printf '{"clientSecret":"%s"}' "YOUR_BOX_CLIENT_SECRET"
```

On Windows, save it as a `.cmd` file, for example `C:\Program Files\Corp\box-mcp-secret.cmd`:

```bat
@echo off
rem Command echo is off, so only the JSON object reaches stdout.
echo {"clientSecret":"YOUR_BOX_CLIENT_SECRET"}
```

A secret written into the script is readable by anyone who can read the file. Where your devices have a secret store or vault CLI, have the script read the secret from there instead.
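
As one possible approach on macOS, this sketch stages a helper that reads the secret from the Keychain with the `security` tool. It assumes the secret is already stored as a generic password that the signed-in user can read, under the hypothetical service name `box-mcp-client-secret`.

```bash
# Stage the helper in a temporary folder before packaging it for distribution.
staging=$(mktemp -d)

cat > "$staging/box-mcp-secret" <<'EOF'
#!/bin/sh
# Assumption: "box-mcp-client-secret" is a hypothetical Keychain service name.
# Exit without printing anything on stdout if the lookup fails.
secret=$(security find-generic-password -s box-mcp-client-secret -w) || exit 1

# Escape backslashes and double quotes so they do not break the JSON string.
escaped=$(printf '%s' "$secret" | sed 's/[\\"]/\\&/g')
printf '{"clientSecret":"%s"}' "$escaped"
EOF

chmod 755 "$staging/box-mcp-secret"
echo "Staged helper at $staging/box-mcp-secret"
```

To use a vault CLI instead, swap the `security` line for your tool's read command and leave the output format unchanged.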

Distribute the script through your device management, in a folder that only administrators can change.
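
A quick check on a test Mac can catch common mistakes before rollout. This minimal sketch (the function name `check_secret_helper` is hypothetical) assumes the helper prints the object on a single line. It covers only the requirements on this page, not the full helper contract, and it does not check who owns the folder.

```bash
# Hypothetical check. Usage: check_secret_helper HELPER_PATH
check_secret_helper() {
  helper=$1

  [ -x "$helper" ] || { echo "not executable: $helper" >&2; return 1; }

  # Fail if the script or its folder is group-writable or world-writable.
  loose=$(find "$helper" "$(dirname "$helper")" -prune \( -perm -020 -o -perm -002 \))
  [ -z "$loose" ] || { echo "writable by non-owners: $loose" >&2; return 1; }

  out=$("$helper") || { echo "helper exited with an error" >&2; return 1; }

  # Assumption: stdout is exactly one line holding the JSON object.
  lines=$(printf '%s\n' "$out" | wc -l | tr -d ' ')
  [ "$lines" -eq 1 ] || { echo "extra output on stdout" >&2; return 1; }
  printf '%s\n' "$out" | grep -Eqx '[{]"clientSecret": ?".+"[}]' ||
    { echo "unexpected output format" >&2; return 1; }

  # Catch a placeholder that was never replaced.
  case $out in
    *YOUR_BOX_CLIENT_SECRET*) echo "placeholder secret" >&2; return 1 ;;
  esac

  echo "ok"
}
```

Run it as a regular user, for example `check_secret_helper /opt/corp/bin/box-mcp-secret`. It never prints the secret itself.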

**3. Add the server in the Enterprise Admin Console**

In the Enterprise Admin Console ([claude.ai](https://claude.ai) → **Organization settings**), open the **Connectors** page under **Desktop 3P**. An entry holds one script path, so if your fleet has both macOS and Windows devices, add one entry for each operating system. Under **Managed MCP servers**, click **Add → Blank** and fill in each entry:

| Field | Value |
| - | - |
| **Name** | `Box`, or `Box-macOS` and `Box-Windows` for two entries |
| **Transport** | **Streamable HTTP** |
| **URL** | `https://mcp.box.com` |
| **OAuth** | **Bring your own client** |
| **Client ID** | The client ID from step 1 |
| **Client secret helper script** | The script's full path from step 2, for example `/opt/corp/bin/box-mcp-secret` on macOS or `C:\Program Files\Corp\box-mcp-secret.cmd` on Windows |
| **Authorization server** | `["https://api.box.com"]` |

Click **Save changes**. Users' apps pick up the new entry as described under [Configuration updates](/docs/third-party/claude-desktop/admin-console#configuration-updates). Devices need outbound HTTPS access to `mcp.box.com`, `account.box.com`, and `api.box.com`.
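
One way to spot-check that network access from a device is a minimal sketch like this one. It assumes `curl` is available and takes the same network path as the app, which may not hold behind a proxy. The function name `check_box_hosts` and the 10-second timeout are illustrative choices.

```bash
# Hypothetical check: report whether each Box host answers over HTTPS.
check_box_hosts() {
  failed=0
  for host in mcp.box.com account.box.com api.box.com; do
    # Without --fail, any HTTP response counts as success, so only
    # transport problems (DNS, connection, TLS, timeout) are reported.
    if curl -sS -o /dev/null --max-time 10 "https://$host"; then
      echo "reachable: $host"
    else
      echo "unreachable: $host"
      failed=1
    fi
  done
  return "$failed"
}
```

Running `check_box_hosts` returns a nonzero status if any host is unreachable. A proxy that answers with its own block page can still show as reachable.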

With two entries, use [per-group permission policies](/docs/third-party/claude-desktop/admin-console#per-group-permission-policies) so that the Windows group's policy selects `Box-Windows` and the Mac group's policy selects `Box-macOS`. Each policy must also select any other servers its group needs. Put each user in exactly one group, the one for their operating system, because a user in neither group, or in both, gets both entries.
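
If you can export group membership from your identity provider, a minimal sketch like this one lists the users who would get both entries. It assumes three distinct text files with one user per line. The function name `find_misassigned` and the file names are hypothetical.

```bash
# Hypothetical check. Usage: find_misassigned MAC_USERS WINDOWS_USERS ALL_USERS
# Assumption: each file lists one user per line, spelled the same way in all files.
find_misassigned() {
  awk '
    NF == 0             { next }               # skip blank lines
    FILENAME == ARGV[1] { mac[$0] = 1; next }  # collect the Mac group
    FILENAME == ARGV[2] { win[$0] = 1; next }  # collect the Windows group
    ($0 in mac) && ($0 in win)   { print "both: " $0 }
    !($0 in mac) && !($0 in win) { print "neither: " $0 }
  ' "$1" "$2" "$3"
}
```

For example, `find_misassigned mac-users.txt windows-users.txt all-users.txt` prints nothing when every user is in exactly one group.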

If you manage configuration through MDM or a bootstrap server instead, the equivalent entry can carry the secret inline:

```json
{
  "name": "Box",
  "transport": "http",
  "url": "https://mcp.box.com",
  "oauth": {
    "clientId": "YOUR_BOX_CLIENT_ID",
    "clientSecret": "YOUR_BOX_CLIENT_SECRET",
    "authorizationServer": ["https://api.box.com"]
  }
}
```
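
Because this entry holds the secret in plain text, you may prefer to generate it at deployment time rather than store it in source control. This minimal sketch fills in the same fields from environment variables. The names `render_box_entry`, `BOX_CLIENT_ID`, and `BOX_CLIENT_SECRET` are hypothetical, and the values are assumed to contain no quotes or backslashes.

```bash
# Hypothetical helper: print the Box entry using values from the environment.
render_box_entry() {
  if [ -z "${BOX_CLIENT_ID:-}" ] || [ -z "${BOX_CLIENT_SECRET:-}" ]; then
    echo "set BOX_CLIENT_ID and BOX_CLIENT_SECRET" >&2
    return 1
  fi

  # Assumption: neither value needs JSON escaping.
  cat <<EOF
{
  "name": "Box",
  "transport": "http",
  "url": "https://mcp.box.com",
  "oauth": {
    "clientId": "$BOX_CLIENT_ID",
    "clientSecret": "$BOX_CLIENT_SECRET",
    "authorizationServer": ["https://api.box.com"]
  }
}
EOF
}
```

For example, `(umask 077; render_box_entry > box-entry.json)` creates a new file that only its owner can read.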

**4. Have users connect**

Each user opens **Plugins** in Claude Desktop, clicks **Add** next to the Box entry under **From your organization**, and signs in to Box in the browser.