# Connect to GitHub
Source: https://claude.com/docs/third-party/claude-desktop/connectors-github

Give Claude access to your organization's GitHub repositories, issues, and pull requests, either through GitHub's hosted MCP server or a server built into the desktop app.

When Claude Desktop is deployed on third-party inference, Claude can work with your organization's GitHub data (repositories, issues, pull requests, and more) through GitHub's open-source [github-mcp-server](https://github.com/github/github-mcp-server). With either the [remote connector](#remote-connector) or the [local connector](#local-connector), the device talks to GitHub; no GitHub data or tokens pass through Anthropic's infrastructure.

What Claude reads becomes part of the conversation, which goes to your inference provider. See [Data handling by provider](/docs/third-party/claude-desktop/overview#data-handling-by-provider).

## Choose a connector

Both connectors expose the same family of GitHub tools; they differ in where the server runs and how users authenticate.

| Aspect | Remote connector | Local connector |
| - | - | - |
| Where the server runs | GitHub's infrastructure | On the user's device, bundled in the app |
| Authentication | A personal access token you issue and distribute | OAuth device flow or, in Claude Desktop 20.10192.0 or later, the user's GitHub CLI sign-in; no tokens to issue or distribute |
| Credential handling | Token delivered through a headers helper script | User signs in; the token is acquired and stored encrypted on the device. With the GitHub CLI sign-in, GitHub CLI keeps the token. |
| GitHub Enterprise Server | Not available; github.com only | Supported; set `host` |
| Tool surface controls | Per-tool [`toolPolicy`](/docs/third-party/claude-desktop/configuration#managedmcpservers) | `toolsets`, `readOnly`, and per-tool [`toolPolicy`](/docs/third-party/claude-desktop/configuration#managedmcpservers) |

## Remote connector

GitHub hosts a copy of github-mcp-server on its own infrastructure. Claude Desktop on 3P connects to it as a standard remote [`managedMcpServers`](/docs/third-party/claude-desktop/configuration#managedmcpservers) entry, authenticated with a GitHub personal access token: the device connects to GitHub's endpoint, and the token travels only in the request headers from the user's device.

```json
{
  "name": "GitHub",
  "url": "https://api.githubcopilot.com/mcp/",
  "transport": "http",
  "headersHelper": "/opt/org/bin/github-token"
}
```

Have the `headersHelper` executable print `{"Authorization": "Bearer GITHUB_PAT"}` to stdout, with the token in place of `GITHUB_PAT`. For where to install the helper and how to write its path on Windows, see [Short-lived credentials with a headers helper](/docs/third-party/claude-desktop/managed-mcp-servers#short-lived-credentials-with-a-headers-helper).

Use the helper to fetch a per-user fine-grained token from your secrets manager. If users share one token, every session acts as that one identity. Don't put the token in the entry's `headers` object, which is for values that aren't secret. To avoid issuing tokens, use the [local connector](#local-connector).
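A minimal sketch of such a helper, assuming Python 3 is available on the device. The `fetch_token` function is a hypothetical stand-in that returns the placeholder `GITHUB_PAT`; replace its body with your secrets manager's own lookup for the current user. Exiting with a nonzero status when no token is found is also an assumption of this sketch.

```python
#!/usr/bin/env python3
"""Sketch of a headersHelper: print the request headers as JSON to stdout."""
import json
import sys


def fetch_token() -> str:
    # Hypothetical stand-in: replace with a lookup in your secrets manager
    # that returns the current user's fine-grained token.
    return "GITHUB_PAT"


def build_headers(token: str) -> dict:
    # The shape described above: a single Authorization header.
    return {"Authorization": f"Bearer {token}"}


def main() -> None:
    token = fetch_token().strip()
    if not token:
        # Assumption: fail loudly. sys.exit writes this message to stderr and
        # exits with status 1, so stdout never holds a partial header.
        sys.exit("github-token: no token found for this user")
    print(json.dumps(build_headers(token)))


if __name__ == "__main__":
    main()  # prints {"Authorization": "Bearer GITHUB_PAT"}
```

Building the output with `json.dumps` rather than string concatenation keeps it valid JSON whatever characters the token contains.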

Check the endpoint URL, the supported authentication methods, and the token scopes your tools need against [GitHub's github-mcp-server documentation](https://github.com/github/github-mcp-server), which is the source of truth for the hosted server.

## Local connector

Claude Desktop includes a built-in copy of github-mcp-server and runs it as a local process when a `managedMcpServers` entry sets `server` to `github`. The server calls github.com, your GitHub Enterprise Cloud tenant on `ghe.com`, or your GitHub Enterprise Server instance, from the device. Behind a proxy, the server's calls go through the proxy that the app resolves for the host that serves the GitHub API. See [What is and is not routed](/docs/third-party/claude-desktop/network-proxy#what-is-and-is-not-routed).

### Set up the local connector

**1. Register a GitHub OAuth app**

In Claude Desktop 20.10192.0 or later, you can skip this step and leave `clientId` out of the entry. Users then connect with [their GitHub CLI sign-in](#sign-in-with-github-cli). Update your devices first, because an earlier version doesn't load an entry without `clientId`. Register an app in these cases:

* **You want to limit the token's access**: without an app, Claude gets all the access that the user's GitHub CLI sign-in has, within the entry's `toolsets`, `readOnly`, and `toolPolicy`.
* **You want to approve or audit Claude's access separately in GitHub**: without an app, GitHub sees Claude's requests as requests from GitHub CLI.
* **Your GitHub Enterprise Server address has a port**: GitHub CLI can't sign in there.
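The version requirement and the cases above can be sketched as one check. The function `needs_app` and its parameter names are hypothetical, and the sketch assumes version strings are three dot-separated integers.

```python
from urllib.parse import urlsplit

# First version that loads an entry without clientId.
CLI_SIGN_IN_MIN_VERSION = (20, 10192, 0)


def needs_app(oldest_version: str, host: str = "",
              limit_access: bool = False, audit_separately: bool = False) -> bool:
    """Hypothetical helper: True if the entry needs a clientId."""
    # Assumption: versions look like "20.10192.0". Comparing integer tuples
    # avoids the wrong ordering that string comparison can give.
    version = tuple(int(part) for part in oldest_version.split("."))
    if version < CLI_SIGN_IN_MIN_VERSION:
        return True
    # GitHub CLI can't sign in to an address that has a port.
    if urlsplit(host).port is not None:
        return True
    return limit_access or audit_separately


print(needs_app("20.10192.0"))                                     # False
print(needs_app("20.10192.0", "https://github.example.com:8443"))  # True
```

Pass the oldest version still deployed, because that device determines whether you can leave `clientId` out.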

In your GitHub organization, open **Settings → Developer settings → OAuth Apps → New OAuth App** and register an app for Claude Desktop:

1. Set **Application name** and **Homepage URL** to values your users will recognize on the authorization screen.
2. Enter any valid URL as the **Authorization callback URL**. The device flow does not use a redirect, but GitHub requires the field.
3. After registering, select **Enable Device Flow** on the app's settings page and save. Sign-in fails without it.
4. Note the app's **Client ID**. Do not create a client secret; the device flow does not use one, and Claude Desktop never asks for it.

A GitHub App works in place of an OAuth app: put its client ID in the entry's `clientId` field. Its permissions come from the app registration itself (the entry's `scope` field is ignored), and it must be installed where users need access.

**2. Add the managed entry**

In the Claude Desktop [in-app configuration window](/docs/third-party/claude-desktop/in-app-configuration), open **Connectors**, select **Add server**, and choose **GitHub** under **Built-in servers**. If you registered an app in step 1, enter its client ID. Select **Test this connection** to verify that the bundled server starts and lists its tools, and then select **Save Changes**.

If you manage configuration through JSON or a plist directly, add an entry to [`managedMcpServers`](/docs/third-party/claude-desktop/configuration#managedmcpservers) with the `server` field set to `github`:

```json
{
  "name": "GitHub",
  "server": "github",
  "clientId": "OAUTH_APP_CLIENT_ID_FROM_STEP_1"
}
```

| Field | Required | Description |
| - | - | - |
| `name` | Yes | Unique display name, shown to users in connector settings. |
| `server` | Yes | Must be `github`. |
| `clientId` | No | The client ID of the OAuth app (or GitHub App) from step 1. Required before Claude Desktop 20.10192.0. |
| `host` | No | Base URL of your GitHub Enterprise Server instance, for example `https://github.example.com`, or of your GitHub Enterprise Cloud tenant on `ghe.com`, for example `https://<tenant>.ghe.com`. Leave unset for github.com. HTTPS is required. An address with a port requires `clientId`. |
| `scope` | No | Space-separated OAuth scopes to request at sign-in, for example `repo read:org`. Defaults to `repo read:org read:user`. Ignored for GitHub Apps. Requires `clientId`. |
| `toolsets` | No | Comma-separated [github-mcp-server toolsets](https://github.com/github/github-mcp-server) to enable, for example `context,repos,issues,pull_requests`. Defaults to the bundled server's default toolsets. |
| `readOnly` | No | `true` starts the server with read tools only; write tools are not registered at all. |
| `toolPolicy` | No | Per-tool approval locks, the same as for any managed server. See [`toolPolicy`](/docs/third-party/claude-desktop/configuration#managedmcpservers). |

In the in-app configuration window, the GitHub form offers the client ID, GitHub Enterprise Server URL, toolsets, and read-only fields; set `scope` through exported JSON or your device-management tool if you need a non-default scope set.
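If you generate the JSON with a script, you can check the field rules from the table before you distribute the entry. This is a sketch: `check_entry` is a hypothetical helper, not the validation Claude Desktop performs, and it covers only the rules that involve `name`, `server`, `host`, `scope`, and `clientId`. The host and client ID are placeholders.

```python
import json
from urllib.parse import urlsplit


def check_entry(entry: dict) -> list:
    """Hypothetical helper: list the field rules that this entry breaks."""
    problems = []
    has_client_id = bool(entry.get("clientId"))
    if not entry.get("name"):
        problems.append("name is required")
    if entry.get("server") != "github":
        problems.append("server must be github")
    if entry.get("host"):
        parts = urlsplit(entry["host"])
        if parts.scheme != "https":
            problems.append("host must use HTTPS")
        if parts.port is not None and not has_client_id:
            problems.append("a host with a port requires clientId")
    if entry.get("scope") and not has_client_id:
        problems.append("scope requires clientId")
    return problems


# Placeholder values for a GitHub Enterprise Server entry.
entry = {
    "name": "GitHub",
    "server": "github",
    "clientId": "OAUTH_APP_CLIENT_ID_FROM_STEP_1",
    "host": "https://github.example.com",
    "scope": "repo read:org",                          # space-separated
    "toolsets": "context,repos,issues,pull_requests",  # comma-separated
}

print(check_entry(entry))  # []
print(json.dumps(entry, indent=2))
```

Note the different separators: `scope` uses spaces and `toolsets` uses commas.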

**3. Allow the required network hosts**

The server and the sign-in flow call GitHub from the device, so in addition to the [base egress hosts](/docs/third-party/claude-desktop/firewall), devices need outbound HTTPS access to:

| Host | Purpose |
| - | - |
| `github.com` | OAuth device-flow sign-in |
| `api.github.com` | GitHub API calls |

In place of these two hosts, GitHub Enterprise Server deployments need access to the instance's own host, and a GitHub Enterprise Cloud tenant on `ghe.com` needs `<tenant>.ghe.com` and `api.<tenant>.ghe.com`. No egress to any Anthropic host is needed for GitHub data.
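A short sketch that derives the GitHub hosts to allow from the entry's `host` value. The function `required_hosts` and the tenant name `example-tenant` are hypothetical, and the result doesn't include the base egress hosts.

```python
from urllib.parse import urlsplit


def required_hosts(host: str = "") -> list:
    """Hypothetical helper: GitHub hosts that devices must reach over HTTPS."""
    if not host:
        # host unset means github.com: sign-in host plus API host.
        return ["github.com", "api.github.com"]
    parts = urlsplit(host)
    if parts.hostname.endswith(".ghe.com"):
        # Enterprise Cloud tenant: the API is on an "api." subdomain.
        return [parts.hostname, f"api.{parts.hostname}"]
    # Enterprise Server: the instance's own host; netloc keeps any port.
    return [parts.netloc]


# "example-tenant" is a hypothetical tenant name.
print(required_hosts("https://example-tenant.ghe.com"))
# ['example-tenant.ghe.com', 'api.example-tenant.ghe.com']
```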

### How users sign in

If the entry has a `clientId`, the first time that a user opens the GitHub connector, Claude Desktop shows a short code and opens GitHub's device-authorization page in the system browser. The user enters the code, reviews the requested access, and approves it. The resulting token is stored encrypted on the device and reused until it is revoked or you change the entry's `name`, `host`, `clientId`, or `scope`. Selecting **Disconnect** in connector settings deletes the token. If GitHub issues expiring tokens to your app, Claude Desktop renews the token without a new sign-in.
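To show why the flow needs only a client ID and no secret, here is a minimal sketch of GitHub's OAuth device flow. It isn't Claude Desktop's implementation: `post_form` and `device_flow` are hypothetical names, and token storage and renewal are left out. The endpoints and error codes are the ones GitHub uses for its device flow; confirm them against GitHub's documentation for your deployment.

```python
import json
import time
from urllib.error import HTTPError
from urllib.parse import urlencode
from urllib.request import Request, urlopen

GRANT_TYPE = "urn:ietf:params:oauth:grant-type:device_code"


def post_form(url: str, fields: dict) -> dict:
    """Hypothetical helper: POST form fields and parse the JSON reply."""
    request = Request(url, data=urlencode(fields).encode(),
                      headers={"Accept": "application/json"})
    try:
        with urlopen(request, timeout=30) as response:
            return json.load(response)
    except HTTPError as err:
        return json.load(err)  # assumption: error replies have a JSON body


def device_flow(client_id, scope, base="https://github.com",
                post=post_form, show=print, sleep=time.sleep):
    """Hypothetical helper: run the device flow and return an access token."""
    # 1. Request a device code and the short code that the user types in.
    code = post(f"{base}/login/device/code",
                {"client_id": client_id, "scope": scope})
    if "error" in code:
        raise RuntimeError(code["error"])
    show(f"Enter {code['user_code']} at {code['verification_uri']}")

    # 2. Poll until the user approves. No client secret is sent.
    interval = code["interval"]
    while True:
        sleep(interval)
        reply = post(f"{base}/login/oauth/access_token",
                     {"client_id": client_id,
                      "device_code": code["device_code"],
                      "grant_type": GRANT_TYPE})
        error = reply.get("error")
        if error is None:
            return reply["access_token"]
        if error == "slow_down":
            interval += 5  # wait five seconds longer between polls
        elif error != "authorization_pending":
            raise RuntimeError(error)  # for example, the code expired
```

Calling `device_flow("OAUTH_APP_CLIENT_ID_FROM_STEP_1", "repo read:org read:user")` with your real client ID is one way to confirm that **Enable Device Flow** is on before you roll the entry out.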

#### Sign in with GitHub CLI

In Claude Desktop 20.10192.0 or later, users sign in with [GitHub CLI](https://cli.github.com/) (`gh`) if the entry has no `clientId`:

1. On the device, the user runs `gh auth login`. For a GitHub Enterprise Server instance or a tenant on `ghe.com`, the user adds `--hostname` and the host's name.
2. The user connects the GitHub connector in Claude Desktop.
3. Claude Desktop asks **Connect with your GitHub CLI sign-in?** and names the GitHub account. The user clicks **Connect**.
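The entry's `host` is a URL, while `--hostname` takes only the host's name. If you generate user instructions from the entry, a sketch like this one (with the hypothetical helper `gh_login_command`) produces the command for step 1:

```python
import shlex
from urllib.parse import urlsplit


def gh_login_command(host: str = "") -> str:
    """Hypothetical helper: the sign-in command for an entry's host value."""
    args = ["gh", "auth", "login"]
    if host:
        parts = urlsplit(host)
        if parts.port is not None:
            # GitHub CLI can't sign in here; the entry needs a clientId.
            raise ValueError("a host with a port requires clientId")
        # Drop the scheme: pass only the host's name.
        args += ["--hostname", parts.hostname]
    return shlex.join(args)


print(gh_login_command())  # gh auth login
print(gh_login_command("https://github.example.com"))
# gh auth login --hostname github.example.com
```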

Claude Desktop saves the user's answer and the name of the account, and reads the token from GitHub CLI each time the connector starts. If GitHub CLI is later signed in to another account, the user connects again. After `gh auth logout`, a running connector keeps its access until the user clicks **Disconnect** or quits Claude Desktop.

### Control what Claude can do

These fields of the entry limit what Claude can do through the local connector, from the broadest to the most specific:

* **`readOnly`** removes every write tool from the server. Claude never sees them.
* **`toolsets`** selects which github-mcp-server tool groups are registered, so you can expose repositories and pull requests without, for example, the Actions tools.
* **`toolPolicy`** locks the [approval state per tool](#approvals-for-github-write-tools).

With an OAuth app's client ID, the default scopes include `repo`, which grants read and write access to the repositories that the user can reach. Don't rely on the scope alone to keep sessions read-only; pair a broad scope with `readOnly` or a restrictive `toolPolicy`. A narrower `scope` list, or a GitHub App with minimal permissions, limits what the token itself can do.
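As a sketch, this script writes an entry that exposes repositories and pull requests for reading only. The client ID is a placeholder, the choice of toolsets is an example, and writing `readOnly` as a JSON boolean is an assumption based on the field table.

```python
import json

read_only_entry = {
    "name": "GitHub",
    "server": "github",
    "clientId": "OAUTH_APP_CLIENT_ID_FROM_STEP_1",  # placeholder
    # scope is unset, so the token gets the default scopes, including repo,
    # which allows writes. The next two fields limit the tools instead.
    "readOnly": True,  # assumption: a JSON boolean; no write tools register
    # Example selection: only these groups register, so no Actions tools.
    "toolsets": "context,repos,pull_requests",
}

print(json.dumps(read_only_entry, indent=2))
```

The token can still write, but the server gives Claude no tool that does.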

### Files from a repository in a project

In Claude Desktop 20.12914.0 or later, users can add files from a GitHub repository to a project, unless you set [`projectCoordinatorEnabled`](/docs/third-party/claude-desktop/configuration#projectcoordinatorenabled) to `true`. With the user's sign-in to this connector, Claude Desktop copies the files to the project's folder on the device. The user gets newer versions with **Sync now**.

Claude Desktop removes the copies the next time that the user opens the project's page or Claude works in the project, in any of these cases:

* The user's account can no longer open the repository.
* The user disconnects GitHub.
* You block `get_file_contents`.

Copies that somebody edited stay. All copies also stay in these cases, even if the user has lost access to the repository:

* The user's GitHub sign-in has expired or is revoked.
* GitHub can't be reached.
* Your GitHub IP allow list refuses the device.

Deleting the project deletes the copies.
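The removal rules can be sketched as a single decision for each copied file. The function `is_copy_removed` and its flags are hypothetical, and the sketch assumes that the conditions under which all copies stay take precedence over every removal trigger. Deleting the project isn't modeled.

```python
def is_copy_removed(*, access_lost=False, disconnected=False, blocked=False,
                    edited=False, sign_in_invalid=False, unreachable=False,
                    ip_refused=False) -> bool:
    """Hypothetical model: is this copy removed at the next project visit?"""
    # Assumption: these conditions override all three removal triggers.
    if sign_in_invalid or unreachable or ip_refused:
        return False
    # Copies that somebody edited stay.
    if edited:
        return False
    return access_lost or disconnected or blocked


print(is_copy_removed(access_lost=True))                        # True
print(is_copy_removed(access_lost=True, sign_in_invalid=True))  # False
```

The second call shows the case to plan for during offboarding: revoking a user's sign-in leaves the copies on the device.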

To stop users from adding repository files to projects, set `get_file_contents` to `"blocked"` in the entry's `toolPolicy`. This setting also keeps Claude from reading files in repositories.
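A minimal sketch that adds this rule to an existing entry. It assumes that `toolPolicy` is an object that maps tool names to approval states; check the [`toolPolicy`](/docs/third-party/claude-desktop/configuration#managedmcpservers) reference for the exact shape. The helper `block_file_reads` is hypothetical.

```python
import json


def block_file_reads(entry: dict) -> dict:
    """Hypothetical helper: return a copy of entry with file reads blocked."""
    # Assumption: toolPolicy maps tool names to states such as "blocked".
    # Merge into the existing rules so that none are lost.
    policy = {**entry.get("toolPolicy", {}), "get_file_contents": "blocked"}
    return {**entry, "toolPolicy": policy}


updated = block_file_reads({"name": "GitHub", "server": "github"})
print(json.dumps(updated["toolPolicy"]))  # {"get_file_contents": "blocked"}
```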

### Approvals for GitHub write tools

To decide when Claude asks before it calls one of the local connector's write tools, set `toolPolicy` in the entry:

* **No policy**: Claude asks the user before each call to a write tool outside Auto mode, and the prompt can offer [an approval for the rest of the task](/docs/third-party/claude-desktop/built-in-connectors#approvals-for-built-in-tools).
* **An `allow` for a wildcard narrower than `"*"`, such as `"issue_*"`**: the rule covers no write tool, so Claude still asks.
* **An `allow` for `"*"`**: the rule doesn't cover seven irreversible tools: `merge_pull_request`, `push_files`, `create_or_update_file`, `delete_file`, `actions_run_trigger`, `pull_request_review_write`, and `delete_repository`. The user can still approve one of them for the rest of a task, unless you set the tool to `ask`.
* **An `allow` by exact name**: in Claude Desktop 19.28495.1 or later, an `allow` that names one of the seven tools exactly takes effect, by [the same rules as for the Microsoft 365 send tools](/docs/third-party/claude-desktop/connectors-m365-local-permissions#approvals-for-send-tools). If you already set such an `allow`, it takes effect as soon as a device updates. To have Claude ask before every call, set the tool to `ask` before devices update.
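For example, this sketch builds a policy that allows tools through `"*"` and sets each of the seven irreversible tools to `ask`. It assumes that `toolPolicy` is an object that maps tool names or wildcards to approval states, and the client ID is a placeholder.

```python
import json

# The seven tools that an allow for "*" doesn't cover.
IRREVERSIBLE_TOOLS = [
    "merge_pull_request",
    "push_files",
    "create_or_update_file",
    "delete_file",
    "actions_run_trigger",
    "pull_request_review_write",
    "delete_repository",
]

# Assumption: toolPolicy maps names or wildcards to approval states.
tool_policy = {"*": "allow"}
# An explicit "ask" removes the option to approve for the rest of a task.
tool_policy.update({tool: "ask" for tool in IRREVERSIBLE_TOOLS})

entry = {
    "name": "GitHub",
    "server": "github",
    "clientId": "OAUTH_APP_CLIENT_ID_FROM_STEP_1",  # placeholder
    "toolPolicy": tool_policy,
}

print(json.dumps(entry, indent=2))
```

Without the seven `ask` rules, Claude still prompts for these tools outside Auto mode, but one approval can cover the rest of the task.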

In Claude Desktop 19.39161.1 or later, a task in Auto mode can call write tools without a prompt, including the irreversible ones. To keep the prompt, follow [Write tools in Auto mode](/docs/third-party/claude-desktop/built-in-connectors#write-tools-in-auto-mode) before devices update.