# Connect to Google Cloud
Source: https://claude.com/docs/third-party/claude-desktop/connectors-google-cloud

Give Claude access to BigQuery and Google's other remote MCP servers with an OAuth client from your own Google Cloud project, set up in the Enterprise Admin Console.

When Claude Desktop is deployed on third-party inference, Claude can work with your organization's data in BigQuery and other Google services through Google's remote MCP servers, such as the BigQuery server at `https://bigquery.googleapis.com/mcp`. The device talks to Google directly: users' Google tokens stay on the device, and no Google data passes through Anthropic's infrastructure.

What Claude reads becomes part of the conversation, which goes to your inference provider. See [Data handling by provider](/docs/third-party/claude-desktop/overview#data-handling-by-provider).

## How the connection works

Google's remote MCP servers don't support dynamic client registration, so you create an OAuth client in your own Google Cloud project. Google's token endpoint requires the client secret even for a client of the **Desktop app** type. Because Google doesn't treat a Desktop-app client secret as confidential, the Enterprise Admin Console stores it with the server entry, as described under [Where the client secret goes](/docs/third-party/claude-desktop/mcp-sign-in#where-the-client-secret-goes). That page also explains each **OAuth** field.
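
To show where the secret is used, here is a minimal sketch of the form body an OAuth client might send to Google's token endpoint after the browser sign-in. It assumes a standard authorization-code exchange with PKCE. The `token_request_body` helper and the `TOKEN_URL` path are assumptions for illustration, not Claude Desktop's own code.

```python
from urllib.parse import urlencode

# Assumption: Google's standard token endpoint on oauth2.googleapis.com.
TOKEN_URL = "https://oauth2.googleapis.com/token"


def token_request_body(code, verifier, redirect_uri, client_id, client_secret):
    """Hypothetical helper: form-encode an authorization-code exchange."""
    return urlencode({
        "grant_type": "authorization_code",
        "code": code,                    # returned by the browser sign-in
        "code_verifier": verifier,       # PKCE verifier (assumed flow)
        "redirect_uri": redirect_uri,    # loopback address on the device
        "client_id": client_id,
        "client_secret": client_secret,  # required even for Desktop-app clients
    })
```

The secret is sent in this exchange rather than in the browser step, which is why an entry without a secret fails only after the browser sign-in succeeds.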

## Set up the BigQuery server

**1. Prepare the Google Cloud project**

In the Google Cloud project that holds your BigQuery data, enable the BigQuery MCP server and grant each user the **MCP Tool User** role (`roles/mcp.toolUser`) together with the BigQuery roles their queries need. Google's [Use the BigQuery MCP server](https://docs.cloud.google.com/bigquery/docs/use-bigquery-mcp) guide covers both.
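
If you grant roles to many users, a short script can print one `gcloud` command per user and role for you to review before running. In this sketch, the two BigQuery roles, the project ID, the email address, and the `grant_commands` helper are assumptions; replace the roles with the ones your users' queries need.

```python
import shlex

ROLES = [
    "roles/mcp.toolUser",         # MCP Tool User, needed by every user
    "roles/bigquery.jobUser",     # assumption: users run query jobs
    "roles/bigquery.dataViewer",  # assumption: read-only access is enough
]


def grant_commands(project_id, emails, roles=ROLES):
    """Hypothetical helper: one project-level IAM binding per user and role."""
    return [
        shlex.join([
            "gcloud", "projects", "add-iam-policy-binding", project_id,
            f"--member=user:{email}", f"--role={role}",
        ])
        for email in emails
        for role in roles
    ]


# Placeholder project and user; the commands are printed, not executed.
for command in grant_commands("my-project", ["ana@example.com"]):
    print(command)
```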

**2. Create a Desktop-app OAuth client in Google Cloud**

If the project has no OAuth consent screen, configure one first in the Google Cloud Console under **APIs & Services → OAuth consent screen**. Choose the **Internal** user type when all users are in your Google Workspace organization. With **External**, add every user as a test user while the app is in testing, or Google blocks their sign-in.

Then open **APIs & Services → Credentials**, choose **Create credentials → OAuth client ID**, and select **Desktop app** as the application type. When Google shows the new client, copy its **Client ID** (ends in `.apps.googleusercontent.com`) and **Client secret** (begins with `GOCSPX-`). You don't need to add redirect URIs, because Desktop-app clients accept loopback redirects automatically.
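
These two patterns make copy mistakes, such as swapped values or stray spaces, easy to catch before you paste the values anywhere. The hypothetical `credential_problems` helper below is a sketch that checks the format only; it can't tell whether the secret belongs to the client.

```python
def credential_problems(client_id, client_secret):
    """Hypothetical helper: list format problems in copied OAuth values."""
    problems = []
    if not client_id.endswith(".apps.googleusercontent.com"):
        problems.append("Client ID should end in .apps.googleusercontent.com")
    if not client_secret.startswith("GOCSPX-"):
        problems.append("Client secret should begin with GOCSPX-")
    # Whitespace anywhere usually comes from copying and pasting.
    if any(ch.isspace() for ch in client_id + client_secret):
        problems.append("Remove spaces or line breaks from the values")
    return problems
```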

**3. Add the server in the Enterprise Admin Console**

In the Enterprise Admin Console ([claude.ai](https://claude.ai) → **Organization settings**), open the **Connectors** page under **Desktop 3P**. Under **Managed MCP servers**, click **Add → Blank** and fill in the entry:

| Field | Value |
| - | - |
| **Name** | `BigQuery` |
| **Transport** | **Streamable HTTP** |
| **URL** | `https://bigquery.googleapis.com/mcp` |
| **OAuth** | **Bring your own client** |
| **Client ID** | The client ID from step 2 |
| **Client secret** | The client secret from step 2 |
| **Authorization server** | `["https://accounts.google.com"]` |

![Managed MCP server entry named BigQuery in the Enterprise Admin Console, with Transport set to Streamable HTTP, the BigQuery MCP URL, OAuth set to Bring your own client, and the Client ID, Client secret, and Authorization server fields filled in.](https://mintcdn.com/claude-ai/l0HgWAJ4dDJ1-I-u/images/third-party/admin-console-managed-mcp-oauth.png?fit=max\&auto=format\&n=l0HgWAJ4dDJ1-I-u\&q=85\&s=efa91a216efb8f99c1e4aefc0ed5b16a)

A BigQuery entry on the Connectors page with OAuth set to Bring your own client.

Click **Save changes**. Users' apps pick up the new entry as described under [Configuration updates](/docs/third-party/claude-desktop/admin-console#configuration-updates). Devices need outbound HTTPS access to `bigquery.googleapis.com`, `accounts.google.com`, and `oauth2.googleapis.com`.
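
To check that network requirement from a device, a rough test is to attempt a TLS handshake with each host. This sketch assumes the device connects directly, without an HTTP proxy; the `can_reach` and `unreachable` helpers are hypothetical.

```python
import socket
import ssl

HOSTS = ["bigquery.googleapis.com", "accounts.google.com", "oauth2.googleapis.com"]


def can_reach(host, port=443, timeout=5):
    """Hypothetical helper: True if a TLS handshake with host succeeds."""
    context = ssl.create_default_context()
    try:
        # Assumption: direct connection; system proxy settings are ignored.
        with socket.create_connection((host, port), timeout=timeout) as sock:
            with context.wrap_socket(sock, server_hostname=host):
                return True
    except OSError:  # DNS, timeout, refused connection, and TLS errors
        return False


def unreachable(hosts=HOSTS):
    """Return the hosts that the device couldn't reach."""
    return [host for host in hosts if not can_reach(host)]
```

Call `unreachable()` on the device; an empty list suggests that all three hosts are reachable.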

If you manage configuration through MDM or a bootstrap server instead, the equivalent [`managedMcpServers`](/docs/third-party/claude-desktop/configuration#managedmcpservers) entry is:

```json
{
  "name": "BigQuery",
  "transport": "http",
  "url": "https://bigquery.googleapis.com/mcp",
  "oauth": {
    "clientId": "CLIENT_ID.apps.googleusercontent.com",
    "clientSecret": "GOCSPX-YOUR_CLIENT_SECRET",
    "authorizationServer": ["https://accounts.google.com"]
  }
}
```
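
If you downloaded the client's JSON file from Google Cloud, you can build this entry from it instead of copying values by hand. This sketch assumes the file keeps `client_id` and `client_secret` under an `installed` key, as Desktop-app client files usually do; `bigquery_entry` and the sample values are hypothetical.

```python
import json


def bigquery_entry(client_json):
    """Hypothetical helper: build the BigQuery entry from client JSON text."""
    # Assumption: Desktop-app credentials sit under the "installed" key.
    client = json.loads(client_json)["installed"]
    return {
        "name": "BigQuery",
        "transport": "http",
        "url": "https://bigquery.googleapis.com/mcp",
        "oauth": {
            "clientId": client["client_id"],
            "clientSecret": client["client_secret"],
            "authorizationServer": ["https://accounts.google.com"],
        },
    }


# Placeholder values standing in for the downloaded file's contents.
sample = json.dumps({"installed": {
    "client_id": "CLIENT_ID.apps.googleusercontent.com",
    "client_secret": "GOCSPX-YOUR_CLIENT_SECRET",
}})
print(json.dumps(bigquery_entry(sample), indent=2))
```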

**4. Have users connect**

Each user opens **Plugins** in Claude Desktop, clicks **Add** next to **BigQuery** under **From your organization**, and approves Google's consent screen in the browser. Claude Desktop asks Google for offline access automatically, so the token refreshes in the background without another sign-in.
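
As a rough picture of what offline access involves, the sketch below builds a simplified consent URL with Google's `access_type=offline` parameter and the body of a later refresh request. The endpoint path, the scope, and both helpers are assumptions, and the `state` and PKCE parameters are left out for brevity; Claude Desktop handles all of this itself and its requests may differ.

```python
from urllib.parse import urlencode

# Assumptions: Google's standard authorization endpoint and the BigQuery scope.
AUTH_URL = "https://accounts.google.com/o/oauth2/v2/auth"
SCOPE = "https://www.googleapis.com/auth/bigquery"


def consent_url(client_id, port):
    """Hypothetical helper: simplified URL of the browser consent screen."""
    query = urlencode({
        "client_id": client_id,
        "redirect_uri": f"http://127.0.0.1:{port}",  # loopback redirect
        "response_type": "code",
        "scope": SCOPE,
        "access_type": "offline",  # requests a refresh token
    })
    return f"{AUTH_URL}?{query}"


def refresh_body(client_id, client_secret, refresh_token):
    """Hypothetical helper: form body that renews the token without a browser."""
    return urlencode({
        "grant_type": "refresh_token",
        "refresh_token": refresh_token,
        "client_id": client_id,
        "client_secret": client_secret,
    })
```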

## Other Google servers

Google's other remote MCP servers take the same **Client ID**, **Client secret**, and **Authorization server** values. For the [Google Workspace servers](https://developers.google.com/workspace/guides/configure-mcp-servers) (Gmail, Drive, Calendar, Docs, Sheets, Slides, and Chat), the linked Google guide lists each server's URL and prerequisites, such as the MCP services and APIs to enable in your Google Cloud project.

For the Workspace servers, also select **Use this client for an AI-powered agent** on the OAuth client, under **Google Auth Platform → Clients** in the Google Cloud Console. Without it, Google's Workspace servers refuse Claude's requests even after the user signs in. If you reuse a client that you created earlier, check that this option is selected there too.
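
Because the OAuth values are shared, entries for several servers differ only in name and URL. This sketch assumes `managedMcpServers` takes a list of entries and that the Workspace servers use the same `http` transport as BigQuery. The Gmail URL is a placeholder to replace with the one from Google's guide, and `managed_entries` is a hypothetical helper.

```python
import json

OAUTH = {
    "clientId": "CLIENT_ID.apps.googleusercontent.com",
    "clientSecret": "GOCSPX-YOUR_CLIENT_SECRET",
    "authorizationServer": ["https://accounts.google.com"],
}

SERVERS = {
    "BigQuery": "https://bigquery.googleapis.com/mcp",
    "Gmail": "GMAIL_URL_FROM_GOOGLE_GUIDE",  # placeholder, not a real URL
}


def managed_entries(servers, oauth):
    """Hypothetical helper: one entry per server, all with the same client."""
    return [
        # Assumption: every server uses the "http" transport.
        {"name": name, "transport": "http", "url": url, "oauth": dict(oauth)}
        for name, url in servers.items()
    ]


# Assumption: managedMcpServers holds a list of entries.
print(json.dumps({"managedMcpServers": managed_entries(SERVERS, OAUTH)}, indent=2))
```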

### Open Gmail attachments

With a `managedMcpServers` entry for Google's Gmail server, Claude can open and save an email's attachments, up to 12 MB each. For this, Claude Desktop adds a `download_gmail_attachment` tool to the server. This feature requires Claude Desktop 19.56994.0 or later.

* **Network**: allow outbound HTTPS from devices to both `gmail.googleapis.com`, where Claude Desktop reads the attachment, and `gmailmcp.googleapis.com`, the server's own host.
* **Google Cloud project**: enable the Gmail API, as [Google's guide to its Workspace servers](https://developers.google.com/workspace/guides/configure-mcp-servers) describes.
* **Tool policy**: your [`toolPolicy`](/docs/third-party/claude-desktop/configuration#tool-permissions-for-managed-mcp-servers) rule for `get_message` also applies to the download. If `download_gmail_attachment` has its own rule, the stricter of the two applies. If your policy sets `"*"` to `"blocked"` and allows tools by name, allow both `get_message` and `download_gmail_attachment`.
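
The tool policy rule can be sketched as a small function. It uses the values `"allow"`, `"ask"`, and `"blocked"`, from least to most strict, and covers the case where `"*"` is `"blocked"`. `download_rule` is a hypothetical model of the behavior described here, not Claude Desktop's code.

```python
# Policy values, ordered from least to most strict.
STRICTNESS = {"allow": 0, "ask": 1, "blocked": 2}


def download_rule(policy):
    """Hypothetical model: effective rule for an attachment download."""
    # With "*" set to "blocked", both tools must be allowed by name.
    fallback = "blocked" if policy.get("*") == "blocked" else None
    rules = [
        policy.get(tool, fallback)
        for tool in ("get_message", "download_gmail_attachment")
    ]
    rules = [rule for rule in rules if rule is not None]
    # The stricter rule wins; None means neither tool has a rule.
    return max(rules, key=STRICTNESS.get, default=None)


print(download_rule({"*": "blocked", "get_message": "allow"}))  # blocked
print(download_rule({
    "*": "blocked",
    "get_message": "allow",
    "download_gmail_attachment": "allow",
}))  # allow
```

In this model, allowing only one of the two tools leaves the other under `"*"`, so the download stays blocked.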

### Send files to Gmail and Google Drive

In Claude Desktop 20.10192.0 or later, Claude can attach files to emails and drafts in Gmail, and upload files to Google Drive. Set [`mcpFileUploadsEnabled`](/docs/third-party/claude-desktop/configuration#mcpfileuploadsenabled) to `true`, which also lets Claude send files to your other managed servers. For size limits and approvals, see [Exchange files with managed servers](/docs/third-party/claude-desktop/managed-mcp-servers#exchange-files-with-managed-servers).
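
Uploads therefore need both the app version and the setting. The setting also doesn't work in a HIPAA-ready organization on the Enterprise Admin Console or in Code sessions on an SSH host, and in Code sessions in WSL it requires Claude Desktop 20.24353.0 or later. A minimal sketch that checks only the version and the setting follows. `mcpFileUploadsEnabled` is set in the managed configuration, outside any server's entry, and versions are dot-separated numbers; `uploads_available` is a hypothetical helper.

```python
MIN_UPLOAD_VERSION = (20, 10192, 0)


def uploads_available(app_version, config):
    """Hypothetical helper: checks only the app version and the setting."""
    # Compare numerically, part by part; string comparison would misorder versions.
    version = tuple(int(part) for part in app_version.split("."))
    # The setting sits outside any server's entry.
    enabled = config.get("mcpFileUploadsEnabled") is True
    return version >= MIN_UPLOAD_VERSION and enabled
```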

## Troubleshoot sign-in errors

These messages appear in `main.log` in the [logs directory](/docs/third-party/claude-desktop/data-storage#where-data-lives) on the user's device.

| Message | Cause | Fix |
| - | - | - |
| `client_secret is missing` after the browser sign-in succeeds | The entry has no **Client secret** | Enter the secret of the client named in **Client ID**, with **Authorization server** set to `["https://accounts.google.com"]` |
| `invalid_client` | The secret doesn't belong to the client named in **Client ID**, or was deleted in Google Cloud | In **APIs & Services → Credentials**, add a new secret to that client and update **Client secret** in the server's entry. Users then sign in to the server again on the **Plugins** page |
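
To find these messages in a long log, a plain substring search may be enough. This sketch assumes the messages appear verbatim in `main.log`; the `diagnose` helper and its short fix summaries are illustrative.

```python
# Short summaries of the fixes in the table.
FIXES = {
    "client_secret is missing": "Enter the client secret in the server's entry.",
    "invalid_client": "Add a new secret to the client and update the entry.",
}


def diagnose(log_text):
    """Hypothetical helper: (line number, message, fix) for each match."""
    return [
        (number, message, fix)
        for number, line in enumerate(log_text.splitlines(), start=1)
        for message, fix in FIXES.items()
        if message in line  # assumption: messages are logged verbatim
    ]
```

Pass it the text of `main.log` from the affected device.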