# Connect to Microsoft 365
Source: https://claude.com/docs/third-party/claude-desktop/connectors-m365

Give Claude access to your organization's Outlook, OneDrive, SharePoint, and Teams data through a connector you register in your own Microsoft Entra tenant.

> [!NOTE]
>
> The remote connector is hosted by Anthropic, so its traffic passes through Anthropic's infrastructure, which is based in the United States. Anthropic does not collect or store any data that transits the server. To keep all Microsoft 365 traffic between the user's device and Microsoft instead, use the [local connector](#local-connector).
>
> What Claude reads becomes part of the conversation, which goes to your inference provider. See [Data handling by provider](/docs/third-party/claude-desktop/overview#data-handling-by-provider).

When Claude Desktop is deployed on third-party inference, Claude can read your organization's Microsoft 365 data (Outlook mail and calendar, OneDrive, SharePoint, and Teams) through a connector registered in your own Microsoft Entra tenant. Two connectors are available: a [remote connector](#remote-connector) hosted by Anthropic and a [local connector](#local-connector) built into the desktop app.

![Diagram of two data paths. With the remote connector, Claude Desktop on the user's device calls a connector service in Anthropic's infrastructure, and that service calls Microsoft 365. With the local connector, Claude Desktop calls Microsoft 365 directly from the device.](https://mintcdn.com/claude-ai/b1TtG5z6RSJKgCt_/images/third-party/diagrams/m365-data-paths.svg?fit=max\&auto=format\&n=b1TtG5z6RSJKgCt_\&q=85\&s=83129311b6075d797cdfd85c69f0c470)

## Choose a connector

Only the local connector supports SharePoint lists, sharing links, HTML pages on SharePoint sites, and OneNote. With either connector, write actions (sending mail, managing drafts and calendar events, working with files, and sending Teams messages) depend on the write scopes approved in Microsoft Entra.

| Consideration | Remote connector | Local connector |
| - | - | - |
| Microsoft 365 data path | Transits Anthropic's infrastructure (no storage) | Stays between the user's device and Microsoft |
| App registrations you own | One desktop client app, plus tenant consent to Anthropic's connector app | One dedicated public client app |
| Token exchange | On-behalf-of exchange in Anthropic's infrastructure | Tokens acquired and stored on the device |
| Allowlisting with Anthropic | Required (two to three business days) | Not needed |
| Device egress | `login.microsoftonline.com` and the connector host | `login.microsoftonline.com`, `graph.microsoft.com`, your tenant's SharePoint and OneDrive hosts, and `*.svc.ms` |
| Device-based Conditional Access | Not supported (the server-side exchange has no device identity) | Supported on managed Windows and Mac devices through brokered sign-in |
| Write actions | Available with [write scopes on the Anthropic connector app](/docs/third-party/claude-desktop/connectors-m365-remote#control-write-actions-on-the-remote-connector) | Available with [write scopes](/docs/third-party/claude-desktop/connectors-m365-local-permissions#grant-write-scopes) |
| US Government clouds | Separate connector deployment; contact your Anthropic representative | Built in; set `azureCloud` for GCC High and DoD |
| Blocking by Microsoft Purview sensitivity label | Follows the labels that a Claude Enterprise organization blocks for your tenant. The local connector's label list doesn't apply. See [Block files and email from Claude by sensitivity label](https://support.claude.com/en/articles/18549037) | [List the labels to block](/docs/third-party/claude-desktop/connectors-m365-local-permissions#block-content-by-sensitivity-label) in the connector's configuration |
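
The hard constraints on this page can be read as a short elimination rule. The following is a minimal sketch of that reasoning, not an Anthropic tool. The `Requirements` fields and the `viable_connectors` function are hypothetical names, and the sketch ignores softer trade-offs such as the allowlisting lead time.

```python
from dataclasses import dataclass


@dataclass(frozen=True)
class Requirements:
    """Hypothetical summary of an organization's constraints."""

    # Microsoft 365 data must not transit Anthropic's infrastructure.
    data_must_bypass_anthropic: bool = False
    # Conditional Access policies require a device identity.
    device_conditional_access: bool = False
    # Users need SharePoint lists, sharing links, HTML pages, or OneNote.
    local_only_content: bool = False
    # The organization must comply with HIPAA.
    hipaa: bool = False
    # Devices are allowed to reach Microsoft Graph directly.
    devices_reach_graph: bool = True


def viable_connectors(req: Requirements) -> list[str]:
    """Return the connectors that no hard constraint rules out."""
    options = []
    remote_ruled_out = (
        req.data_must_bypass_anthropic
        or req.device_conditional_access
        or req.local_only_content
        or req.hipaa
    )
    if not remote_ruled_out:
        options.append("remote")
    # The local connector calls Microsoft 365 from the device itself.
    if req.devices_reach_graph:
        options.append("local")
    return options


print(viable_connectors(Requirements(hipaa=True)))  # ['local']
```

An empty result means the constraints conflict, for example when HIPAA applies but devices can't reach `graph.microsoft.com`.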

## Remote connector

> [!NOTE]
>
> The hosted Microsoft 365 server has not been evaluated for HIPAA compliance. If your organization must comply with HIPAA, use the [local connector](#local-connector) instead. Anthropic's [Business Associate Agreement (BAA)](/docs/third-party/claude-desktop/overview#hipaa) doesn't cover Claude Desktop when it runs on Claude Platform on AWS or on Claude Models on Google Cloud (Anthropic managed), even with HIPAA readiness enabled. Keep protected health information (PHI) out of sessions that use these providers.

To use the remote connector:

* [Set up the remote connector](/docs/third-party/claude-desktop/connectors-m365-remote#set-up-the-remote-connector), [allow its network hosts](/docs/third-party/claude-desktop/connectors-m365-remote#allow-the-required-network-hosts), and [have users sign in](/docs/third-party/claude-desktop/connectors-m365-remote#sign-in-as-a-user)
* [Control write actions](/docs/third-party/claude-desktop/connectors-m365-remote#control-write-actions-on-the-remote-connector) in Microsoft Entra or with `toolPolicy`
* Review [how the connector handles tokens](/docs/third-party/claude-desktop/connectors-m365-remote#how-the-connection-works)
* [Troubleshoot sign-in errors](/docs/third-party/claude-desktop/connectors-m365-remote#troubleshoot-sign-in-errors)
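
The remote connector relies on an on-behalf-of token exchange. As background, here is a minimal sketch of the request shape that the Microsoft identity platform defines for that flow in general. It is not Anthropic's implementation: the function name, the argument values, the `Mail.Read` scope, and the use of a client secret (rather than a certificate) are assumptions for illustration.

```python
from urllib.parse import urlencode


def build_obo_request(
    tenant_id: str,
    client_id: str,
    client_secret: str,
    user_token: str,
    scopes: list[str],
) -> tuple[str, str]:
    """Hypothetical helper: return the token URL and form-encoded body."""
    url = f"https://login.microsoftonline.com/{tenant_id}/oauth2/v2.0/token"
    body = urlencode({
        "grant_type": "urn:ietf:params:oauth:grant-type:jwt-bearer",
        # The middle-tier app authenticates as itself.
        # Assumption: a client secret; a certificate is also possible.
        "client_id": client_id,
        "client_secret": client_secret,
        # The access token the client app obtained for the middle-tier app.
        "assertion": user_token,
        # The downstream permissions requested for the same user.
        "scope": " ".join(scopes),
        "requested_token_use": "on_behalf_of",
    })
    return url, body


# Placeholder values; this builds the request without sending it.
url, body = build_obo_request(
    "tenant-id",
    "app-id",
    "secret",
    "user-token",
    ["https://graph.microsoft.com/Mail.Read"],
)
```

A request like this is sent by the server rather than by the user's device, which is consistent with the remote connector not supporting device-based Conditional Access.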

## Local connector

The local connector runs on each user's device, so no Microsoft 365 data or tokens pass through Anthropic's infrastructure. What Claude reads still becomes part of the conversation, which goes to your inference provider. See [Data handling by provider](/docs/third-party/claude-desktop/overview#data-handling-by-provider).
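
Because each device calls Microsoft directly, it needs egress to the hosts listed in the comparison table. This minimal sketch checks a hostname against that list, assuming the commercial cloud and a hypothetical tenant named `contoso` whose SharePoint and OneDrive hosts follow the usual `<tenant>.sharepoint.com` and `<tenant>-my.sharepoint.com` pattern. It covers connector traffic only, not your inference provider's hosts.

```python
from fnmatch import fnmatchcase


def local_egress_patterns(tenant: str) -> list[str]:
    """Hypothetical helper: host patterns the local connector needs."""
    return [
        "login.microsoftonline.com",
        "graph.microsoft.com",
        # Assumption: default commercial-cloud host naming for the tenant.
        f"{tenant}.sharepoint.com",
        f"{tenant}-my.sharepoint.com",
        "*.svc.ms",
    ]


def is_allowed(host: str, patterns: list[str]) -> bool:
    """Return True if the host matches any pattern, ignoring host case."""
    return any(fnmatchcase(host.lower(), pattern) for pattern in patterns)


patterns = local_egress_patterns("contoso")  # hypothetical tenant name
print(is_allowed("contoso-my.sharepoint.com", patterns))  # True
print(is_allowed("fabrikam.sharepoint.com", patterns))  # False
```

Wildcard semantics vary between proxies and firewalls, so confirm how yours interprets `*.svc.ms`.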

To use the local connector:

* [Set up the local connector](/docs/third-party/claude-desktop/connectors-m365-local#set-up-the-local-connector) with your `tenantId` and `clientId`
* Choose what Claude can [read](/docs/third-party/claude-desktop/connectors-m365-local-permissions#configure-scopes) and [write](/docs/third-party/claude-desktop/connectors-m365-local-permissions#grant-write-scopes) with `scope` and `toolPolicy`
* [Block content by sensitivity label](/docs/third-party/claude-desktop/connectors-m365-local-permissions#block-content-by-sensitivity-label) with `sensitivityLabels`
* Choose [how users sign in](/docs/third-party/claude-desktop/connectors-m365-local#how-users-sign-in) with `microsoftAuthBroker`
* Review [token storage and sign-out](/docs/third-party/claude-desktop/connectors-m365-local#token-storage-and-sign-out), including `continuousAccessEvaluation`
* [Audit tool calls](/docs/third-party/claude-desktop/connectors-m365-local#audit-local-connector-tool-calls)
* [Troubleshoot the local connector](/docs/third-party/claude-desktop/connectors-m365-local#troubleshoot-the-local-connector)
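
Before you roll the configuration out, a quick check can catch a mistyped key or ID. This is a minimal sketch that checks the local connector's entry in `managedMcpServers`, where `name`, `server`, `tenantId` and `clientId` are required and `tenantId` and `clientId` are GUIDs. The `check_config` helper is hypothetical, the key list may be incomplete, and the linked pages define the actual schema and value formats.

```python
import re

GUID = re.compile(r"[0-9a-f]{8}(-[0-9a-f]{4}){3}-[0-9a-f]{12}", re.IGNORECASE)

REQUIRED = ("name", "server", "tenantId", "clientId")
GUID_KEYS = ("tenantId", "clientId")
# Fields of the local connector's entry; the real schema may have more.
KNOWN = set(REQUIRED) | {
    "scope",
    "toolPolicy",
    "sensitivityLabels",
    "continuousAccessEvaluation",
    "azureCloud",
}


def check_config(config: dict) -> list[str]:
    """Hypothetical preflight check: return a list of likely problems."""
    problems = []
    for key in REQUIRED:
        if key not in config:
            problems.append(f"missing {key}")
        elif key in GUID_KEYS and not GUID.fullmatch(str(config[key])):
            # Both IDs are given in GUID form.
            problems.append(f"{key} is not a GUID")
    # Unrecognized keys are often capitalization mistakes.
    for key in sorted(set(config) - KNOWN):
        problems.append(f"unrecognized key: {key}")
    return problems


placeholder = "00000000-0000-0000-0000-000000000000"
print(check_config({
    "name": "Microsoft 365",
    "server": "microsoft365",
    "tenantId": placeholder,
    "clientID": placeholder,
}))
# ['missing clientId', 'unrecognized key: clientID']
```

The check deliberately leaves the optional values alone, since their formats are documented on the linked pages.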