# Local Microsoft 365 connector
Source: https://claude.com/docs/third-party/claude-desktop/connectors-m365-local

Set up the Microsoft 365 connector built into Claude Desktop on 3P, and troubleshoot sign-in. The connector calls Microsoft directly from each user's device.

The local connector is a Microsoft 365 server that Claude Desktop runs as a local process on each user's device. The user signs in to Microsoft Entra on the device, and the server calls Microsoft Graph directly from the device. No Microsoft 365 data or tokens pass through Anthropic's infrastructure.

What Claude reads becomes part of the conversation, which goes to your inference provider. See [Data handling by provider](/docs/third-party/claude-desktop/overview#data-handling-by-provider).

The server is part of the app, so nothing else needs to be installed on the device. It activates only from managed configuration; users cannot add it themselves. To compare the local and remote connectors, see [Choose a connector](/docs/third-party/claude-desktop/connectors-m365#choose-a-connector).

## Set up the local connector

**1. Register a public client app for local mode**

> [!WARNING]
>
> Do not reuse the desktop client app you registered for the remote connector. That app is consented only for the connector's own scope, so its tokens can reach nothing but the connector service. The local-mode app needs Microsoft Graph permissions directly, and adding those to the remote connector app's client ID would let any token issued for that client ID read Microsoft 365 data directly, tenant-wide. Register a separate app dedicated to local mode.

You can register the app with one command. The Enterprise Admin Console shows the command, and so does the in-app configuration window in Claude Desktop 20.24353.0 or later. Start the connector's entry as step 2 describes, and set **Tenant ID**, **Access**, and **Azure cloud**. Then open **Create the Microsoft Entra app with a command** under **Client ID**, and run the command in Azure Cloud Shell (Bash) as a Microsoft Entra administrator. The command registers the app, approves its permissions for everyone in your organization, and prints the tenant ID and the client ID. You still need to apply the Conditional Access policy against device-code phishing, which item 3 of the following list describes.

To register the app without the command:

1. In **Entra admin center → App registrations → New registration**, set **Name** to `Claude Desktop M365 Local` (or your preferred name) and set **Supported account types** to *Accounts in this organizational directory only*.
2. Under **Authentication**, add the redirect URIs:
   * **For browser sign-in**: open the **Redirect URI configuration** tab and select **Add redirect URI** (on older versions of the portal, **+ Add a platform**). Choose the **Mobile and desktop applications** card (the Windows, UWP, and Console card, not the iOS / macOS card). Leave the suggested redirect URIs unchecked, enter `http://localhost` in the **Custom redirect URIs** box, and select **Configure**. During browser sign-in, Microsoft Entra redirects to a listener on the device itself, so the response never leaves the machine.
   * **For brokered sign-in on managed devices**: also add the broker redirect URI for each operating system that you deploy to, listed under [Register the Entra ID application](/docs/third-party/claude-desktop/entra-broker#register-the-entra-id-application). On the **Mobile and desktop applications** section that now appears, select **Edit** (on older versions of the portal, use the **Add URI** row), add the URI, and select **Save** at the top. Microsoft Entra may then display the `msauth` URI under a separate **iOS / macOS** section. That placement is expected.
3. Under **Authentication**, set **Allow public client flows** to **Yes**, and select **Save**. The control is on the **Settings** tab under **Web and SPA settings** (on older versions of the portal, under **Advanced settings**). If it is set to **No**, brokered silent token acquisition fails with `AADSTS7000218`.

   To prevent device-code phishing, apply a tenant Conditional Access policy that blocks the device-code authentication flow. Scope the policy to All resources, not to this registration.
4. Under **API permissions → Add a permission → Microsoft Graph → Delegated permissions**, add the scopes the connector will request, then select **Grant admin consent for \{your organization}**. The [default scopes](/docs/third-party/claude-desktop/connectors-m365-local-permissions#configure-scopes) are `User.Read`, `Mail.Read`, `Mail.Read.Shared`, `Calendars.Read`, `Calendars.Read.Shared`, `Files.Read.All`, `Sites.Read.All`, `Chat.Read`, `OnlineMeetings.Read`, and `offline_access`.
5. Note the **Application (client) ID** and **Directory (tenant) ID** from the overview page.
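
To double-check items 1 to 3 of the list above, you can inspect the registration as JSON. The sketch below assumes the Microsoft Graph `application` format (for example, the output of `az ad app show --id <client ID>`), where those portal settings map to `signInAudience`, `publicClient.redirectUris`, and `isFallbackPublicClient`. The `check_registration` helper and the sample values are hypothetical.

```python
def check_registration(app: dict, broker_uris: list[str]) -> list[str]:
    """Hypothetical helper: list the problems found in an app registration."""
    problems = []

    # Item 1: "Accounts in this organizational directory only".
    if app.get("signInAudience") != "AzureADMyOrg":
        problems.append("not limited to this directory")

    # Item 2: every URI belongs under the public client platform, not Web.
    public_uris = (app.get("publicClient") or {}).get("redirectUris", [])
    web_uris = (app.get("web") or {}).get("redirectUris", [])
    for uri in ["http://localhost", *broker_uris]:
        if uri not in public_uris:
            reason = "registered under Web" if uri in web_uris else "missing"
            problems.append(f"{uri}: {reason}")

    # Item 3: "Allow public client flows" must be Yes.
    if app.get("isFallbackPublicClient") is not True:
        problems.append("public client flows are not allowed")

    return problems


# Made-up registration with the localhost URI on the wrong platform.
sample_app = {
    "signInAudience": "AzureADMyOrg",
    "publicClient": {"redirectUris": ["msauth.com.anthropic.claudefordesktop://auth"]},
    "web": {"redirectUris": ["http://localhost"]},
    "isFallbackPublicClient": True,
}
print(check_registration(sample_app, ["msauth.com.anthropic.claudefordesktop://auth"]))
# ['http://localhost: registered under Web']
```

The sketch doesn't check API permissions, admin consent, or the Conditional Access policy, so confirm those in the Entra admin center.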

**2. Configure Claude Desktop**

Add a server in the admin console or in the app:

* **[Enterprise Admin Console](/docs/third-party/claude-desktop/admin-console)**: go to **Organization settings > Desktop 3P > Connectors**. Under **Managed MCP servers**, select **Add**.
* **[In-app configuration window](/docs/third-party/claude-desktop/in-app-configuration)**: open **Connectors** and select **Add server**.

Choose **Microsoft 365** under **Built-in servers**, and enter these values:

| Field | Value |
| - | - |
| Tenant ID | Your Directory (tenant) ID |
| Client ID | The Application (client) ID from step 1 |
| Azure cloud | `global` (default), `us-gov-high`, or `us-gov-dod` |
| Access | Leave empty for standard read access, or list scopes explicitly (see [Configure scopes](/docs/third-party/claude-desktop/connectors-m365-local-permissions#configure-scopes)) |
| Sensitivity labels | Leave empty, or list the labels to block (see [Block content by sensitivity label](/docs/third-party/claude-desktop/connectors-m365-local-permissions#block-content-by-sensitivity-label)) |

In the admin console, select **Save changes**, which deploys the configuration. In the configuration window, select **Test this connection** to verify that the server starts and lists its tools, select **Save Changes**, then deploy the configuration through your device-management tool.

In Claude Desktop 20.3155.0 or later, you can also select **Test permissions** in the configuration window and sign in to Microsoft. The test lists each permission that isn't approved yet, with the tools that can't work without it. In Claude Desktop 20.10192.0 or later, the test also works on a device that gets the entry from the Enterprise Admin Console or your device management. If you open Microsoft's approval page from the link in the test's result and then return to the window, the window checks the permissions again by itself.

If you manage configuration through JSON or a plist directly, add an entry to [`managedMcpServers`](/docs/third-party/claude-desktop/configuration#managedmcpservers) with the `server` field set to `microsoft365`:

```json
{
  "name": "Microsoft 365",
  "server": "microsoft365",
  "tenantId": "DIRECTORY_TENANT_ID",
  "clientId": "APPLICATION_CLIENT_ID_FROM_STEP_1"
}
```

For the optional fields, see [Local connector fields](#local-connector-fields).
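
If you generate the configuration with a script, a minimal sketch might look like the following. It assumes that `managedMcpServers` is a top-level JSON array of entries; check the key's reference entry for the exact shape your deployment method expects. The `m365_entry` helper and the narrowed scope list are illustrative.

```python
import json


def m365_entry(tenant_id: str, client_id: str, **optional: str) -> dict:
    """Hypothetical helper: build one local connector entry."""
    entry = {
        "name": "Microsoft 365",
        "server": "microsoft365",
        "tenantId": tenant_id,
        "clientId": client_id,
    }
    entry.update(optional)  # optional fields such as azureCloud or scope
    return entry


# Assumption: managedMcpServers is a top-level array of entries.
config = {
    "managedMcpServers": [
        m365_entry(
            "DIRECTORY_TENANT_ID",
            "APPLICATION_CLIENT_ID_FROM_STEP_1",
            azureCloud="us-gov-high",
            # scope is one space-separated string, not an array.
            scope=" ".join(["User.Read", "Mail.Read", "offline_access"]),
        )
    ]
}
print(json.dumps(config, indent=2))
```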

**3. Allow the required network hosts for local mode**

The local connector calls Microsoft directly from the device, so in addition to the [base egress hosts](/docs/third-party/claude-desktop/firewall), devices need outbound HTTPS access to:

| Host | Purpose |
| - | - |
| `login.microsoftonline.com` | Microsoft Entra sign-in |
| `graph.microsoft.com` | Microsoft Graph data APIs |
| Your tenant's SharePoint and OneDrive hosts | Downloads of OneDrive and SharePoint files |
| `*.svc.ms` | PDF versions of Office documents, such as Word and PowerPoint files |

To fetch a PDF version, the connector follows a Microsoft Graph redirect to a host that Microsoft chooses. On a commercial tenant, that host is under `*.svc.ms`. Allow `*.svc.ms` on every cloud, because Microsoft lists it with the SharePoint and OneDrive endpoints for [commercial and GCC](https://learn.microsoft.com/en-us/microsoft-365/enterprise/urls-and-ip-address-ranges), [GCC High](https://learn.microsoft.com/en-us/microsoft-365/enterprise/microsoft-365-u-s-government-gcc-high-endpoints), and [DoD](https://learn.microsoft.com/en-us/microsoft-365/enterprise/microsoft-365-u-s-government-dod-endpoints) tenants.

GCC High and DoD deployments use `login.microsoftonline.us` and `graph.microsoft.us` (or `dod-graph.microsoft.us` for `us-gov-dod`) instead of `login.microsoftonline.com` and `graph.microsoft.com`, matching the `azureCloud` setting. For a Microsoft 365 GCC tenant, leave `azureCloud` at `global`. No egress to any Anthropic host is needed for Microsoft 365 data with the local connector.
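
As a sketch, the host rules above can be turned into an allowlist for a given `azureCloud` value. The `extra_egress_hosts` helper is hypothetical, and the `contoso` SharePoint and OneDrive hosts are placeholders for your tenant's own.

```python
# Sign-in host and Graph host for each azureCloud value.
CLOUD_HOSTS = {
    "global": ("login.microsoftonline.com", "graph.microsoft.com"),  # includes GCC
    "us-gov-high": ("login.microsoftonline.us", "graph.microsoft.us"),
    "us-gov-dod": ("login.microsoftonline.us", "dod-graph.microsoft.us"),
}


def extra_egress_hosts(azure_cloud: str, tenant_file_hosts: list[str]) -> list[str]:
    """Hypothetical helper: hosts to allow on top of the base egress hosts."""
    login_host, graph_host = CLOUD_HOSTS[azure_cloud]
    # *.svc.ms is allowed on every cloud.
    return [login_host, graph_host, *tenant_file_hosts, "*.svc.ms"]


# Placeholder tenant hosts; replace them with your own.
tenant_hosts = ["contoso.sharepoint.com", "contoso-my.sharepoint.com"]
for host in extra_egress_hosts("global", tenant_hosts):
    print(host)
```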

### Local connector fields

The local connector's entry in `managedMcpServers` takes these fields:

| Field | Required | Description |
| - | - | - |
| `name` | Yes | Unique display name, shown to users in connector settings. |
| `server` | Yes | Must be `microsoft365`. An entry that mixes `server` with `url`, `transport`, or `command` is rejected. |
| `clientId` | Yes | The Application (client) ID of the local-mode app from [step 1](#set-up-the-local-connector). |
| `tenantId` | Yes | Your Directory (tenant) ID. |
| `azureCloud` | No | `global` (default), `us-gov-high`, or `us-gov-dod`. Selects the Microsoft Entra and Microsoft Graph hosts for GCC High and DoD. |
| `continuousAccessEvaluation` | No | `enabled` (default) or `disabled`. Sets how long the connector's Microsoft Graph tokens live and how fast you can revoke them. See [Token lifetime and revocation](#token-lifetime-and-revocation). |
| `scope` | No | Space-separated delegated Graph scopes to request instead of the default read set. The app rejects an entry that has a `scopes` array, so write the scopes as one string. See [Configure scopes](/docs/third-party/claude-desktop/connectors-m365-local-permissions#configure-scopes). |
| `sensitivityLabels` | No | The Microsoft Purview sensitivity labels that the connector blocks. See [Block content by sensitivity label](/docs/third-party/claude-desktop/connectors-m365-local-permissions#block-content-by-sensitivity-label). |
| `toolPolicy` | No | Per-tool approval locks, the same as for any managed server. See [`toolPolicy`](/docs/third-party/claude-desktop/configuration#managedmcpservers). |
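
A quick lint against the rules in this table can catch mistakes before you deploy. The `lint_entry` helper below is hypothetical and is not the app's own validation. It doesn't check scope names, `sensitivityLabels`, or `toolPolicy`.

```python
REQUIRED = ("name", "server", "clientId", "tenantId")
CONFLICTING = ("url", "transport", "command")  # can't be mixed with `server`
CHOICES = {
    "azureCloud": ("global", "us-gov-high", "us-gov-dod"),
    "continuousAccessEvaluation": ("enabled", "disabled"),
}


def lint_entry(entry: dict) -> list[str]:
    """Hypothetical helper: list the rule violations in one entry."""
    problems = [f"missing {key}" for key in REQUIRED if not entry.get(key)]
    if entry.get("server") and entry["server"] != "microsoft365":
        problems.append("server must be microsoft365")
    problems += [f"remove {key}" for key in CONFLICTING if key in entry]
    if "scopes" in entry:
        problems.append("replace scopes with a space-separated scope string")
    if "scope" in entry and not isinstance(entry["scope"], str):
        problems.append("scope must be one string")
    for key, allowed in CHOICES.items():
        if key in entry and entry[key] not in allowed:
            problems.append(f"{key} must be one of {', '.join(allowed)}")
    return problems


broken_entry = {
    "name": "Microsoft 365",
    "server": "microsoft365",
    "tenantId": "DIRECTORY_TENANT_ID",
    "scopes": ["User.Read"],
}
print(lint_entry(broken_entry))
# ['missing clientId', 'replace scopes with a space-separated scope string']
```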

## How users sign in

After the configuration is deployed, the connector appears on the **Plugins** page in Claude Desktop, under **From your organization**. Sign-in starts when the user selects **Add** there.

On Windows and macOS, sign-in goes through the [OS identity broker](/docs/third-party/claude-desktop/entra-broker) when the device is set up for it. Brokered sign-in shows a system account picker, and its tokens carry the device identity claim that device-based Conditional Access policies (such as *Require compliant device*) evaluate.

When the broker is unavailable, sign-in opens the system browser instead. Device-based policies block a browser sign-in unless the [browser itself provides the device identity](/docs/third-party/claude-desktop/entra-broker#why-use-the-broker).

### Set up brokered sign-in

Make sure that each device meets the requirements under [Prepare devices](/docs/third-party/claude-desktop/entra-broker#prepare-devices), and that the local-mode app has the broker redirect URI for each operating system you deploy to, listed under [Register the Entra ID application](/docs/third-party/claude-desktop/entra-broker#register-the-entra-id-application). If the app registration also lists `msauth.com.anthropic.claudefordesktop.helper://auth`, remove that entry. Claude Desktop does not use it.

The [`microsoftAuthBroker`](/docs/third-party/claude-desktop/configuration#microsoftauthbroker) configuration key controls whether sign-in uses the broker or the browser:

* **`auto` (default)**: uses the broker where it is available and the browser otherwise.
* **`disabled`**: always uses the browser.
* **`required`**: never opens the browser, so sign-in fails when the broker is unavailable and the refresh token stays with the broker. Set `required` only after every device that receives the configuration is on Claude Desktop 1.49585.0 or later, because earlier versions read `required` as `disabled` and fall back to browser-only sign-in. Linux has no broker, so `required` is not supported there.
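
The three values can be sketched as a decision function, which shows why the app version matters for `required`. This is a model of the behavior described above, not the app's code; the `sign_in_path` helper, its return values, and the numeric version comparison are assumptions.

```python
REQUIRED_SINCE = (1, 49585, 0)  # first version that understands `required`


def sign_in_path(mode: str, broker_available: bool, version: str) -> str:
    """Hypothetical model for Windows and macOS: "broker", "browser", or "fail"."""
    # Assumption: versions compare numerically, part by part.
    parsed = tuple(int(part) for part in version.split("."))
    if mode == "required" and parsed < REQUIRED_SINCE:
        mode = "disabled"  # earlier versions read `required` as `disabled`

    if mode == "disabled":
        return "browser"
    if broker_available:
        return "broker"
    # No broker: `auto` opens the browser, and `required` stops.
    return "fail" if mode == "required" else "browser"


print(sign_in_path("required", True, "1.49585.0"))   # broker
print(sign_in_path("required", False, "1.49585.0"))  # fail
print(sign_in_path("required", True, "1.9.0"))       # browser (made-up older version)
```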

To skip the account picker and use the work account already signed in to Windows, set [`microsoftAuthDefaultAccount`](/docs/third-party/claude-desktop/configuration#microsoftauthdefaultaccount) to `enabled`. See the key's reference entry for the requirements and the cases where users still get the picker.

### When brokered sign-in fails

When `microsoftAuthBroker` is `auto` and a brokered attempt fails with an error that the broker cannot recover from, the connector falls back to the system browser and stays on the browser flow until Claude Desktop restarts. On tenants that require a compliant device, tool calls then fail with `AADSTS53003`, unless the browser itself carries the device identity. Fix the broker requirement that caused the fallback, then restart the app.

The connector's log file records a fallback as a `local_auth_broker_fallback` event. A user canceling the broker dialog doesn't trigger the fallback. Other cases differ by operating system:

* **On macOS**: the connector also falls back if the broker rejects the app's sign-in request. A fallback most often comes from a missing broker redirect URI or a missing Extensible SSO configuration profile.
* **On Windows**: a missing broker redirect URI does not trigger the fallback. The broker shows Entra error `AADSTS50011` in its own sign-in dialog, and closing that dialog counts as canceling, so every sign-in attempt ends at the same error until you register the broker redirect URI. Setting `microsoftAuthBroker` to `disabled` uses the browser instead, but device-based Conditional Access policies block those tokens unless the browser provides the device identity.
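
To confirm that a device fell back to the browser, you can search the connector's log file for the event name. This sketch assumes only that the name appears verbatim in a log line; the `find_fallbacks` helper is hypothetical.

```python
from pathlib import Path

EVENT = "local_auth_broker_fallback"


def find_fallbacks(log_path: Path) -> list[tuple[int, str]]:
    """Hypothetical helper: return (line number, text) for each fallback event."""
    # Assumption: the event name appears verbatim in the line that records it.
    with log_path.open(encoding="utf-8", errors="replace") as log:
        return [
            (number, line.rstrip("\n"))
            for number, line in enumerate(log, start=1)
            if EVENT in line
        ]
```

Pass it the path to `mcp-server-office365-builtin.log`. An empty result doesn't prove that the broker is set up correctly: on Windows, a missing broker redirect URI produces no fallback event.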

## Token storage and sign-out

The connector's Entra tokens are stored on the device, encrypted by Claude Desktop using the operating system's secure storage. Each configured entry has its own token store, and tokens persist across app restarts so users are not asked to sign in again each session.

Selecting **Disconnect** in the menu on the connector's row signs the user out and deletes the connector's stored tokens. If the user signed in through the broker, the operating system manages the device's work or school account, and the account remains after **Disconnect**. To end the user's sign-in in that case, remove the account in Windows Settings (**Accounts → Access work or school**) or macOS Company Portal, or revoke the user's sessions in Entra.
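
One way to revoke a user's sessions from a script is Microsoft Graph's `revokeSignInSessions` action. The sketch below only builds the request. It assumes that you already hold an administrator's access token with permission to call that action, obtained outside the connector; the helper name, user, and token are placeholders.

```python
from urllib.parse import quote
from urllib.request import Request


def build_revoke_request(
    user: str, admin_token: str, graph_host: str = "graph.microsoft.com"
) -> Request:
    """Hypothetical helper: build, but don't send, the revocation request."""
    url = f"https://{graph_host}/v1.0/users/{quote(user, safe='@')}/revokeSignInSessions"
    return Request(
        url,
        data=b"",  # the action takes no request body
        method="POST",
        headers={
            "Authorization": f"Bearer {admin_token}",
            "Content-Type": "application/json",
        },
    )


# Placeholder user and token.
request = build_revoke_request("user@example.com", "ADMIN_ACCESS_TOKEN")
print(request.get_method(), request.full_url)
```

To send it, pass the request to `urllib.request.urlopen`. On GCC High or DoD, set `graph_host` to your cloud's Microsoft Graph host.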

### Token lifetime and revocation

The entry's `continuousAccessEvaluation` field sets how long Microsoft Graph tokens live and how fast you can revoke them:

* **`enabled` (default)**: the connector requests Continuous Access Evaluation-capable Microsoft Graph tokens, which live up to about 28 hours. These tokens stop working within minutes after an administrator revokes the user's sessions or disables the account in Entra. Where your tenant enforces an IP named-location or Global Secure Access compliant-network Conditional Access policy, they also stop working when they are used from outside that network.
* **`disabled`**: the connector keeps standard one-hour tokens. Revocation takes effect once the current one-hour access token expires.

The field requires Claude Desktop 1.49585.0 or later. Earlier versions ignore the field and request standard one-hour tokens, so revocation takes effect once the current token expires.

A change to the field applies to tokens issued after the connector next starts, and users must sign in again. In versions before Claude Desktop 4.29.0, users aren't asked to sign in again, so an already-issued token stays in use until it expires. To sign in again immediately on those versions, select **Disconnect**, then **Connect**.
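
As a rough model, the sketch below estimates how long a token keeps working after an administrator revokes the user's sessions. The helper, the sample times, and the numeric version comparison are assumptions. It returns `None` for Continuous Access Evaluation tokens, because those stop working within minutes rather than at a fixed time.

```python
from datetime import datetime, timedelta
from typing import Optional

FIELD_SINCE = (1, 49585, 0)  # earlier versions ignore the field
STANDARD_LIFETIME = timedelta(hours=1)


def time_left_after_revocation(
    setting: str, version: str, issued_at: datetime, revoked_at: datetime
) -> Optional[timedelta]:
    """Hypothetical model: remaining token life, or None for "within minutes"."""
    # Assumption: versions compare numerically, part by part.
    parsed = tuple(int(part) for part in version.split("."))
    if setting == "enabled" and parsed >= FIELD_SINCE:
        return None
    # A standard token works until it expires, whenever it was revoked.
    return max(issued_at + STANDARD_LIFETIME - revoked_at, timedelta(0))


# Made-up times: issued at 09:00, revoked at 09:10.
issued, revoked = datetime(2025, 1, 6, 9, 0), datetime(2025, 1, 6, 9, 10)
print(time_left_after_revocation("disabled", "1.49585.0", issued, revoked))  # 0:50:00
print(time_left_after_revocation("enabled", "1.49585.0", issued, revoked))   # None
```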

## Audit local connector tool calls

Claude Desktop records each approved tool call to the local Microsoft 365 connector as a `builtin_m365_call` event, and sends it to your [OTLP collector](/docs/third-party/claude-desktop/telemetry-export) under the `service.name` value `claude-desktop`.

To receive the event, set [`otlpDesktopLogLevel`](/docs/third-party/claude-desktop/configuration#otlpdesktoploglevel) to `info` or `debug` (the default is `error`), then in your collector keep the log records whose body is `builtin_m365_call`. Each record identifies the user as described under [User attribution](/docs/third-party/claude-desktop/telemetry-export#user-attribution).

Regardless of the [`otlpContentCapture`](/docs/third-party/claude-desktop/telemetry-export#content-capture) setting, the event carries the tool's name but not its arguments or the text of its result. The event's attributes include:

* **`m365_tool`**: the tool's name, such as `outlook_email_search`
* **`status`**: `ok`, `error`, or `cancelled`, or, when no tool ran, `user_disconnected` (the user isn't signed in to the connector) or `respawn_failed` (the app couldn't start or reach the connector)
* **`is_write`**: `false` when the app confirms that the tool only reads, otherwise `true`

Because `true` doesn't prove a write, compare `m365_tool` with the [read and search tools](/docs/third-party/claude-desktop/connectors-m365-local-permissions#read-and-search-tools), and count every other tool as a write.
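
A minimal sketch of that count follows. It assumes that your collector exports each log record as an object with `body` and `attributes` keys; adjust this to your export format. `READ_TOOLS` holds only the one tool named on this page, so fill in the rest from the linked list. The helper, the sample records, and `example_write_tool` are hypothetical.

```python
from collections import Counter

# Incomplete on purpose: add the other read and search tools.
READ_TOOLS = {"outlook_email_search"}
NO_TOOL_RAN = {"user_disconnected", "respawn_failed"}


def count_writes(records: list[dict]) -> Counter:
    """Hypothetical helper: count calls per tool that isn't a known read tool."""
    writes = Counter()
    for record in records:
        if record.get("body") != "builtin_m365_call":
            continue
        attrs = record["attributes"]  # assumption: a flat key-value mapping
        if attrs["status"] in NO_TOOL_RAN:
            continue
        # Classify by tool name, because is_write=true doesn't prove a write.
        if attrs["m365_tool"] not in READ_TOOLS:
            writes[attrs["m365_tool"]] += 1
    return writes


def call(tool: str, status: str) -> dict:
    """Build a made-up record."""
    return {"body": "builtin_m365_call", "attributes": {"m365_tool": tool, "status": status}}


records = [
    call("outlook_email_search", "ok"),
    call("example_write_tool", "ok"),
    call("example_write_tool", "user_disconnected"),
]
print(dict(count_writes(records)))  # {'example_write_tool': 1}
```

Calls with `error` or `cancelled` status are still counted, on the cautious assumption that the tool may have started before it stopped.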

A call that the user declines produces no `builtin_m365_call` event. It appears in the session's telemetry as a [`tool_decision`](/docs/cowork/monitoring#tool-decision-event) event with `decision` set to `reject`.

## Troubleshoot the local connector

The connector writes its sign-in and Microsoft Graph errors to its own log file, `mcp-server-office365-builtin.log`, in the Claude Desktop logs directory (`~/Library/Logs/Claude-3p/` on macOS, `%LOCALAPPDATA%\Claude-3p\logs\` on Windows, `~/.config/Claude-3p/logs/` on Linux). Configuration parsing and connection lifecycle messages appear in `main.log` in the same directory.
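
For a support script that runs on all three operating systems, the paths can be resolved as in this sketch. The `logs_dir` helper is hypothetical, and it assumes that the script runs as the affected user.

```python
import os
import sys
from pathlib import Path


def logs_dir(platform: str = sys.platform) -> Path:
    """Hypothetical helper: the Claude Desktop logs directory for the current user."""
    if platform == "darwin":
        return Path.home() / "Library" / "Logs" / "Claude-3p"
    if platform == "win32":
        return Path(os.environ["LOCALAPPDATA"]) / "Claude-3p" / "logs"
    # Assumption: any other platform is Linux.
    return Path.home() / ".config" / "Claude-3p" / "logs"


for name in ("mcp-server-office365-builtin.log", "main.log"):
    path = logs_dir() / name
    print(path, "found" if path.exists() else "not found")
```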

### Sign-in errors

Step numbers refer to [Set up the local connector](#set-up-the-local-connector).

| Symptom | Cause | Fix |
| - | - | - |
| Sign-in opens the browser on a managed device where the broker was expected | macOS: Company Portal is not installed, the SSO configuration profile is not deployed, or the broker redirect URI is not registered. Windows: the device is not Entra-joined or Entra-registered, or `microsoftAuthBroker` is set to `disabled` | Re-check the requirements under [Set up brokered sign-in](#set-up-brokered-sign-in) |
| "Couldn’t reach login.microsoftonline.com through your organization’s proxy" | The proxy that your `egressProxyPacUrl` script names for that host is unreachable, blocks the host, requires a sign-in, or presents a certificate that the connector doesn't trust | Correct the problem at the proxy, or [have the script bypass the proxy](/docs/third-party/claude-desktop/network-proxy#when-a-pinned-proxy-fails) |
| `AADSTS50011` redirect mismatch | The redirect URI named in the error message (`http://localhost` for browser sign-in, or the platform's broker redirect URI for brokered sign-in) is missing from the local-mode app registration, was entered with a different value, or was added under *Web* instead of *Mobile and desktop applications* | Add or correct that URI under *Mobile and desktop applications* (step 1.2) |
| `AADSTS900971` no reply address provided | The macOS broker redirect URI is not registered on the local-mode app | Register `msauth.com.anthropic.claudefordesktop://auth` as described in step 1.2 (after you save, it appears under the **iOS / macOS** section) |
| `AADSTS65001` admin consent required | Graph delegated permissions were not admin-consented | Re-check step 1.4 |
| `AADSTS53003` blocked by Conditional Access | A device-compliance policy is evaluating a sign-in that carries no device claim | Meet the brokered sign-in requirements for the platform, then restart Claude Desktop |
| `AADSTS7000218` request body must contain client_assertion or client_secret | **Allow public client flows** is set to No on the local-mode app registration, so brokered token requests are classified as confidential | Set **Allow public client flows** to **Yes** (step 1.3) |
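
To triage a log excerpt quickly, you can match its `AADSTS` codes against the table above. This sketch assumes that the codes appear verbatim in the text; the `triage` helper and the sample text are hypothetical.

```python
import re

FIXES = {
    "AADSTS50011": "Add or correct the redirect URI (step 1.2)",
    "AADSTS900971": "Register the macOS broker redirect URI (step 1.2)",
    "AADSTS65001": "Grant admin consent (step 1.4)",
    "AADSTS53003": "Meet the brokered sign-in requirements, then restart",
    "AADSTS7000218": "Allow public client flows (step 1.3)",
}


def triage(log_text: str) -> dict[str, str]:
    """Hypothetical helper: map each distinct AADSTS code found to its fix."""
    # \d+ captures the whole number, so a longer code can't match a shorter key.
    codes = re.findall(r"AADSTS\d+", log_text)
    return {code: FIXES.get(code, "Not listed on this page") for code in codes}


# Made-up text, not the connector's real log format.
print(triage("sign-in failed: AADSTS65001"))
# {'AADSTS65001': 'Grant admin consent (step 1.4)'}
```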

### Connector and tool errors

If a sensitivity label list blocks too much or too little, see [Troubleshoot label blocking](/docs/third-party/claude-desktop/connectors-m365-local-permissions#troubleshoot-label-blocking).

| Symptom | Cause | Fix |
| - | - | - |
| Connector missing from settings | The entry was rejected during configuration parsing: an unrecognized scope name in `scope`, a missing `tenantId` or `clientId`, a [`sensitivityLabels` list](/docs/third-party/claude-desktop/connectors-m365-local-permissions#block-content-by-sensitivity-label) that isn't valid, or a `url`, `transport`, or `command` field mixed into the entry. If an entry with an invalid label list was the only entry in `managedMcpServers`, the app also blocks the tools of every plugin's MCP servers until you fix it. | Check the app's main log for a line naming the dropped entry |
| Tools return a permission error or Graph `403` | A scope the tool needs is not consented on the app registration, or is excluded by an explicit `scope` list | Add the scope in both places and grant admin consent |
| Claude can't read Word or PowerPoint files, but search, mail, calendar, and Teams work | A firewall or proxy blocks the host that serves the PDF version of the file | Allow `*.svc.ms`, as listed in step 3 of [Set up the local connector](#set-up-the-local-connector). If Claude still can't read the files, find the blocked host in the firewall or proxy log and allow that host. If you set `egressProxyPacUrl`, also see [When a pinned proxy fails](/docs/third-party/claude-desktop/network-proxy#when-a-pinned-proxy-fails). |
| Write tools are missing or fail | The matching write scope is not listed in the entry's `scope` field | Add the scope to the entry and consent it on the app registration (see [Grant write scopes](/docs/third-party/claude-desktop/connectors-m365-local-permissions#grant-write-scopes)) |
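
For permission errors, a scope has to be present in two places: consented on the app registration, and requested by the entry. The sketch below shows which place is missing it. The `scope_gaps` helper and the sample inputs are hypothetical, and you supply the scopes that the failing tool needs.

```python
from typing import Optional

# Requested when the entry has no `scope` field.
DEFAULT_SCOPES = {
    "User.Read", "Mail.Read", "Mail.Read.Shared", "Calendars.Read",
    "Calendars.Read.Shared", "Files.Read.All", "Sites.Read.All",
    "Chat.Read", "OnlineMeetings.Read", "offline_access",
}

# Always requested, even with an explicit `scope` list.
ALWAYS_INCLUDED = {"User.Read", "offline_access"}


def scope_gaps(needed: set, consented: set, scope_field: Optional[str]) -> dict:
    """Hypothetical helper: report where each needed scope is missing."""
    # An explicit list replaces the default read set instead of adding to it,
    # apart from the scopes that are always included.
    requested = (set(scope_field.split()) | ALWAYS_INCLUDED) if scope_field else DEFAULT_SCOPES
    return {
        "consent_on_app": sorted(needed - consented),
        "add_to_entry": sorted(needed - requested),
    }


# Made-up case: consent is in place, but the explicit list leaves a scope out.
print(scope_gaps({"Calendars.Read"}, DEFAULT_SCOPES, "User.Read Mail.Read offline_access"))
# {'consent_on_app': [], 'add_to_entry': ['Calendars.Read']}
```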