# Local Microsoft 365 connector permissions
Source: https://claude.com/docs/third-party/claude-desktop/connectors-m365-local-permissions

Use Microsoft Graph scopes, tool approvals, and sensitivity labels to choose what Claude can read and change through the local Microsoft 365 connector.

You control what Claude can read and change through the [local Microsoft 365 connector](/docs/third-party/claude-desktop/connectors-m365-local) in the connector's `managedMcpServers` entry. You can [change the read scopes](#configure-scopes), [grant write scopes](#grant-write-scopes), and [block content by sensitivity label](#block-content-by-sensitivity-label).

> [!NOTE]
>
> For the remote connector, see [Control write actions on the remote connector](/docs/third-party/claude-desktop/connectors-m365-remote#control-write-actions-on-the-remote-connector).

## Configure scopes

With no `scope` field, the connector requests the standard read set at sign-in:

| Scope | Purpose |
| - | - |
| `User.Read` | Read the signed-in user's profile |
| `Mail.Read`, `Mail.Read.Shared` | Read mail in the user's and shared mailboxes |
| `Calendars.Read`, `Calendars.Read.Shared` | Read events in the user's and shared calendars, and find meeting times |
| `Files.Read.All` | Read files the user can access in OneDrive and SharePoint |
| `Sites.Read.All` | Read SharePoint site content the user can access |
| `Chat.Read` | Read Teams chat messages the user can access |
| `OnlineMeetings.Read` | Read the user's online meetings |
| `offline_access` | Refresh tokens without re-prompting |

To request a different set, list scopes in the entry's `scope` field (**Access** in the admin console and the in-app configuration window). The connector then requests exactly that list (plus `User.Read` and `offline_access`, which are always included), so to add [optional read scopes](#optional-read-scopes) or [write scopes](#grant-write-scopes), also list the standard scopes that you want to keep. Whatever you list must also be consented on the [app registration](/docs/third-party/claude-desktop/connectors-m365-local#set-up-the-local-connector). Keep the two lists in sync.
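
Because a `scope` list replaces the standard set instead of extending it, it is easy to drop read access by accident. The following minimal sketch models that rule so you can check a planned list. The function names are hypothetical, and the scopes are passed as a Python list for illustration, which says nothing about how the `scope` field itself is formatted.

```python
# The standard read set, requested when the entry has no scope field.
STANDARD_SCOPES = {
    "User.Read", "Mail.Read", "Mail.Read.Shared",
    "Calendars.Read", "Calendars.Read.Shared",
    "Files.Read.All", "Sites.Read.All", "Chat.Read",
    "OnlineMeetings.Read", "offline_access",
}
ALWAYS_INCLUDED = {"User.Read", "offline_access"}


def requested_scopes(scope=None):
    """Hypothetical helper: the scopes requested at sign-in."""
    if scope is None:
        return set(STANDARD_SCOPES)
    # A listed set replaces the standard set; only two scopes are added back.
    return set(scope) | ALWAYS_INCLUDED


def dropped_standard_scopes(scope):
    """Hypothetical helper: standard scopes that a planned list leaves out."""
    return sorted(STANDARD_SCOPES - requested_scopes(scope))


# Listing only a write scope drops every standard read scope except User.Read.
print(dropped_standard_scopes(["Mail.Send"]))
```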

When **Access** differs from the default scopes, the form shows an **Approve in Microsoft Entra** link, which lets a Microsoft Entra administrator consent to everything under **Access** at once. To send the link to that administrator, click **Copy link**. The link appears in the admin console and, in Claude Desktop 20.10192.0 or later, in the in-app configuration window.

Check these before you add a scope:

* **Admin consent**: grant admin consent for `ChannelMessage.Read.All`, `OnlineMeetingTranscript.Read.All`, `User.Read.All`, or a OneNote scope in Microsoft Entra before you list it in `scope`. While the connector requests one of these scopes without consent, Microsoft Entra refuses the whole token request (`AADSTS65001`) instead of leaving that scope out.
* **Scope name**: the `scope` field accepts only scopes the connector can use. An entry containing an unrecognized scope name is rejected as a whole at configuration load, with an error in the app's main log listing the valid names, and the connector does not appear.
* **App version**: `User.Read.All` and the four OneNote scopes (`Notes.Read`, `Notes.Read.All`, `Notes.ReadWrite`, `Notes.ReadWrite.All`) require Claude Desktop 19.9903.0 or later. An earlier version rejects the whole entry, so add these scopes once every device has updated.
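
The consent and version checks can be run against a planned list before rollout. This sketch assumes that version numbers compare numerically part by part, and the function names are hypothetical. It skips the scope name check, because the app's main log is the place that lists the valid names.

```python
ONENOTE_SCOPES = {
    "Notes.Read", "Notes.Read.All", "Notes.ReadWrite", "Notes.ReadWrite.All",
}
NEEDS_ADMIN_CONSENT = ONENOTE_SCOPES | {
    "ChannelMessage.Read.All",
    "OnlineMeetingTranscript.Read.All",
    "User.Read.All",
}
NEEDS_NEWER_APP = ONENOTE_SCOPES | {"User.Read.All"}
MIN_VERSION = (19, 9903, 0)


def parse_version(text):
    # Assumption: versions are dot-separated integers compared part by part.
    return tuple(int(part) for part in text.split("."))


def check_scopes(scopes, consented, oldest_version):
    """Hypothetical helper: list the problems to fix before adding scopes."""
    problems = []
    for scope in sorted(set(scopes)):
        if scope in NEEDS_ADMIN_CONSENT and scope not in consented:
            problems.append(f"{scope}: grant admin consent first")
        if scope in NEEDS_NEWER_APP and parse_version(oldest_version) < MIN_VERSION:
            problems.append(f"{scope}: update every device first")
    return problems


for problem in check_scopes(["Mail.Read", "Notes.Read"], {"Mail.Read"}, "18.57950.1"):
    print(problem)
```

Pass the version of the oldest device in the fleet, since an earlier version rejects the whole entry.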

> [!NOTE]
>
> Narrowing or removing `scope` shrinks what the connector requests at the next sign-in, but it does not narrow the tokens that the registration can already obtain: Microsoft Entra issues tokens carrying every scope previously consented for the app, regardless of what is requested. To revoke access, go to **Enterprise applications** in the Microsoft Entra admin center, open the connector's app, and remove the consent under **Permissions**.

### Optional read scopes

These read scopes aren't in the standard set:

| Scope | Purpose |
| - | - |
| `ChannelMessage.Read.All` | Search Teams messages, including 1:1 and group chats, and list a channel's messages. Requires tenant-admin consent |
| `OnlineMeetingTranscript.Read.All` | Read meeting transcripts. Requires tenant-admin consent |
| `MailboxSettings.Read` | Read the user's mailbox time zone so that dates in requests follow the user's local time rather than UTC |
| `People.Read` | Search for people, which resolves a name to a user before starting a Teams chat. The results include each person's phone numbers, department, office, and company |
| `User.Read.All` | Add each person's manager to the results of a people search. Has no effect without `People.Read`. Requires tenant-admin consent |
| `Notes.Read` | List the OneNote notebooks, sections, and pages in the user's own OneDrive, and read a page |
| `Notes.Read.All` | List and read the OneNote notebooks of a team, a SharePoint site, or another user, where the user can open them |
| `Team.ReadBasic.All`, `Channel.ReadBasic.All` | List the user's teams and their channels, to find the IDs that the channel-message tools take |

Until `ChannelMessage.Read.All` is granted, Teams message search returns an error with an admin consent link, including for 1:1 and group chats. Claude can still list chats (`teams_list_chats`) and read their messages (`read_resource`) with `Chat.Read`. Until `OnlineMeetingTranscript.Read.All` is granted, transcript requests return a permission error.

Claude finds a OneNote page by its notebook, section, title, and date, because OneNote has no search over page text. OneNote isn't available where `azureCloud` is `us-gov-high` or `us-gov-dod`. If the entry has a [`sensitivityLabels` list](#block-content-by-sensitivity-label), the connector refuses every OneNote page.

### Read and search tools

The connector provides these read and search tools:

| Tool | What it does |
| - | - |
| `outlook_email_search` | Search Outlook mail |
| `outlook_calendar_search` | Search calendar events |
| `find_meeting_availability` | Find free meeting times |
| `outlook_find_available_time` | Find open time slots for a meeting between the user and specific participants |
| `chat_message_search` | Search Teams messages in 1:1 chats, group chats, and channels (needs `ChannelMessage.Read.All` as well as `Chat.Read`) |
| `sharepoint_search`, `sharepoint_folder_search` | Search SharePoint and OneDrive |
| `sharepoint_find_site` | Find a SharePoint site. Requires Claude Desktop 19.39161.0 or later |
| `sharepoint_get_lists`, `sharepoint_get_list_items` | Find the lists and the pages library of a SharePoint site, and read a list's items |
| `sharepoint_list_sharing_links` | List the sharing links that a file has: what each link allows, who it works for, and when it expires. The tool doesn't return a link's address |
| `onenote_list_notebooks`, `onenote_list_pages` | List OneNote notebooks with their sections, and the pages of a section (need `Notes.Read` or `Notes.Read.All`) |
| `read_resource` | Fetch a specific item, such as a message, event, file, or OneNote page |
| `teams_list_chats` | List the user's Teams chats and their members, to find a chat to read or post in |
| `get_me` | Return the signed-in user's own profile |
| `get_granted_scopes` | List the scopes that Microsoft Entra grants the connector for the signed-in user |
| `search_people` | Search for people by name or email address, with their contact details (needs `People.Read`) |
| `teams_list_teams`, `teams_list_channels` | List the user's teams and a team's channels (need `Team.ReadBasic.All` and `Channel.ReadBasic.All`) |
| `teams_list_channel_messages` | List a channel's messages, or the replies in one conversation (needs `ChannelMessage.Read.All`) |
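
Several of these tools name scopes in their descriptions, some as alternatives and some as a combination. One way to find what is missing is to compare those requirements with the scopes that are granted. This sketch covers only the tools whose rows name a scope, and uses a hypothetical helper name.

```python
# Each tool needs every group; one scope from a group satisfies that group.
NOTES = [{"Notes.Read", "Notes.Read.All"}]

REQUIREMENTS = {
    "chat_message_search": [{"ChannelMessage.Read.All"}, {"Chat.Read"}],
    "onenote_list_notebooks": NOTES,
    "onenote_list_pages": NOTES,
    "search_people": [{"People.Read"}],
    "teams_list_teams": [{"Team.ReadBasic.All"}],
    "teams_list_channels": [{"Channel.ReadBasic.All"}],
    "teams_list_channel_messages": [{"ChannelMessage.Read.All"}],
}


def unmet_requirements(tool, granted):
    """Hypothetical helper: the scope groups that `granted` doesn't satisfy."""
    granted = set(granted)
    return [sorted(group) for group in REQUIREMENTS.get(tool, []) if not group & granted]


print(unmet_requirements("chat_message_search", {"Chat.Read"}))
# [['ChannelMessage.Read.All']]
```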

## Grant write scopes

With only read scopes granted, the connector is read-only. To let Claude take actions in Microsoft 365, grant write scopes: add them to the entry's [`scope` field](#configure-scopes) and consent them on the [app registration](/docs/third-party/claude-desktop/connectors-m365-local#set-up-the-local-connector).

Each write tool appears only when its scope is in the entry's list, so granting a subset of the write scopes exposes a matching subset of the tools, and removing the write scopes from the list returns the connector to read-only.

| Scope | What it enables |
| - | - |
| `Mail.Send` | Send mail, send drafts, and forward mail |
| `Mail.ReadWrite` | Create, update, and delete drafts; trash, untrash, and delete messages; apply and remove categories on messages. In Claude Desktop 19.39161.0 or later, mark messages as read or unread |
| `Calendars.ReadWrite` | Create, update, delete, and respond to calendar events |
| `Files.ReadWrite.All` | Create, update, rename, move, copy, and delete files and folders the user can edit in OneDrive and SharePoint. Make a sharing link for a file. With `Sites.Read.All`, publish an HTML page on a SharePoint site and change the page later |
| `Sites.ReadWrite.All` | Create, update, and delete items in SharePoint lists |
| `Notes.ReadWrite`, `Notes.ReadWrite.All` | Create, update, and delete OneNote pages: `Notes.ReadWrite` in the user's own notebooks, and `Notes.ReadWrite.All` in the notebooks of a team, a SharePoint site, or another user |
| `MailboxSettings.ReadWrite` | Create and delete mail filters, manage categories, and configure automatic replies |
| `ChatMessage.Send` | Post messages in existing Teams chats |
| `ChannelMessage.Send` | Post and reply to messages in Teams channels |
| `Chat.Create` | Start 1:1 and group Teams chats |

Sending drafts and forwarding mail also require a mail read scope (one of `Mail.Read`, `Mail.ReadWrite`, or `Mail.Read.Shared`) for the pre-send checks; the standard read set already includes one.
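
The dependency matters when you write your own `scope` list, because the standard mail read scopes are then included only if you list them. A minimal sketch of the rule, with a hypothetical function name and action labels:

```python
MAIL_READ_SCOPES = {"Mail.Read", "Mail.ReadWrite", "Mail.Read.Shared"}


def mail_send_actions(scopes):
    """Hypothetical helper: the sending actions that a scope list supports."""
    scopes = set(scopes)
    if "Mail.Send" not in scopes:
        return []
    actions = ["send mail"]
    # The pre-send checks for drafts and forwards need a mail read scope.
    if scopes & MAIL_READ_SCOPES:
        actions += ["send drafts", "forward mail"]
    return actions


print(mail_send_actions(["Mail.Send"]))               # ['send mail']
print(mail_send_actions(["Mail.Send", "Mail.Read"]))  # ['send mail', 'send drafts', 'forward mail']
```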

By default, outside Auto mode, Claude asks the user before each call to a write tool. The prompt can offer [an approval that lasts](#approvals-that-last-for-write-tools), except for eleven tools: `outlook_delete_event`, `outlook_respond_to_event`, `outlook_set_vacation`, and the eight [send tools](#approvals-for-send-tools). In a Code session in bypass permissions mode, Claude Desktop 20.12914.0 or later calls every write tool except these eleven without asking. Administrators can change a tool's approval state with [`toolPolicy`](/docs/third-party/claude-desktop/configuration#managedmcpservers).

In Claude Desktop 19.39161.1 or later, a task in Auto mode can call the write tools other than the eleven without a prompt. In Claude Desktop 20.12914.0 or later, so can a Code session in Auto mode. New Code sessions start in Auto mode by default, even if you never set `autoModeEnabled`. Claude still asks the user before each call to one of the eleven tools, unless your `toolPolicy` allows the tool. To keep the prompt for another write tool, follow [Write tools in Auto mode](/docs/third-party/claude-desktop/built-in-connectors#write-tools-in-auto-mode) before devices update.

> **The write tools that can run without a prompt**
>
> To keep the prompt for these 31 tools, set each one to `"ask"` in the entry's `toolPolicy`. Leave out each tool that you block, because `"ask"` under a tool's exact name overrides a `"blocked"` for `"*"` or a wildcard.
>
> * **Mail**: `outlook_batch_delete_messages`, `outlook_batch_modify_labels`, `outlook_create_draft`, `outlook_create_filter`, `outlook_create_label`, `outlook_create_reply_all_draft`, `outlook_create_reply_draft`, `outlook_delete_draft`, `outlook_delete_filter`, `outlook_delete_label`, `outlook_modify_labels`, `outlook_modify_thread_labels`, `outlook_trash_thread`, `outlook_untrash_thread`, `outlook_update_draft`, and `outlook_update_label`
> * **Files and lists**: `sharepoint_copy_item`, `sharepoint_create_folder`, `sharepoint_create_list_item`, `sharepoint_create_sharing_link`, `sharepoint_delete_item`, `sharepoint_delete_list_item`, `sharepoint_move_item`, `sharepoint_rename_item`, `sharepoint_update_file`, `sharepoint_update_list_item`, and `sharepoint_upload_file`
> * **OneNote and Teams**: `onenote_create_page`, `onenote_delete_page`, `onenote_update_page`, and `teams_create_chat`
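
Writing 31 entries by hand is error-prone, especially when some of the tools must stay blocked. This sketch adds `"ask"` entries to an existing `toolPolicy` and skips blocked tools, including tools with no exact entry that a `"blocked"` for `"*"` or a wildcard such as `outlook_*` covers. The function name is hypothetical.

```python
import json
from fnmatch import fnmatchcase

UNPROMPTED_WRITE_TOOLS = """
outlook_batch_delete_messages outlook_batch_modify_labels outlook_create_draft
outlook_create_filter outlook_create_label outlook_create_reply_all_draft
outlook_create_reply_draft outlook_delete_draft outlook_delete_filter
outlook_delete_label outlook_modify_labels outlook_modify_thread_labels
outlook_trash_thread outlook_untrash_thread outlook_update_draft
outlook_update_label
sharepoint_copy_item sharepoint_create_folder sharepoint_create_list_item
sharepoint_create_sharing_link sharepoint_delete_item
sharepoint_delete_list_item sharepoint_move_item sharepoint_rename_item
sharepoint_update_file sharepoint_update_list_item sharepoint_upload_file
onenote_create_page onenote_delete_page onenote_update_page teams_create_chat
""".split()


def add_ask_rules(policy):
    """Hypothetical helper: return a copy of policy with "ask" entries added."""
    blocked = [pattern for pattern, state in policy.items() if state == "blocked"]
    result = dict(policy)
    for tool in UNPROMPTED_WRITE_TOOLS:
        exact = policy.get(tool)
        if exact == "blocked":
            continue
        # An exact "ask" would override a wildcard block, so leave these
        # tools out.
        if exact is None and any(fnmatchcase(tool, p) for p in blocked):
            continue
        result[tool] = "ask"
    return result


print(json.dumps({"toolPolicy": add_ask_rules({"onenote_*": "blocked"})}, indent=2))
```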

### Approvals that last for write tools

In Claude Desktop 20.12914.0 or later, the user can approve a write tool other than the eleven for more than one call. What the prompt offers depends on where Claude calls the tool:

* **A task or a chat**: **Allow for this task** covers the tool for the rest of the task. **Allow for all tasks** also covers later tasks and, unless you set [`mcpScheduledTaskApprovalLifetimeDays`](/docs/third-party/claude-desktop/configuration#mcpscheduledtaskapprovallifetimedays), the runs of scheduled tasks in the Claude tab.
* **A Code session**: **Always allow** adds an allow rule for the tool to the user's Claude Code settings, so it covers every project. On an SSH host or in WSL, an approval covers only that session. In a scheduled task's run in the Code tab, an approval covers only that run, and an **Always allow** from another session doesn't count. In bypass permissions mode, Claude calls the tool with no prompt.

In Claude Desktop 20.24353.0 or later, **Always allow** on an SSH host can also [cover later sessions on that host](/docs/third-party/claude-desktop/code-keys#saved-approvals-for-mcp-tools), instead of only that session.

> [!WARNING]
>
> After such an approval, text that Claude reads, such as an email, can lead Claude to use the tool again without asking anyone. These tools include the ones that delete mail and files, create mail filters, and make sharing links. The approval stays in effect when the user disconnects the connector or signs in with another account.

To limit these approvals, set one of these before devices update:

* **To have Claude ask before every call, in every mode**: set the tool to `"ask"` in [`toolPolicy`](/docs/third-party/claude-desktop/configuration#tool-permissions-for-managed-mcp-servers).
* **To limit an approval to one task or Code session**: set [`mcpWriteToolsAlwaysAllowEnabled`](/docs/third-party/claude-desktop/configuration#mcpwritetoolsalwaysallowenabled) or [`mcpPersistentAlwaysAllowEnabled`](/docs/third-party/claude-desktop/configuration#mcppersistentalwaysallowenabled) to `false`. Claude Desktop then ignores any **Always allow** that a user already gave in a Code session. If you set only `mcpWriteToolsAlwaysAllowEnabled` after devices update, scheduled tasks in the Claude tab still use any **Allow for all tasks** that a user already gave. Neither key adds a prompt in Auto mode or bypass permissions mode.
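
The choice between the two keys depends on timing. This sketch picks the keys to set. It also sets `mcpPersistentAlwaysAllowEnabled` to `false` when devices have already updated, because setting only `mcpWriteToolsAlwaysAllowEnabled` then leaves scheduled tasks in the Claude tab using each **Allow for all tasks** that a user already gave. The function name is hypothetical; check the configuration reference for where each key belongs.

```python
import json


def approval_limit_settings(devices_already_updated):
    """Hypothetical helper: keys that limit approvals to one task or session."""
    settings = {"mcpWriteToolsAlwaysAllowEnabled": False}
    if devices_already_updated:
        # With only the first key, scheduled tasks still use an
        # "Allow for all tasks" approval that a user already gave.
        settings["mcpPersistentAlwaysAllowEnabled"] = False
    return settings


print(json.dumps(approval_limit_settings(devices_already_updated=True), indent=2))
```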

In these cases, Claude still asks before every call in a Code session:

* The session is on an SSH host that runs a Claude Code version earlier than 2.1.301.
* Your `toolPolicy` allows the tool only by a wildcard such as `outlook_*`. In a task, the prompt then offers **Allow for this task** as the longest approval.

### Approvals for send tools

The send tools are `outlook_send_mail`, `outlook_send_draft`, `outlook_forward_mail`, `outlook_create_event`, `outlook_update_event`, `teams_send_chat_message`, `teams_send_channel_message`, and `teams_reply_channel_message`.

In Claude Desktop 18.57950.1 or later, these rules decide whether an `allow` for a send tool takes effect:

* **An `allow` that names the tool exactly**: in the Claude tab, Claude calls the tool without asking the user. In Code, Claude's calls to the tool follow the user's permission mode and approvals, as they do for a tool with no `toolPolicy` entry. The `allow` counts only if it comes from device management (on Windows, machine policy under `HKLM`, not user policy under `HKCU`), from a bootstrap server that device management names, or from the Enterprise Admin Console.
* **An `allow` for `"*"` or for a wildcard such as `outlook_*`**: this resolves to `ask` for the send tools, so each call needs approval.

An `allow` that you set earlier takes effect when a device updates. To keep the approval on each call, set the tool to `ask` before devices update.
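
The two rules can be sketched as a lookup for the Claude tab. The source labels and function name are hypothetical. An exact `allow` from any other source doesn't count, so the default prompt stays. For a tool with no exact entry, the sketch also checks for a `blocked` set for `"*"` or a wildcard such as `outlook_*`.

```python
from fnmatch import fnmatchcase

# Hypothetical labels for the configuration sources that can allow a send tool.
TRUSTED_SOURCES = {"device-management", "managed-bootstrap-server", "admin-console"}


def send_tool_state(tool, policy, source):
    """Hypothetical helper: effective state of a send tool in the Claude tab."""
    exact = policy.get(tool)
    if exact == "allow":
        # An allow from another source doesn't count, so Claude asks by default.
        return "allow" if source in TRUSTED_SOURCES else "ask"
    if exact is not None:
        return exact
    # Match "*" and wildcards such as outlook_*.
    matches = {state for pattern, state in policy.items() if fnmatchcase(tool, pattern)}
    if "blocked" in matches:
        return "blocked"
    # A wildcard allow, or no entry at all, leaves the prompt in place.
    return "ask"


print(send_tool_state("outlook_send_mail", {"outlook_*": "allow"}, "admin-console"))  # ask
```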

### Let Auto mode decide on sends and calendar changes

By default, Claude asks the user before each call to a [send tool](#approvals-for-send-tools), `outlook_delete_event`, `outlook_respond_to_event`, or `outlook_set_vacation`. To let Auto mode's safety classifier decide instead, set those tools to `allow`. What an `allow` does depends on where Claude calls the tool:

* **A task in Auto mode**: the classifier checks each of Claude's calls. A call that passes runs without a prompt, so Claude can send an email that nobody has read. A call that doesn't pass is refused. After the classifier refuses several calls in a row, Claude asks the user.
* **A task in Manual or Accept edits, and every [Chat](/docs/third-party/claude-desktop/chat) conversation**: Claude calls the tool with no prompt and no check by the classifier. This applies to every user who gets the entry.

> [!WARNING]
>
> Tasks offer Auto mode only if [`autoModeEnabled`](/docs/third-party/claude-desktop/configuration#automodeenabled) is `true`. If it isn't, an `allow` removes the prompt and nothing checks the calls. An `allow` also lets a [mod's own calls](/docs/third-party/claude-desktop/code-mods#tool-calls-that-a-mod-makes) to the tool run with no prompt and no check, in Auto mode too.
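
The cases above reduce to a question of who reviews a call to one of these eleven tools. A minimal sketch for tasks and chats, where the place names and function name are hypothetical and `state` is the tool's effective `ask` or `allow`:

```python
# Hypothetical names for the places where Claude can call the tool.
PLACES = ("task-auto", "task-manual", "task-accept-edits", "chat")


def reviewer(state, place, auto_mode_enabled):
    """Hypothetical helper: who checks one of Claude's calls to the tool."""
    if place == "task-auto" and not auto_mode_enabled:
        raise ValueError("tasks offer Auto mode only if autoModeEnabled is true")
    if state != "allow":
        return "user"
    # Only a task in Auto mode routes an allowed call through the classifier.
    return "classifier" if place == "task-auto" else "nobody"


for place in PLACES:
    print(place, reviewer("allow", place, auto_mode_enabled=True))
```

Even with `autoModeEnabled` set to `true`, three of the four places run an allowed call with no review.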

Allow the tools by name in the connector's entry. For the send tools, the `allow` counts only from [some configuration sources](#approvals-for-send-tools). List only the tools you want this for:

```json theme={null}
{
  "toolPolicy": {
    "outlook_send_mail": "allow",
    "outlook_send_draft": "allow",
    "outlook_forward_mail": "allow",
    "outlook_create_event": "allow",
    "outlook_update_event": "allow",
    "outlook_delete_event": "allow",
    "outlook_respond_to_event": "allow",
    "outlook_set_vacation": "allow",
    "teams_send_chat_message": "allow",
    "teams_send_channel_message": "allow",
    "teams_reply_channel_message": "allow"
  }
}
```

### Sharing links and SharePoint lists

A sharing link (`sharepoint_create_sharing_link`) works only for people in your organization, after they sign in. The link is view-only unless the user asks for an edit link. Microsoft 365 refuses a link that your tenant's or the site's sharing settings don't allow.

Claude Desktop 19.9903.0 adds write tools under scopes that your entry may already list: `sharepoint_create_sharing_link` under `Files.ReadWrite.All`, and `sharepoint_create_list_item`, `sharepoint_update_list_item`, and `sharepoint_delete_list_item` under `Sites.ReadWrite.All`. The tools appear when a device updates. If the entry's `toolPolicy` sets `"*"` to `"allow"`, Claude calls them in the Claude tab without asking the user. To keep a tool off, set it to `"blocked"` before devices update.
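
To prepare an entry ahead of the update, you could block whichever of these tools its scopes would expose. A minimal sketch with a hypothetical function name, which keeps any state you already set under a tool's exact name:

```python
import json

# Write tools added in 19.9903.0, grouped by the scope that exposes them.
NEW_TOOLS_BY_SCOPE = {
    "Files.ReadWrite.All": ["sharepoint_create_sharing_link"],
    "Sites.ReadWrite.All": [
        "sharepoint_create_list_item",
        "sharepoint_update_list_item",
        "sharepoint_delete_list_item",
    ],
}


def block_new_tools(scopes, policy):
    """Hypothetical helper: return a copy of policy with the new tools blocked."""
    result = dict(policy)
    for scope, tools in NEW_TOOLS_BY_SCOPE.items():
        if scope in scopes:
            for tool in tools:
                result.setdefault(tool, "blocked")  # keep an existing exact entry
    return result


policy = block_new_tools({"Files.ReadWrite.All"}, {"*": "allow"})
print(json.dumps({"toolPolicy": policy}, indent=2))
```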

### HTML pages on SharePoint sites

In Claude Desktop 19.9903.0 or later, Claude publishes a page by saving the file in the site's pages library with `sharepoint_upload_file` or `sharepoint_update_file`. The site's owner may first have to allow HTML files in that library.

An `"allow"` for either tool, by name or by `"*"`, also lets Claude publish without asking. An `"allow"` that you set earlier has this effect when a device updates. To limit publishing, use `toolPolicy`:

* **To have Claude ask first**: set both tools to `"ask"`.
* **To stop publishing and keep saving files**: set `sharepoint_get_lists` to `"blocked"`, which also takes away the SharePoint list tools.
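
The two options translate into different `toolPolicy` entries. This sketch builds either one; the function name and the `"ask"` and `"stop"` option names are hypothetical.

```python
import json


def limit_publishing(policy, option):
    """Hypothetical helper: return a copy of policy that limits publishing."""
    result = dict(policy)
    if option == "ask":
        # Both tools can save a page into the pages library.
        result["sharepoint_upload_file"] = "ask"
        result["sharepoint_update_file"] = "ask"
    elif option == "stop":
        # This also takes away the SharePoint list tools.
        result["sharepoint_get_lists"] = "blocked"
    else:
        raise ValueError(f"unknown option: {option}")
    return result


print(json.dumps({"toolPolicy": limit_publishing({"*": "allow"}, "ask")}, indent=2))
```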

### Files saved from the device

In Claude Desktop 19.9903.0 or later, Claude can save a file of up to 7 MB from the device to SharePoint or OneDrive by giving `sharepoint_upload_file` or `sharepoint_update_file` the file's path. Claude Desktop then sends the file's content. Claude can name a file in the session's folders, and in a task also a file that the user attached. Claude can't send files this way in a [HIPAA-ready](https://support.claude.com/en/articles/13296973-hipaa-ready-enterprise-plans) organization on the [Enterprise Admin Console](/docs/third-party/claude-desktop/admin-console), or in Code sessions on an SSH host. Sending files from a Code session in WSL requires Claude Desktop 20.24353.0 or later.

Claude Desktop refuses to send a file by path if its name marks it as a credential file, such as `.env`, or if a `Read` deny rule covers it. The check applies only to saving by path: Claude can still put content that it has read into the call.

If your `toolPolicy` sets one of the two tools to `"allow"`, Claude saves the file in the Claude tab without asking the user, and can replace a shared file with content that Claude hasn't read.

## Block content by sensitivity label

You can keep Claude from reading or changing content that carries certain Microsoft Purview sensitivity labels. Add the labels to the local connector's configuration. The connector then checks the label of a file or email before it gives the item to Claude or changes it, and blocks the request if the label is on your list.

The connector blocks this content when it carries a listed label:

* **Files**: Word, Excel, PowerPoint, PDF, and MP4 files in SharePoint and OneDrive. The connector identifies the file type by its extension.
* **Email**: Outlook email, including drafts. When an email is blocked, so are its attachments.
* **Attachments**: a Word, Excel, PowerPoint, or PDF attachment that carries a listed label itself, even if its email doesn't. Attachments in the older `.doc`, `.xls`, and `.ppt` formats aren't checked for a label of their own.

Once you set a list, the connector also blocks all OneNote, Loop, and Whiteboard items, and any item it checks whose label it can't read, such as a password-encrypted file. Results of a file search or a whole-mailbox search also stop showing text excerpts.

With or without a list, the connector refuses to overwrite a Word, Excel, PowerPoint, PDF, or MP4 file that Microsoft reports as labeled, because replacing the content could remove the label.
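
The blocking rules for reads can be summarized as a short decision sketch. The kind names and function names are hypothetical labels for the content types above, not values that the connector uses, and the overwrite rule is left out.

```python
# Hypothetical kind names for the content types described above.
CHECKED_ITEMS = {"word", "excel", "powerpoint", "pdf", "mp4", "email"}
CHECKED_ATTACHMENTS = {"word", "excel", "powerpoint", "pdf"}
ALWAYS_BLOCKED = {"onenote", "loop", "whiteboard"}
LEGACY_EXTENSIONS = (".doc", ".xls", ".ppt")


def item_blocked(kind, label, listed, label_readable=True):
    """Hypothetical helper: is a file or email blocked by the label list?"""
    if not listed:
        return False
    if kind in ALWAYS_BLOCKED:
        return True
    if kind not in CHECKED_ITEMS:
        return False
    # A checked item is blocked if its label is listed or can't be read.
    return not label_readable or label in listed


def attachment_blocked(email_blocked, name, kind, label, listed, label_readable=True):
    """Hypothetical helper: is an email attachment blocked?"""
    if email_blocked:
        return True
    # Older Office formats and other file types get no check of their own.
    if name.lower().endswith(LEGACY_EXTENSIONS) or kind not in CHECKED_ATTACHMENTS:
        return False
    return item_blocked(kind, label, listed, label_readable)


listed = {"LABEL_GUID_1"}
print(attachment_blocked(False, "plan.docx", "word", "LABEL_GUID_1", listed))  # True
print(attachment_blocked(False, "plan.doc", "word", "LABEL_GUID_1", listed))   # False
```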

### Set up the label list

Update Claude Desktop first. Files are checked starting with version 2.37337.1, and email starting with version 5.1231.0. Versions before 2.37337.1 ignore the list. Devices on the [`staggered` release channel](/docs/third-party/claude-desktop/updates#switch-to-a-slower-release-channel) get releases later.

> [!WARNING]
>
> If a [Claude apps gateway](https://code.claude.com/docs/en/claude-apps-gateway) serves your Claude Desktop settings, upgrade every gateway replica to Claude Code v2.1.321 or later before you add `sensitivityLabels`. An earlier gateway won't start if the field is there. In the gateway's policy, write `managedMcpServers` as a YAML list, not as one quoted string. If more than one policy has a Microsoft 365 entry, add the labels to each.

**1. Find the label GUIDs**

You list each label by its GUID, not its name. Connect to [Security & Compliance PowerShell](https://learn.microsoft.com/en-us/powershell/exchange/connect-to-scc-powershell) and run this command:

```powershell theme={null}
Get-Label | Format-Table DisplayName, Name, Guid
```

Listing a parent label doesn't block its sublabels, so list each sublabel you want blocked.

**2. Add the labels to the connector's entry**

In the [in-app configuration window](/docs/third-party/claude-desktop/in-app-configuration) or the [Enterprise Admin Console](/docs/third-party/claude-desktop/admin-console#what-you-can-configure), go to **Connectors** and open your Microsoft 365 server. Under **Sensitivity labels**, click **Add** for each label. Paste the GUID into **Label GUID**, and make sure that **Effect** is set to `block`.

If you write the JSON, plist, or registry value yourself, add `sensitivityLabels` inside the Microsoft 365 entry in `managedMcpServers`:

```json theme={null}
{
  "name": "Microsoft 365",
  "server": "microsoft365",
  "tenantId": "DIRECTORY_TENANT_ID",
  "clientId": "APPLICATION_CLIENT_ID",
  "sensitivityLabels": [
    { "labelId": "LABEL_GUID_1", "effect": "block" },
    { "labelId": "LABEL_GUID_2", "effect": "block" }
  ]
}
```

You can list up to 48 labels. With a label list, the entry's `tenantId` must be your tenant's GUID, not `common`, `organizations`, or `consumers`. If you have more than one local Microsoft 365 entry, add the list to each, because a list covers only its own entry.
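
If you write the entry by hand, a quick check of these limits before deployment can catch a list that would turn the connector off. This sketch assumes that GUIDs use the hyphenated 8-4-4-4-12 form. The function name is hypothetical, and the checks aren't the app's own validation.

```python
import re

# Assumption: GUIDs are written in the hyphenated 8-4-4-4-12 form.
GUID = re.compile(r"[0-9a-f]{8}(-[0-9a-f]{4}){3}-[0-9a-f]{12}", re.IGNORECASE)
MAX_LABELS = 48


def check_label_entry(entry):
    """Hypothetical helper: list problems in one Microsoft 365 entry."""
    labels = entry.get("sensitivityLabels")
    if not labels:
        return ["no sensitivityLabels list at the top level of the entry"]
    problems = []
    if len(labels) > MAX_LABELS:
        problems.append(f"more than {MAX_LABELS} labels")
    # Rejects common, organizations, and consumers, which aren't GUIDs.
    if not GUID.fullmatch(entry.get("tenantId", "")):
        problems.append("tenantId must be the tenant's GUID")
    for index, label in enumerate(labels):
        if not GUID.fullmatch(label.get("labelId", "")):
            problems.append(f"label {index}: labelId must be a GUID")
        if label.get("effect") != "block":
            problems.append(f"label {index}: effect must be block")
    return problems


example = {
    "tenantId": "common",
    "sensitivityLabels": [{"labelId": "Confidential", "effect": "block"}],
}
print(check_label_entry(example))
```

Run the check on each local Microsoft 365 entry separately.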

**3. Test the list**

In Claude Desktop 20.24353.0 or later, the list takes effect at the app's [next check of the configuration](/docs/third-party/claude-desktop/bootstrap#when-configuration-changes-take-effect), without a restart. In earlier versions, the list takes effect when Claude Desktop restarts.

On one device, ask Claude to read a file that carries a listed label and a file that doesn't. If the list works, Claude can't read the first file but can read the second.

You can also check the connector's log, the file `mcp-server-office365-builtin.log` in [Claude Desktop's logs directory](/docs/third-party/claude-desktop/connectors-m365-local#troubleshoot-the-local-connector) on the device. It has a line with `"event":"local_label_policy_loaded"`, where `"labelCount"` is the number of labels you listed.

If the list isn't valid, the connector stays turned off until you fix it. If the list is in the wrong place or its field name is misspelled, nothing is blocked and managed devices show no error. In both cases, the file `main.log` in Claude Desktop's logs directory says what is wrong. See [Troubleshoot label blocking](#troubleshoot-label-blocking).
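
Because a misplaced list shows no error on managed devices, comparing the logged count with the number of labels you listed is a useful confirmation. This sketch reads `"labelCount"` from the last log line that has the event. The function name and command-line arguments are hypothetical.

```python
import re
import sys

EVENT = '"event":"local_label_policy_loaded"'
COUNT = re.compile(r'"labelCount"\s*:\s*(\d+)')


def loaded_label_count(lines):
    """Hypothetical helper: the last logged labelCount, or None if absent."""
    count = None
    for line in lines:
        # The event's log line holds its labelCount.
        if EVENT in line:
            match = COUNT.search(line)
            if match:
                count = int(match.group(1))
    return count


# Usage: python check_labels.py LOG_PATH EXPECTED_COUNT
if __name__ == "__main__" and len(sys.argv) == 3:
    with open(sys.argv[1], encoding="utf-8", errors="replace") as log:
        found = loaded_label_count(log)
    print("match" if found == int(sys.argv[2]) else f"mismatch: log shows {found}")
```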

### What label blocking doesn't cover

The list doesn't block the following:

* **Other file types**: such as text files, images, and archives, whether they're in SharePoint or OneDrive or attached to an email that isn't blocked
* **Other Microsoft 365 content**: Teams messages, SharePoint site pages and list items, meeting transcripts, and calendar events. A calendar event isn't blocked even when its invitation is blocked as an email.
* **Quoted email**: a reply or forward that quotes a blocked email, unless it carries a listed label itself
* **Names**: Claude can still see file and attachment names in listings, the names of OneNote notebooks and sections, and file names and email headers, such as the subject and sender, in search results
* **Files inside a folder**: when Claude moves, copies, or deletes a folder, the files inside aren't checked
* **Other routes to Claude**: files users upload, folders on the device, and other connectors
* **The remote Microsoft 365 connector**: if a Claude Enterprise organization has connected your tenant, a remote connector entry follows the labels that organization blocks. See [Block files and email from Claude by sensitivity label](https://support.claude.com/en/articles/18549037)
* **Claude for Excel, PowerPoint, Word, and Outlook**: see [Block documents and email by sensitivity label](/docs/office-agents/sensitivity-labels)
* **Devices without a device-management profile**: the user can edit the configuration and remove the list

When label blocking is on, Claude can't reach files that carry the listed Purview labels, even if the user can normally open them. Because the list doesn't cover every file type or surface, it shouldn't replace your organization's own access controls.

### Troubleshoot label blocking

To find the logs, or if the connector is missing from settings, see [Troubleshoot the local connector](/docs/third-party/claude-desktop/connectors-m365-local#troubleshoot-the-local-connector).

#### Claude reads content that carries a listed sensitivity label

Check for these causes:

* The list is inside `toolPolicy`, on another kind of entry, or under a misspelled field name
* The device runs an earlier Claude Desktop version
* Microsoft reported no label, or a different label, for the item

Look in `main.log` for a line that names the list's field as you spelled it. Then find the `read_sensitivity_labels_observed` line (files) or the `mail_sensitivity_label_checked` line (email) in the connector's log, and compare its `observedLabelIds` with your list. If a file shows no label, check that [sensitivity labels are enabled for SharePoint and OneDrive files](https://learn.microsoft.com/en-us/purview/sensitivity-labels-sharepoint-onedrive-files).

#### The connector blocks content that carries no listed sensitivity label

The connector couldn't read the item's label. Find the `read_blocked_by_sensitivity_label` line (files) or the `mail_blocked_by_sensitivity_label` line (email) in the connector's log. Its `code` names the cause.