# Remote Microsoft 365 connector
Source: https://claude.com/docs/third-party/claude-desktop/connectors-m365-remote

Set up the Microsoft 365 connector that Anthropic hosts for Claude Desktop on 3P, and control who can take write actions through it.

The remote connector gives Claude access to your organization's Outlook, OneDrive, SharePoint, and Teams data. To compare the remote and local connectors, see [Choose a connector](/docs/third-party/claude-desktop/connectors-m365#choose-a-connector).

> [!NOTE]
>
> The remote connector is hosted by Anthropic. Data in transit passes through Anthropic's infrastructure, which is based in the United States. Anthropic does not collect or store any data that transits through the server. To keep all Microsoft 365 traffic between the user's device and Microsoft instead, use the [local connector](/docs/third-party/claude-desktop/connectors-m365-local).
>
> What Claude reads becomes part of the conversation, which goes to your inference provider. See [Data handling by provider](/docs/third-party/claude-desktop/overview#data-handling-by-provider).
>
> The hosted Microsoft 365 server has not been evaluated for HIPAA compliance. If your organization must comply with HIPAA, use the [local connector](/docs/third-party/claude-desktop/connectors-m365-local) instead. Anthropic's [BAA](/docs/third-party/claude-desktop/overview#hipaa) doesn't cover Claude Desktop on Claude Platform on AWS or Claude Models on Google Cloud (Anthropic managed), even with HIPAA readiness enabled. Keep PHI out of sessions that use these providers.

## Set up the remote connector

Setup requires a Global Administrator or Cloud Application Administrator in your Entra tenant.

**1. Grant consent to the Anthropic connector app in your tenant**

A tenant administrator must consent to Anthropic's multi-tenant connector app once for the organization. This creates a service principal in your tenant; no secret is exchanged.

Open the following URL after replacing `YOUR_TENANT_ID` with the Directory (tenant) ID shown in **Entra admin center → Overview**.

```text
https://login.microsoftonline.com/YOUR_TENANT_ID/adminconsent?client_id=07c030f6-5743-41b7-ba00-0a6e85f37c17
```
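
If you script onboarding, you can build this URL and catch a leftover placeholder before anyone opens it. This is a minimal sketch: the function name and the sample tenant ID are hypothetical, and it assumes you pass the tenant ID as a GUID.

```python
import uuid
from urllib.parse import urlencode

CONNECTOR_APP_ID = "07c030f6-5743-41b7-ba00-0a6e85f37c17"


# Hypothetical helper, not part of any Anthropic or Microsoft SDK.
def admin_consent_url(tenant_id: str, app_id: str = CONNECTOR_APP_ID) -> str:
    # Raises ValueError if tenant_id is not a GUID, such as "YOUR_TENANT_ID".
    tenant = uuid.UUID(tenant_id)
    query = urlencode({"client_id": app_id})
    return f"https://login.microsoftonline.com/{tenant}/adminconsent?{query}"


# Hypothetical tenant ID.
print(admin_consent_url("11111111-2222-3333-4444-555555555555"))
```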

The consent screen lists the delegated Microsoft Graph permissions the connector requests. The read permissions include:

| Scope | Purpose |
| - | - |
| `User.Read` | Read the signed-in user's profile |
| `Mail.Read`, `Mail.Read.Shared` | Read mail in the user's and shared mailboxes |
| `Calendars.Read`, `Calendars.Read.Shared` | Read events in the user's and shared calendars |
| `Files.Read.All` | Read files the user can access in OneDrive and SharePoint |
| `Sites.Read.All` | Read SharePoint site content the user can access |
| `Chat.Read`, `ChatMessage.Read` | Read Teams chat messages the user can access |
| `offline_access` | Allow the desktop to refresh its token without re-prompting |

The screen also lists the write permissions, such as `Mail.Send` and `Files.ReadWrite.All`. Accepting approves the whole list for every user in your tenant, which makes write actions available to every remote connector user. To keep the connector read-only or limit write actions to specific users, accept, then revoke the write scopes before you deploy the configuration in step 4. See [Control write actions on the remote connector](#control-write-actions-on-the-remote-connector).

Review the permissions and select **Accept**.

> [!NOTE]
>
> FedRAMP and GovCloud deployments use a different connector app ID and a
> different connector service hostname. Contact your Anthropic representative
> for the app ID to use in this URL and in the scope string in step 4, and for
> the connector URL to use in step 4.

**2. Register a desktop client app in your tenant**

Create the public client that Claude Desktop signs in as. It uses PKCE, so it needs no client secret.

1. In **Entra admin center → App registrations → New registration**, set **Name** to `Claude Desktop` (or your preferred name), set **Supported account types** to *Accounts in this organizational directory only*, and add a **Redirect URI** of platform *Mobile and desktop applications* with the value `http://127.0.0.1/callback`.
2. Select **Register**, then note the **Application (client) ID** and **Directory (tenant) ID** shown on the overview page.
3. Under **API permissions → Add a permission → APIs my organization uses**, search for `Anthropic` (or paste the connector app ID from step 1), select **Delegated permissions → access_as_user**, then **Add permissions**.
4. Select **Grant admin consent for \{your organization}**.
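
To show why this client needs no secret, the following sketch builds a standard PKCE (RFC 7636, `S256`) authorization request from the values you registered. It illustrates the general flow and is not Claude Desktop's sign-in code. The helper names and IDs are hypothetical, and the sketch uses the Microsoft identity platform v2.0 `authorize` endpoint.

```python
import base64
import hashlib
import secrets
from urllib.parse import urlencode

REDIRECT_URI = "http://127.0.0.1/callback"
SCOPE = "api://07c030f6-5743-41b7-ba00-0a6e85f37c17/access_as_user offline_access"


def s256_challenge(verifier: str) -> str:
    # Base64url-encoded SHA-256 of the verifier, without padding.
    digest = hashlib.sha256(verifier.encode("ascii")).digest()
    return base64.urlsafe_b64encode(digest).rstrip(b"=").decode("ascii")


# Hypothetical helper; uses the Microsoft identity platform v2.0 endpoint.
def authorize_url(tenant_id: str, client_id: str, verifier: str, state: str) -> str:
    params = {
        "client_id": client_id,
        "response_type": "code",
        "redirect_uri": REDIRECT_URI,
        "scope": SCOPE,
        "state": state,
        "code_challenge": s256_challenge(verifier),
        "code_challenge_method": "S256",
    }
    base = f"https://login.microsoftonline.com/{tenant_id}/oauth2/v2.0/authorize"
    return f"{base}?{urlencode(params)}"


# A fresh random verifier per sign-in; only its hash goes in the URL.
verifier = secrets.token_urlsafe(64)
url = authorize_url("DIRECTORY_TENANT_ID", "APPLICATION_CLIENT_ID", verifier, secrets.token_urlsafe(16))
```

The client sends the verifier itself only when it redeems the authorization code, so an intercepted code is useless without it.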

**3. Send Anthropic your IDs**

Anthropic maintains an allowlist of tenant and client IDs that may call the connector service. Email your Anthropic representative, or open a support ticket, with your Directory (tenant) ID and the Application (client) ID from step 2. Allowlisting is typically completed within two to three business days.

Until the allowlist is updated, sign-in succeeds, but the connector returns *Client application is not authorized for this resource*.

**4. Configure Claude Desktop**

Add a server in the admin console or in the app:

* **[Enterprise Admin Console](/docs/third-party/claude-desktop/admin-console)**: go to **Organization settings → Desktop 3P → Connectors**. Under **Managed MCP servers**, select **Add**.
* **[In-app configuration window](/docs/third-party/claude-desktop/in-app-configuration)**: open **Connectors** and select **Add server**.

Choose **Microsoft 365** under **Remote templates**, and enter these values:

| Field | Value |
| - | - |
| Client ID | The Application (client) ID from step 2 |
| Tenant ID | Your Directory (tenant) ID |
| Scope | `api://07c030f6-5743-41b7-ba00-0a6e85f37c17/access_as_user offline_access` |

In the admin console, select **Save changes**, which deploys the configuration. In the configuration window, select **Save Changes**, then deploy the configuration through your device-management tool.

If you manage configuration through JSON or a plist directly, add the following entry to [`managedMcpServers`](/docs/third-party/claude-desktop/configuration#managedmcpservers).

```json
{
  "name": "m365",
  "url": "https://microsoft365.mcp.claude.com/mcp",
  "transport": "http",
  "oauth": {
    "clientId": "APPLICATION_CLIENT_ID_FROM_STEP_2",
    "tenantId": "DIRECTORY_TENANT_ID",
    "scope": "api://07c030f6-5743-41b7-ba00-0a6e85f37c17/access_as_user offline_access"
  }
}
```
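
The entry involves two different app IDs: your desktop client's ID goes in `clientId`, and the connector app's ID goes in `scope`. A minimal sketch that generates the entry and rejects a mix-up, assuming both of your IDs are GUIDs (the function name and sample IDs are hypothetical):

```python
import json
import uuid

CONNECTOR_APP_ID = "07c030f6-5743-41b7-ba00-0a6e85f37c17"
CONNECTOR_URL = "https://microsoft365.mcp.claude.com/mcp"


# Hypothetical helper that returns one managedMcpServers entry.
def m365_entry(client_id: str, tenant_id: str,
               app_id: str = CONNECTOR_APP_ID, url: str = CONNECTOR_URL) -> dict:
    # uuid.UUID raises ValueError on leftover placeholders.
    client, tenant = str(uuid.UUID(client_id)), str(uuid.UUID(tenant_id))
    if client == app_id.lower():
        raise ValueError("clientId must be the desktop client app from step 2")
    return {
        "name": "m365",
        "url": url,
        "transport": "http",
        "oauth": {
            "clientId": client,
            "tenantId": tenant,
            "scope": f"api://{app_id}/access_as_user offline_access",
        },
    }


# Hypothetical client and tenant IDs.
entry = m365_entry("aaaaaaaa-bbbb-cccc-dddd-eeeeeeeeeeee", "11111111-2222-3333-4444-555555555555")
print(json.dumps(entry, indent=2))
```

For a FedRAMP or GovCloud deployment, pass the `app_id` and `url` values from your Anthropic representative.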

### Allow the required network hosts

In addition to the [base egress hosts](/docs/third-party/claude-desktop/firewall), Claude Desktop needs outbound HTTPS access to these hosts:

| Host | Purpose |
| - | - |
| `login.microsoftonline.com` | Microsoft Entra sign-in |
| `microsoft365.mcp.claude.com` | The connector service (on FedRAMP or GovCloud, substitute your deployment's hostname) |

The connector service itself calls `graph.microsoft.com` from Anthropic's infrastructure, so user devices do not need egress to Graph.

If your firewall or secure web gateway filters traffic by application, also allow Model Context Protocol (MCP) traffic to the connector service's host. Such equipment can classify the connection as MCP traffic and block it even when the host is allowed.
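
As a first check from a user device, you can test whether a TLS handshake to each host succeeds. This sketch assumes direct egress on port 443 with no explicit proxy, and the function names are hypothetical.

```python
import socket
import ssl

HOSTS = ["login.microsoftonline.com", "microsoft365.mcp.claude.com"]


def tls_handshake(host: str, timeout: float = 5.0) -> None:
    # Assumption: the device connects directly, without an HTTP proxy.
    context = ssl.create_default_context()
    with socket.create_connection((host, 443), timeout=timeout) as sock:
        with context.wrap_socket(sock, server_hostname=host):
            pass  # The handshake completes inside wrap_socket.


# Hypothetical helper: maps each failing host to its error message.
def unreachable_hosts(hosts, probe=tls_handshake) -> dict:
    failures = {}
    for host in hosts:
        try:
            probe(host)
        except OSError as exc:  # Covers DNS, timeout, and TLS errors.
            failures[host] = str(exc)
    return failures
```

Call `unreachable_hosts(HOSTS)` on the device. An empty result shows only that the hosts accept a TLS connection; a gateway that filters by application can still block MCP traffic afterward.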

### Sign in as a user

After the configuration is deployed, each user opens **Plugins** in Claude Desktop and selects **Add** next to Microsoft 365 under **From your organization**. Their browser opens to your tenant's sign-in page; once they consent, the connector is ready to use in conversations.

## Control write actions on the remote connector

Claude can take a write action for a user through the remote connector once the matching write scope is approved for that user on the Anthropic connector app. The Entra admin center lists that app under **Enterprise applications** as **M365 MCP Server for Claude**.

The write scopes are `Mail.Send`, `Mail.ReadWrite`, `MailboxSettings.ReadWrite`, `Calendars.ReadWrite`, `Files.ReadWrite.All`, `ChatMessage.Send`, `ChannelMessage.Send`, and `Chat.Create`. A tenant that approved the connector before Anthropic added the write scopes stays read-only until the write scopes are approved. To see which scopes your tenant has approved, open the app's **Permissions** page as described in [Revoke write scopes on the remote connector](#revoke-write-scopes-on-the-remote-connector).
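
You can also audit approvals programmatically. The sketch below assumes you already fetched the connector app's `oAuth2PermissionGrant` objects from Microsoft Graph, where `consentType` is `AllPrincipals` for tenant-wide consent and `Principal` for a single user. The function name and sample data are hypothetical.

```python
WRITE_SCOPES = {
    "Mail.Send", "Mail.ReadWrite", "MailboxSettings.ReadWrite", "Calendars.ReadWrite",
    "Files.ReadWrite.All", "ChatMessage.Send", "ChannelMessage.Send", "Chat.Create",
}


# Hypothetical helper: returns (tenant-wide write scopes, write scopes per user).
def audit_write_scopes(grants: list) -> tuple:
    tenant_wide, per_user = set(), {}
    for grant in grants:
        # A grant's scope field is a space-separated string.
        writes = set(grant["scope"].split()) & WRITE_SCOPES
        if grant["consentType"] == "AllPrincipals":
            tenant_wide |= writes
        elif writes:
            per_user.setdefault(grant["principalId"], set()).update(writes)
    return tenant_wide, per_user


# Hypothetical grants: a read-only tenant and one user who can send mail.
grants = [
    {"consentType": "AllPrincipals", "principalId": None, "scope": "User.Read Mail.Read"},
    {"consentType": "Principal", "principalId": "user-a", "scope": "Mail.Send"},
]
tenant_wide, per_user = audit_write_scopes(grants)
```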

These controls apply to the connector service at `microsoft365.mcp.claude.com`. For write actions on a FedRAMP or GovCloud deployment, contact your Anthropic representative.

> [!WARNING]
>
> The Microsoft 365 connector in claude.ai uses the same connector app. When an administrator approves the write scopes for the whole tenant, for either product, write actions become available to every remote connector user in that tenant. Both the admin consent link in [Set up the remote connector](#set-up-the-remote-connector) and **Grant admin consent for \{your organization}** on the **M365 MCP Server for Claude** app's **Permissions** page approve every permission the connector requests, including the write scopes.

Choose a control based on who should be able to take write actions:

| Who gets write actions | What you do | Where it's enforced |
| - | - | - |
| Every remote connector user | Open the [admin consent link](#set-up-the-remote-connector) and select **Accept** | Microsoft Entra |
| Specific users | Revoke the write scopes for the tenant, then [grant them user by user](#limit-remote-connector-write-actions-to-specific-users) | Microsoft Entra |
| Nobody | [Revoke the write scopes](#revoke-write-scopes-on-the-remote-connector) | Microsoft Entra |
| Users on devices you choose | [Block the write tools](#block-remote-connector-write-tools-in-claude-desktop) with `toolPolicy` on the other devices | Claude Desktop managed configuration |

### Revoke write scopes on the remote connector

Revoking a write scope for the tenant turns off the matching write actions for remote connector users and for claude.ai users in the same tenant. You need the Cloud Application Administrator or Application Administrator role in Microsoft Entra.

1. In the [Microsoft Entra admin center](https://entra.microsoft.com), go to **Enterprise applications** and remove the application type filter next to the search box.
2. Search for **M365 MCP Server for Claude** and open it.
3. Go to **Permissions** and open the **Admin consent** tab, which shows the permissions approved for the whole tenant. If no write scope is listed, none is approved for the tenant.
4. For each write scope in the Microsoft Graph list, select the scope, select **…**, select **Revoke permission**, and confirm. The scope disappears from the tab.
5. Open the **User consent** tab, which shows the permissions granted to individual users. The admin center can't revoke these grants. To remove a write scope listed here, use Microsoft Graph or PowerShell as described in Microsoft's [Review permissions granted to enterprise applications](https://learn.microsoft.com/en-us/entra/identity/enterprise-apps/manage-application-permissions).
6. If your tenant allows user consent, [require assignment on the connector app](#require-assignment-on-the-connector-app) so that only an administrator can approve its permissions.

Write tools still appear in Claude Desktop after the scopes are revoked, and calls to them fail. To remove the tools from sessions, also [block them in Claude Desktop](#block-remote-connector-write-tools-in-claude-desktop).
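
For the per-user grants in step 5, one approach is to rewrite each grant's scope string without the write scopes and delete the grant if nothing remains. This sketch only plans the Microsoft Graph request and doesn't send it. It assumes the `oauth2PermissionGrants` endpoints, and the function name and grant ID are hypothetical. Check it against Microsoft's article before you run it against a tenant.

```python
WRITE_SCOPES = {
    "Mail.Send", "Mail.ReadWrite", "MailboxSettings.ReadWrite", "Calendars.ReadWrite",
    "Files.ReadWrite.All", "ChatMessage.Send", "ChannelMessage.Send", "Chat.Create",
}


# Hypothetical helper: returns (method, path, body), or None if no change is needed.
def plan_revocation(grant: dict):
    scopes = grant["scope"].split()
    kept = [scope for scope in scopes if scope not in WRITE_SCOPES]
    if len(kept) == len(scopes):
        return None  # The grant has no write scopes.
    path = f"/oauth2PermissionGrants/{grant['id']}"
    if not kept:
        return "DELETE", path, None
    # Assumption: PATCH replaces the whole scope string.
    return "PATCH", path, {"scope": " ".join(kept)}


# Hypothetical grant.
print(plan_revocation({"id": "grant-1", "scope": "Mail.Read Mail.Send"}))
```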

### Limit remote connector write actions to specific users

Microsoft Entra can record consent for a single user instead of the whole tenant. Keep the read scopes approved for the tenant, and grant the write scopes only to the users who need them. You need at least the Cloud Application Administrator role in Microsoft Entra.

1. Follow [Revoke write scopes on the remote connector](#revoke-write-scopes-on-the-remote-connector) so that no write scope is approved for the tenant.
2. For each user, follow Microsoft's [Grant consent on behalf of a single user](https://learn.microsoft.com/en-us/entra/identity/enterprise-apps/grant-consent-single-user) procedure. Use `07c030f6-5743-41b7-ba00-0a6e85f37c17` as the client application, Microsoft Graph as the resource, and the write scopes the user needs as the permissions.
3. If a user already has a grant for the connector app on the **User consent** tab, update that grant. Microsoft's script creates a new grant and assumes none exists.
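
Steps 2 and 3 amount to a create-or-update decision, sketched here as a function that plans the Microsoft Graph request without sending it. It assumes `grants` holds the connector app's existing grants. In a Graph grant, `clientId` and `resourceId` are service principal object IDs, so look up the object ID for the app ID in step 2 first. The function name and sample IDs are hypothetical.

```python
# Hypothetical helper: returns (method, path, body) for one user.
def upsert_user_grant(grants, connector_sp_id, graph_sp_id, user_id, scopes):
    for grant in grants:
        if (grant["consentType"] == "Principal"
                and grant["principalId"] == user_id
                and grant["resourceId"] == graph_sp_id):
            # Merge so the update keeps scopes the user already has.
            merged = set(grant["scope"].split()) | set(scopes)
            return ("PATCH", f"/oauth2PermissionGrants/{grant['id']}",
                    {"scope": " ".join(sorted(merged))})
    return "POST", "/oauth2PermissionGrants", {
        "clientId": connector_sp_id,  # Object ID, not the app ID.
        "consentType": "Principal",   # Consent for one user only.
        "principalId": user_id,
        "resourceId": graph_sp_id,
        "scope": " ".join(sorted(scopes)),
    }


# Hypothetical IDs.
existing = [{"id": "grant-1", "consentType": "Principal", "principalId": "user-a",
             "resourceId": "graph-sp", "scope": "Mail.Send"}]
update = upsert_user_grant(existing, "connector-sp", "graph-sp", "user-a", ["Chat.Create"])
create = upsert_user_grant(existing, "connector-sp", "graph-sp", "user-b", ["Mail.Send"])
```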

Keep the limit in place after you create the grants:

* **Fix a failed write action with a per-user grant**: add the missing scope to that user's grant. Don't use the admin consent link or the **Grant admin consent for \{your organization}** button on the **M365 MCP Server for Claude** app's **Permissions** page, even when a permission error points you to them. Both approve the write scopes for every user.
* **Revoke again after tenant-wide consent**: if you use the admin consent link or the **Grant admin consent for \{your organization}** button to approve a permission that Anthropic adds later, repeat [Revoke write scopes on the remote connector](#revoke-write-scopes-on-the-remote-connector) afterward.
* **Use a script to change who has write actions**: each grant covers one user and can't target a group. Create a grant when a user gains write actions, and delete it with Microsoft Graph or PowerShell when they lose them.
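
Because a grant can't target a group, a script can compare a list of intended users (for example, the members of a group you maintain) with the current per-user grants. A minimal sketch, assuming you already fetched both lists; the function name and sample data are hypothetical:

```python
WRITE_SCOPES = {
    "Mail.Send", "Mail.ReadWrite", "MailboxSettings.ReadWrite", "Calendars.ReadWrite",
    "Files.ReadWrite.All", "ChatMessage.Send", "ChannelMessage.Send", "Chat.Create",
}


# Hypothetical helper: returns (users who need write scopes, grant IDs to delete).
def reconcile(intended_users: set, grants: list) -> tuple:
    # Only per-user grants that contain at least one write scope matter here.
    write_grants = [
        grant for grant in grants
        if grant["consentType"] == "Principal"
        and set(grant["scope"].split()) & WRITE_SCOPES
    ]
    current_writers = {grant["principalId"] for grant in write_grants}
    to_grant = sorted(intended_users - current_writers)
    to_delete = sorted(grant["id"] for grant in write_grants
                       if grant["principalId"] not in intended_users)
    return to_grant, to_delete


# Hypothetical data: user-b gains write actions and user-c loses them.
grants = [
    {"id": "g1", "consentType": "Principal", "principalId": "user-a", "scope": "Mail.Send"},
    {"id": "g2", "consentType": "Principal", "principalId": "user-c", "scope": "Chat.Create"},
]
print(reconcile({"user-a", "user-b"}, grants))  # (['user-b'], ['g2'])
```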

### Require assignment on the connector app

When an app requires assignment, Microsoft Entra accepts only administrator consent for its permissions, even if your tenant's user consent settings would otherwise let users consent for themselves. Only assigned users can get a token for the app, so assign people before you turn the setting on.

1. In the [Microsoft Entra admin center](https://entra.microsoft.com), go to **Enterprise applications** and open **M365 MCP Server for Claude**.
2. Under **Users and groups**, add every user or group that uses the connector in Claude Desktop or claude.ai, including people who only read.
3. Go to **Properties** and set **Assignment required?** to **Yes**.

If people in your tenant also use the connector in claude.ai, make the same change on the **M365 MCP Client for Claude** app, as described in [Set up the Microsoft 365 connector](https://support.claude.com/en/articles/12542951-set-up-the-microsoft-365-connector).
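
If you automate this change, order matters: assign first, then require assignment. The sketch below plans the Microsoft Graph requests in that order without sending them. The function name and sample IDs are hypothetical.

```python
# Hypothetical helper: returns an ordered list of (method, path, body).
def plan_require_assignment(sp_id: str, principal_ids: list, app_role_id: str) -> list:
    if not principal_ids:
        raise ValueError("assign at least one user or group first")
    requests = [
        ("POST", f"/servicePrincipals/{sp_id}/appRoleAssignedTo",
         {"principalId": pid, "resourceId": sp_id, "appRoleId": app_role_id})
        for pid in principal_ids
    ]
    # Turn the setting on last so assigned users keep access throughout.
    requests.append(("PATCH", f"/servicePrincipals/{sp_id}",
                     {"appRoleAssignmentRequired": True}))
    return requests


# Hypothetical service principal, group, user, and app role IDs.
plan = plan_require_assignment("connector-sp", ["group-1", "user-a"], "APP_ROLE_ID")
```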

### Block remote connector write tools in Claude Desktop

Set each write tool to `"blocked"` in the `toolPolicy` of the `m365` entry in [`managedMcpServers`](/docs/third-party/claude-desktop/configuration#tool-permissions-for-managed-mcp-servers). Find each write tool's name and the scope it needs in the [Microsoft 365 connector security guide](https://support.claude.com/en/articles/12684923-microsoft-365-connector-security-guide). For example, this entry blocks three of the write tools:

```json
{
  "name": "m365",
  "url": "https://microsoft365.mcp.claude.com/mcp",
  "transport": "http",
  "oauth": {
    "clientId": "APPLICATION_CLIENT_ID_FROM_STEP_2",
    "tenantId": "DIRECTORY_TENANT_ID",
    "scope": "api://07c030f6-5743-41b7-ba00-0a6e85f37c17/access_as_user offline_access"
  },
  "toolPolicy": {
    "outlook_send_mail": "blocked",
    "outlook_create_event": "blocked",
    "sharepoint_upload_file": "blocked"
  }
}
```

Claude Desktop removes a blocked tool from Claude's session, and connector settings show the tool as blocked by your organization. To allow write tools for one group, deploy the entry without the blocks to that group's devices through your device-management tool.
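
To keep the two deployments in sync, you can derive the blocked entry from the unblocked one. This sketch uses only the three example tools, not the full list from the security guide, and the function name is hypothetical.

```python
import copy

# Partial list: add the remaining write tools from the security guide.
WRITE_TOOLS = ["outlook_send_mail", "outlook_create_event", "sharepoint_upload_file"]


# Hypothetical helper: returns a copy of the entry with the given tools blocked.
def with_blocked_tools(entry: dict, tools: list) -> dict:
    blocked = copy.deepcopy(entry)  # Leave the original entry unchanged.
    policy = blocked.setdefault("toolPolicy", {})
    policy.update({tool: "blocked" for tool in tools})
    return blocked


writers_entry = {
    "name": "m365",
    "url": "https://microsoft365.mcp.claude.com/mcp",
    "transport": "http",
    "oauth": {
        "clientId": "APPLICATION_CLIENT_ID_FROM_STEP_2",
        "tenantId": "DIRECTORY_TENANT_ID",
        "scope": "api://07c030f6-5743-41b7-ba00-0a6e85f37c17/access_as_user offline_access",
    },
}
default_entry = with_blocked_tools(writers_entry, WRITE_TOOLS)
```

Deploy `writers_entry` to the group's devices and `default_entry` to the rest.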

A block doesn't change the scopes approved in Microsoft Entra. On a device without the block, the same user can still take write actions, so also use one of the Entra controls to limit the user's account.
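
The two layers combine roughly as follows. This is a simplified model of the behavior described on this page, not Claude Desktop's logic. The function name, the outcome labels, and the pairing of `outlook_send_mail` with `Mail.Send` are assumptions.

```python
# Hypothetical model of one write tool for one user on one device.
def write_outcome(tool, scope, tool_policy, tenant_scopes, user_scopes) -> str:
    if tool_policy.get(tool) == "blocked":
        return "removed"  # Device layer: the tool is not in the session.
    if scope in tenant_scopes or scope in user_scopes:
        return "allowed"  # Entra layer: approved for the tenant or the user.
    return "fails"        # The tool appears, but calls to it fail.


# Assumption: outlook_send_mail needs Mail.Send.
approved = {"Mail.Send"}
managed = write_outcome("outlook_send_mail", "Mail.Send", {"outlook_send_mail": "blocked"}, approved, set())
unmanaged = write_outcome("outlook_send_mail", "Mail.Send", {}, approved, set())
print(managed, unmanaged)  # removed allowed
```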

## How the connection works

The desktop app authenticates with an app registration you create in your own Microsoft Entra tenant, and Anthropic's Microsoft 365 connector service performs the Microsoft Graph calls on the signed-in user's behalf.

Anthropic's connector service receives the desktop's delegated access token on each request and exchanges it, on behalf of the user, for a short-lived Graph token. Neither token is persisted server-side beyond the request, and Anthropic never holds your tenant's client secrets or the user's refresh token (the refresh token stays encrypted on the user's device).
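
For reference, an exchange of this kind in the Microsoft identity platform on-behalf-of flow looks roughly like the request below. It is a generic sketch, not Anthropic's implementation: it shows the flow's certificate-based variant, and the function name and sample values are hypothetical. The code builds the request and doesn't send it.

```python
from urllib.parse import urlencode
from urllib.request import Request


# Hypothetical helper for a generic on-behalf-of token request.
def obo_request(tenant_id: str, service_client_id: str, user_token: str, service_assertion: str, scope: str) -> Request:
    form = {
        "grant_type": "urn:ietf:params:oauth:grant-type:jwt-bearer",
        "requested_token_use": "on_behalf_of",
        "client_id": service_client_id,
        # In the certificate-based variant, a service proves its identity with a signed JWT of its own.
        "client_assertion_type": "urn:ietf:params:oauth:client-assertion-type:jwt-bearer",
        "client_assertion": service_assertion,
        "assertion": user_token,  # The access token received from the desktop.
        "scope": scope,
    }
    return Request(
        f"https://login.microsoftonline.com/{tenant_id}/oauth2/v2.0/token",
        data=urlencode(form).encode("ascii"),
        headers={"Content-Type": "application/x-www-form-urlencoded"},
    )


request = obo_request("DIRECTORY_TENANT_ID", "SERVICE_CLIENT_ID", "USER_ACCESS_TOKEN", "SERVICE_JWT", "GRAPH_SCOPE")
```

The request carries the user's access token and the service's own credential. It needs neither a secret from your tenant nor the user's refresh token.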

## Troubleshoot sign-in errors

These errors can appear during [setup](#set-up-the-remote-connector). If the connection fails with no Microsoft sign-in page, or `main.log` shows `Unexpected content type: text/html`, see [MCP server sign-in](/docs/third-party/claude-desktop/mcp-sign-in#troubleshoot-sign-in).

| Error | Cause | Fix |
| - | - | - |
| `AADSTS50011` redirect mismatch | Redirect URI is not exactly `http://127.0.0.1/callback`, or was registered under *Web* instead of *Mobile and desktop applications* | Re-check step 2.1 |
| `AADSTS50194` multi-tenant required | Tenant ID is missing from the configuration | Add the Tenant ID in step 4 |
| `AADSTS65001` admin consent required | Step 1 was not completed, or step 2.4 was skipped | Complete admin consent |
| `Client application is not authorized for this resource` | Anthropic allowlist not yet updated | Wait for confirmation from step 3 |
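
If you triage reports from many users, a short script can match error text against this table. A minimal sketch, assuming the error strings appear verbatim in the text you collect; the function name and sample message are hypothetical:

```python
FIXES = {
    "AADSTS50011": "Re-check the redirect URI in step 2.1",
    "AADSTS50194": "Add the Tenant ID in step 4",
    "AADSTS65001": "Complete admin consent (step 1 and step 2.4)",
    "Client application is not authorized for this resource": "Wait for confirmation from step 3",
    "Unexpected content type: text/html": "See MCP server sign-in troubleshooting",
}


# Hypothetical helper: returns the fix for each known error found in the text.
def suggest_fixes(text: str) -> list:
    return [fix for marker, fix in FIXES.items() if marker in text]


# Hypothetical sample message.
print(suggest_fixes("Sign-in failed: AADSTS50194"))  # ['Add the Tenant ID in step 4']
```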