# Connect to Salesforce
Source: https://claude.com/docs/third-party/claude-desktop/connectors-salesforce

Give Claude access to your Salesforce org through Salesforce's plugin and hosted MCP server, set up in the Enterprise Admin Console or managed configuration.

The Salesforce plugin and Salesforce's hosted MCP server let Claude work with your organization's Salesforce records. The plugin's marketplace is one of the preconfigured [plugin marketplaces](/docs/third-party/claude-desktop/plugin-marketplaces) Claude Desktop offers.

## Set up Salesforce

> [!NOTE]
>
> If your org runs on Salesforce Government Cloud, confirm with Salesforce whether its hosted MCP servers are available there before you start.

**1. Prepare your Salesforce org**

A Salesforce admin completes these steps in your Salesforce org. A production org needs Salesforce's usage-based billing in place first; a sandbox org doesn't.

1. Register Claude Desktop as an agent in Salesforce's Headless Toolkit App, following Salesforce's [Set Up Your Org](https://developer.salesforce.com/docs/platform/hosted-mcp-servers/guide/setup-overview.html) guide. Register it as an agent that runs on each user's local machine, not on a provider's server. In the **Redirect URL** field, enter `http://localhost:53280/callback`.
2. Copy the agent's **Consumer Key**. You enter it as the client ID when you add the MCP server entry. An agent that runs on a local machine doesn't need the consumer secret.
3. Activate the **Salesforce** MCP server, following Salesforce's [Activate MCP Servers](https://developer.salesforce.com/docs/platform/hosted-mcp-servers/guide/activate-mcp-servers.html) guide.
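
The redirect URL points at port 53280 on the user's own machine. A minimal sketch for checking whether that port is free on a device. The helpers `callback_address` and `port_is_free` are hypothetical names, not part of Claude Desktop or Salesforce.

```python
import socket
from urllib.parse import urlsplit

# The redirect URL registered in the Headless Toolkit App.
REDIRECT_URL = "http://localhost:53280/callback"


def callback_address(url: str) -> tuple[str, int]:
    """Hypothetical helper: split a redirect URL into host and port."""
    parts = urlsplit(url)
    return parts.hostname, parts.port


def port_is_free(host: str, port: int) -> bool:
    """Hypothetical helper: return True if an IPv4 socket can bind to host:port."""
    try:
        with socket.socket(socket.AF_INET, socket.SOCK_STREAM) as sock:
            sock.bind((host, port))
    except OSError:
        return False
    return True


host, port = callback_address(REDIRECT_URL)
print(f"{host}:{port} is {'free' if port_is_free(host, port) else 'unavailable'}")
```

The check covers IPv4 only and reflects the moment it runs.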

**2. Add the Salesforce marketplace**

**In the Enterprise Admin Console.** Go to [claude.ai](https://claude.ai) → **Organization settings** and open the **Plugins** page under **Desktop 3P**. Under **Plugin marketplaces**, click **Add** and choose **Salesforce** under **From partners**. In the new entry, make sure that **Ref** is `claude-prod-ga`. Leave **Installation** empty and click **Save changes**.

**With MDM or a bootstrap server.** Add this entry to the [`allowedPluginMarketplaces`](/docs/third-party/claude-desktop/configuration#allowedpluginmarketplaces) key of your managed configuration or bootstrap response:

```json
{
  "source": "github",
  "repo": "salesforce/salesforce-skills",
  "ref": "claude-prod-ga"
}
```

Either way, the marketplace's installation preference stays **available**, so each user installs the plugin once, as described in step 4. To install the plugin on every device without user action instead, set the ref to a full 40-character commit SHA and the installation preference to `auto_install`. [Marketplace installation preferences](/docs/third-party/claude-desktop/plugin-marketplaces#marketplace-installation-preferences) explains why the SHA is required, and [Roll out marketplace updates](/docs/third-party/claude-desktop/plugin-marketplaces#roll-out-marketplace-updates) explains how to move to a newer release.
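
One way to get that SHA is to resolve `claude-prod-ga` with `git ls-remote`. This is a minimal sketch, assuming Git is installed and the ref is a branch or tag in the GitHub repository. The helper names and the sample SHA are hypothetical, and the output pins the ref only: you still set the installation preference yourself.

```python
import json
import re
import subprocess

REPO = "salesforce/salesforce-skills"
REF = "claude-prod-ga"


def list_remote(repo: str, ref: str) -> str:
    """Hypothetical helper: list matching refs, including peeled annotated tags."""
    command = ["git", "ls-remote", f"https://github.com/{repo}.git", ref, f"{ref}^{{}}"]
    return subprocess.run(command, check=True, capture_output=True, text=True).stdout


def commit_sha(listing: str, ref: str) -> str:
    """Hypothetical helper: pick the commit SHA for ref from ls-remote output."""
    refs = {}
    for line in listing.splitlines():
        sha, name = line.split("\t")
        refs[name] = sha
    # An annotated tag's "^{}" line holds the commit, so check it first.
    for name in (f"refs/tags/{ref}^{{}}", f"refs/tags/{ref}", f"refs/heads/{ref}"):
        if re.fullmatch(r"[0-9a-f]{40}", refs.get(name, "")):
            return refs[name]
    raise ValueError(f"no full commit SHA found for {ref}")


# Hypothetical listing with a made-up SHA. Use list_remote(REPO, REF) for real output.
sample = "a" * 40 + f"\trefs/heads/{REF}\n"
entry = {"source": "github", "repo": REPO, "ref": commit_sha(sample, REF)}
print(json.dumps(entry, indent=2))
```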

**3. Add the Salesforce MCP server**

**In the Enterprise Admin Console.** Go to [claude.ai](https://claude.ai) → **Organization settings** and open the **Connectors** page under **Desktop 3P**. Under **Managed MCP servers**, click **Add → Blank**, fill in the entry with the values in the table below, and click **Save changes**. [Set up sign-in for managed MCP servers](/docs/third-party/claude-desktop/mcp-sign-in) explains each **OAuth** field. [Configuration updates](/docs/third-party/claude-desktop/admin-console#configuration-updates) explains how users' apps pick up console changes.

| Field | Value |
| - | - |
| **Name** | `salesforce` |
| **Transport** | **Streamable HTTP** |
| **URL** | `https://api.salesforce.com/platform/mcp/v1/platform/headless` |
| **OAuth** | **Bring your own client** |
| **Client ID** | The Consumer Key from step 1 |
| **Authorization server** | `["https://login.salesforce.com"]` |
| **Callback host** | `localhost` |

**With MDM or a bootstrap server.** Add this entry to the [`managedMcpServers`](/docs/third-party/claude-desktop/configuration#managedmcpservers) key of your managed configuration or bootstrap response:

```json
{
  "name": "salesforce",
  "transport": "http",
  "url": "https://api.salesforce.com/platform/mcp/v1/platform/headless",
  "oauth": {
    "clientId": "YOUR_CONSUMER_KEY",
    "authorizationServer": ["https://login.salesforce.com"],
    "callbackHost": "localhost"
  }
}
```

Keep the name `salesforce` exactly as shown. The Salesforce plugin defines an MCP server with this name. Claude Desktop matches your entry to that server by name and connects it with your client ID. Without the entry, users get the plugin's skills but not its Salesforce tools.

Enter exactly one URL as the authorization server. To send users to your org's My Domain login page instead of the shared Salesforce login page, enter that URL, for example `["https://yourorg.my.salesforce.com"]`.
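
If you deploy the entry through MDM or a bootstrap server, you can test these rules before rollout. This minimal sketch checks only the rules stated on this page, not Claude Desktop's own validation. `find_problems` is a hypothetical helper, and requiring `https://` for the login URL is an assumption based on the examples above.

```python
def find_problems(entry: dict) -> list[str]:
    """Hypothetical helper: list the ways an entry breaks this page's rules."""
    problems = []
    oauth = entry.get("oauth", {})
    # The plugin's server is matched by name, so the name must be exact.
    if entry.get("name") != "salesforce":
        problems.append("name must be exactly 'salesforce'")
    if oauth.get("clientId") in (None, "", "YOUR_CONSUMER_KEY"):
        problems.append("clientId must be the agent's Consumer Key")
    servers = oauth.get("authorizationServer")
    if not isinstance(servers, list) or len(servers) != 1:
        problems.append("authorizationServer must list exactly one URL")
    elif not str(servers[0]).startswith("https://"):
        # Assumption: login URLs use HTTPS, as in every example on this page.
        problems.append("authorizationServer URL should use https://")
    if oauth.get("callbackHost") != "localhost":
        problems.append("callbackHost must match the redirect URL host, localhost")
    return problems


# A My Domain entry whose Consumer Key placeholder was never replaced.
draft = {
    "name": "salesforce",
    "transport": "http",
    "url": "https://api.salesforce.com/platform/mcp/v1/platform/headless",
    "oauth": {
        "clientId": "YOUR_CONSUMER_KEY",
        "authorizationServer": ["https://yourorg.my.salesforce.com"],
        "callbackHost": "localhost",
    },
}
for problem in find_problems(draft):
    print(problem)
```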

For a Salesforce sandbox org, complete step 1 in the sandbox and enter the sandbox's login URL as the authorization server, for example `["https://test.salesforce.com"]`. Set the MCP server entry's URL to `https://api.salesforce.com/platform/mcp/v1/sandbox/platform/headless`.
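
Production and sandbox entries differ in the server URL, the login URL, and the Consumer Key. A minimal sketch that generates either entry, for example in a script that builds your bootstrap response. The URLs come from this page; `salesforce_entry` and its parameters are hypothetical.

```python
import json
from typing import Optional

BASE = "https://api.salesforce.com/platform/mcp/v1"


def salesforce_entry(
    consumer_key: str, sandbox: bool = False, login_url: Optional[str] = None
) -> dict:
    """Hypothetical helper: build the managedMcpServers entry for one org."""
    path = "sandbox/platform/headless" if sandbox else "platform/headless"
    shared_login = (
        "https://test.salesforce.com" if sandbox else "https://login.salesforce.com"
    )
    return {
        "name": "salesforce",
        "transport": "http",
        "url": f"{BASE}/{path}",
        "oauth": {
            # Use the key from the org where you completed step 1.
            "clientId": consumer_key,
            # An explicit login_url (such as My Domain) replaces the shared page.
            "authorizationServer": [login_url or shared_login],
            "callbackHost": "localhost",
        },
    }


print(json.dumps(salesforce_entry("YOUR_CONSUMER_KEY", sandbox=True), indent=2))
```

Deriving both default URLs from one `sandbox` flag helps avoid pairing a sandbox login page with the production server URL.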

On Claude Desktop versions earlier than 20.12914.0, devices need Git installed to fetch the marketplace. On every version, devices need outbound HTTPS access to `github.com`, `api.salesforce.com`, and your Salesforce login host.
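
To test that access from a device, you can try a TLS handshake with each host. This is a minimal sketch, assuming the device connects directly on port 443; it ignores proxy settings, so a failure behind a proxy doesn't prove Claude Desktop is blocked. All function names are hypothetical.

```python
import socket
import ssl
from urllib.parse import urlsplit


def required_hosts(login_url: str) -> list[str]:
    """Hypothetical helper: list the hosts a device must reach."""
    return ["github.com", "api.salesforce.com", urlsplit(login_url).hostname]


def https_reachable(host: str, timeout: float = 5.0) -> bool:
    """Hypothetical helper: return True if a verified TLS handshake succeeds."""
    context = ssl.create_default_context()
    try:
        # Assumption: a direct connection on port 443, with no proxy.
        with socket.create_connection((host, 443), timeout=timeout) as raw:
            with context.wrap_socket(raw, server_hostname=host):
                return True
    except OSError:  # Covers DNS, timeout, connection, and TLS errors.
        return False


def report(login_url: str) -> None:
    """Hypothetical helper: print one status line per required host."""
    for host in required_hosts(login_url):
        print(f"{host}: {'ok' if https_reachable(host) else 'unreachable'}")
```

Call `report("https://login.salesforce.com")`, or pass the URL you entered as the authorization server.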

**4. Have users install the plugin and connect**

Each user does the following in Claude Desktop:

1. Open **Plugins**. In the section that has your marketplace's name, select the Salesforce plugin and click **Add** to install it.
2. Go back to **Plugins** and click **Add** next to **salesforce** under **From your organization**.
3. Sign in to Salesforce in the browser.

## Move from the Salesforce beta

If your MCP server entry's URL ends in `headless-360`, you set up Salesforce's beta. Salesforce retires that server on March 8, 2027. To move before then:

1. Complete all of step 1 of [Set up Salesforce](#set-up-salesforce). You get a new **Consumer Key**.
2. Change your marketplace entry and your MCP server entry, including any copies in a group's [permission policy](/docs/third-party/claude-desktop/admin-console#per-group-permission-policies), to the values in steps 2 and 3.
3. Have each user install and connect the new Salesforce plugin, as described in step 4 of the setup. The beta's plugin stops working once you change the entries.
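
Copies of the beta entry are easy to miss. A minimal sketch that finds them, assuming you have your configuration as JSON. It searches every nesting level, so it doesn't depend on the layout. `beta_entries`, the `exampleGroup` key, and the `example.invalid` URL are hypothetical.

```python
from collections.abc import Iterator


def beta_entries(node: object) -> Iterator[dict]:
    """Hypothetical helper: yield every object whose url ends in headless-360."""
    if isinstance(node, dict):
        url = node.get("url")
        if isinstance(url, str) and url.rstrip("/").endswith("headless-360"):
            yield node
        for value in node.values():
            yield from beta_entries(value)
    elif isinstance(node, list):
        for item in node:
            yield from beta_entries(item)


# Hypothetical layout: the top-level entry is migrated, a nested copy is not.
config = {
    "managedMcpServers": [
        {
            "name": "salesforce",
            "url": "https://api.salesforce.com/platform/mcp/v1/platform/headless",
        }
    ],
    "exampleGroup": [{"name": "copy", "url": "https://example.invalid/headless-360"}],
}
for entry in beta_entries(config):
    print("still on the beta:", entry["url"])
```

The search finds MCP server entries only, so review marketplace entries separately.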