# Write a credential helper
Source: https://claude.com/docs/third-party/claude-desktop/credential-helper

Supply Claude Desktop on 3P with a short-lived inference token by running an executable you provide.

A credential helper is an executable on the user's machine that prints an inference token to stdout. Claude Desktop on 3P runs the helper whenever the app needs a credential for the configured inference provider, caches the result for a configurable time, and re-runs the helper when the credential expires. Use a helper when your token comes from an internal secret broker, a CLI, or an SSO flow that the built-in interactive sign-in options don't cover.

Configure the helper with the `inferenceCredentialHelper` key. The [Configuration reference](/docs/third-party/claude-desktop/configuration#inferencecredentialhelper) lists every helper-related key.

Install the helper on every device in a folder that only administrators can change, and set the key to the helper's full path. [Use a different helper path on Windows](#use-a-different-helper-path-on-windows) gives an example Windows path and explains how one configuration can serve Windows devices alongside macOS or Linux devices.

> [!NOTE]
>
> `inferenceCredentialHelper` supplies credentials for the inference connection only. An MCP server deployed through [`managedMcpServers`](/docs/third-party/claude-desktop/configuration#managedmcpservers) uses the separate per-server `headersHelper` key. See [Short-lived credentials with a headers helper](/docs/third-party/claude-desktop/managed-mcp-servers#short-lived-credentials-with-a-headers-helper).

## What the helper must do

Claude Desktop runs the executable at the configured path and reads stdout. The executable receives no arguments unless you set [`inferenceCredentialHelperArgs`](#pass-arguments-to-the-helper). The exit code must be `0`. Anything written to stderr is logged for diagnostics but otherwise ignored.

Stdout must contain exactly one of the following, with no banners, prompts, or log lines mixed in:

* **A single bare token.** The whole trimmed stdout becomes the bearer token.
* **A JSON object**, when the helper also supplies request headers:

  ```json
  { "token": "...", "headers": { "X-Org-Route": "prod" } }
  ```

  Headers from the JSON object are merged over [`inferenceCustomHeaders`](/docs/third-party/claude-desktop/configuration#inferencecustomheaders); the helper's value wins on a conflict.
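
The following is a minimal sketch of a helper that produces either output format and keeps diagnostics on stderr. The `fetch_token` and `format_output` functions and the token value are hypothetical placeholders; a real helper would call your secret broker, CLI, or SSO flow.

```python
import json
import sys


def fetch_token():
    """Hypothetical placeholder: replace with a call to your token source."""
    # Diagnostics go to stderr so they never mix with the token.
    print("requesting token from broker", file=sys.stderr)
    return "example-token"


def format_output(token, headers=None):
    """Return a bare token, or a JSON object when headers are supplied."""
    if headers:
        return json.dumps({"token": token, "headers": headers})
    return token


if __name__ == "__main__":
    # The only write to stdout in the whole script.
    print(format_output(fetch_token(), {"X-Org-Route": "prod"}))
```

Writing to stdout in a single place makes it easier to keep stray output out. If `fetch_token` raises an uncaught exception, Python writes the traceback to stderr and exits with a non-zero status before anything reaches stdout.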

## Pass arguments to the helper

Set [`inferenceCredentialHelperArgs`](/docs/third-party/claude-desktop/configuration#inferencecredentialhelperargs) to a JSON array of strings to pass arguments to the helper. Claude Desktop passes each entry to the executable as one argument, in order and exactly as written. One installed script can then serve users whose configurations differ, for example by environment or tenant. This configuration runs `/opt/corp/bin/corp-cred-helper --environment production`:

```json
{
  "inferenceCredentialHelper": "/opt/corp/bin/corp-cred-helper",
  "inferenceCredentialHelperArgs": ["--environment", "production"]
}
```
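
On the helper's side, these entries arrive as ordinary command-line arguments. The sketch below shows one way a script could read `--environment` and pick a token endpoint. The `staging` environment, the `example.com` URLs, and the `broker_url` function are assumptions for illustration.

```python
import argparse

# Hypothetical mapping from environment name to token endpoint.
BROKER_URLS = {
    "production": "https://broker.example.com/token",
    "staging": "https://broker-staging.example.com/token",
}


def broker_url(argv=None):
    """Return the endpoint for --environment; argv=None reads sys.argv."""
    parser = argparse.ArgumentParser()
    parser.add_argument("--environment", choices=sorted(BROKER_URLS), required=True)
    return BROKER_URLS[parser.parse_args(argv).environment]


# Demonstration only: the same arguments as the configuration above.
url = broker_url(["--environment", "production"])
```

For a missing or unknown environment, `argparse` prints the error to stderr and exits with status `2`, so a misconfigured entry fails without writing to stdout.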

In a macOS configuration profile or the Windows registry, write the array as a JSON string, as with the other [array-typed keys](/docs/third-party/claude-desktop/configuration-format#value-types). A [bootstrap server](/docs/third-party/claude-desktop/bootstrap) can deliver `inferenceCredentialHelperArgs` too, under the same [user-consent rule](/docs/third-party/claude-desktop/bootstrap#keys-that-require-user-consent) as the helper path. In the nested response format ([`bootstrap-config-v2`](/docs/third-party/claude-desktop/bootstrap#response-schema)), set `args` next to `command` in `inference.credential`.
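
The same argument list takes a different shape in each delivery channel. This sketch builds the JSON string for a profile or registry value and the matching nested bootstrap fragment. It assumes `args` is a plain JSON array in the nested format, and it omits every other field a full bootstrap response may need.

```python
import json

helper = "/opt/corp/bin/corp-cred-helper"
args = ["--environment", "production"]

# macOS configuration profile or Windows registry: the array as a JSON string.
args_as_string = json.dumps(args)
print(args_as_string)  # ["--environment", "production"]

# Assumed shape of a partial nested bootstrap response: args next to command.
bootstrap_fragment = {"inference": {"credential": {"command": helper, "args": args}}}
print(json.dumps(bootstrap_fragment, indent=2))
```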

On Windows, a `.cmd` or `.bat` helper receives each argument wrapped in double quotes, so read the values with `%~1`, `%~2`, and so on to remove the quotes. A `.ps1` helper, a `.exe` helper, and helpers on macOS and Linux receive each value as written.

An entry cannot be empty and cannot contain a double quote (`"`), a percent sign (`%`), or a control character. If any entry breaks these rules, Claude Desktop does not run the helper and tells the user that the configuration can't be used until you fix the entry.
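
You can screen entries against these rules before you deploy a configuration. The `invalid_entries` function below is a hypothetical pre-check, not the app's own validator, and it assumes "control character" means the Unicode `Cc` category (which includes tab and newline).

```python
import unicodedata


def invalid_entries(args):
    """Return the entries that break the argument rules, in order."""
    bad = []
    for entry in args:
        # Assumption: control characters are those in Unicode category Cc.
        has_control = any(unicodedata.category(ch) == "Cc" for ch in entry)
        if not entry or '"' in entry or "%" in entry or has_control:
            bad.append(entry)
    return bad


print(invalid_entries(["--environment", "production", "", "%TEMP%"]))  # ['', '%TEMP%']
```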

Keep secrets out of the arguments. The arguments appear in the diagnostic report and are visible to other processes on the device, so have the helper fetch any secret itself.

## Use a different helper path on Windows

When one configuration serves both Windows devices and macOS or Linux devices, set `inferenceCredentialHelper` to the macOS and Linux path and [`inferenceCredentialHelperWindows`](/docs/third-party/claude-desktop/configuration#inferencecredentialhelperwindows) to the Windows path, for example `C:\Program Files\Corp\cred-helper.exe`. Windows devices run that executable with the same arguments, timeout, cache time, and environment variables as the main helper; macOS and Linux devices ignore the key. A [bootstrap server](/docs/third-party/claude-desktop/bootstrap) can deliver `inferenceCredentialHelperWindows` under the same [user-consent rule](/docs/third-party/claude-desktop/bootstrap#keys-that-require-user-consent) as the helper path. In the nested response format, set `commandWindows` next to `command` in `inference.credential`.
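
This sketch builds a shared configuration and models which command each platform would run. The `helper_command` function is a hypothetical illustration of the selection rule.

```python
import json

config = {
    "inferenceCredentialHelper": "/opt/corp/bin/corp-cred-helper",
    "inferenceCredentialHelperWindows": r"C:\Program Files\Corp\cred-helper.exe",
    "inferenceCredentialHelperArgs": ["--environment", "production"],
}


def helper_command(config, platform):
    """Hypothetical model: the executable and arguments for a platform."""
    path = config["inferenceCredentialHelper"]
    if platform == "windows":
        path = config["inferenceCredentialHelperWindows"]
    return [path, *config.get("inferenceCredentialHelperArgs", [])]


# json.dumps escapes each backslash in the Windows path.
print(json.dumps(config, indent=2))
```

If you write the JSON by hand, escape each backslash in the Windows path as `\\`.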

## When the helper runs

Claude Desktop sets the `CLAUDE_HELPER_CONTEXT` environment variable on every invocation so the script can decide whether interactive authentication (opening a browser, prompting for a device code) is appropriate.

| Value | Meaning |
| - | - |
| `interactive` | The user started a session and is present. Interactive sign-in is acceptable. |
| `mid-session-refresh` | A running session's credential expired. Prefer a silent refresh; the user is waiting on a turn. |
| `scheduled-task` | A scheduled task started with no user present. |
| `setup-test` | The in-app configuration window is running its connection test. |
| `background` | A background probe or health check is running. |

For any value other than `interactive`, the helper should attempt its silent path (cached token, refresh-token grant) and, if that path fails, exit non-zero rather than block on user input. Claude Desktop treats a non-zero exit as a refresh failure and shows the failure to the user.

For scripts written before the context variable existed, Claude Desktop also sets the legacy variable `CLAUDE_HELPER_MANUAL_RUN=1` when `CLAUDE_HELPER_CONTEXT` is `setup-test`. New scripts should branch on `CLAUDE_HELPER_CONTEXT` instead.
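
One way to branch on the context is sketched below. The `silent_refresh` and `interactive_login` callables are hypothetical stand-ins for your own flows; each is assumed to return a token, or `None` on failure.

```python
import os
import sys


def run(env, silent_refresh, interactive_login):
    """Print a token and return 0, or log to stderr and return 1."""
    context = env.get("CLAUDE_HELPER_CONTEXT", "")
    token = silent_refresh()
    # Only the interactive context may fall back to prompting the user.
    if not token and context == "interactive":
        token = interactive_login()
    if not token:
        print(f"no token available (context={context!r})", file=sys.stderr)
        return 1
    print(token)
    return 0


if __name__ == "__main__":
    # Hypothetical placeholders for the two flows.
    status = run(os.environ, lambda: "cached-token", lambda: "fresh-token")
    if status != 0:
        sys.exit(status)
```

Trying the silent path first, even in the `interactive` context, is a design choice that avoids unnecessary sign-in prompts. A missing or unrecognized context value is treated as non-interactive, so the script never blocks on input it can't receive.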

The helper runs with a `PATH` that includes the user's login-shell `PATH` and standard install locations in addition to the app's launch environment, so a script can invoke tools such as `aws` or `gcloud` by name even when the app was launched from the Dock or Finder rather than a terminal.
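
A minimal sketch of working with this environment: look up a CLI on the inherited `PATH`, and keep any token cache at a full path so it doesn't depend on the working directory. The `.corp-cred-helper` folder, the file name, and all three function names are assumptions for illustration.

```python
import os
import shutil
from pathlib import Path


def find_tool(name):
    """Return the full path of a CLI such as aws or gcloud found on PATH."""
    path = shutil.which(name)
    if path is None:
        raise FileNotFoundError(f"{name} is not on PATH")
    return path


def cache_path(home=None):
    """Return the cache file under the home folder (hypothetical location)."""
    base = Path(home) if home else Path.home()
    return base / ".corp-cred-helper" / "token"


def write_cache(path, token):
    """Write the token; on macOS and Linux, a new file is owner-only (600)."""
    path.parent.mkdir(mode=0o700, parents=True, exist_ok=True)
    fd = os.open(path, os.O_WRONLY | os.O_CREAT | os.O_TRUNC, 0o600)
    with os.fdopen(fd, "w") as handle:
        handle.write(token)
```

For example, `write_cache(cache_path(), token)` stores the token under the user's home folder wherever the helper was launched from.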

> [!NOTE]
>
> Use the full path of each file that the helper reads or writes. A relative path resolves against the helper's working directory, which can be a system folder that users can't write to, such as `/` on macOS and Linux or `System32` on Windows.

## Timeouts and caching

The helper's output is cached for `inferenceCredentialHelperTtlSec` seconds (default 3600). Claude Desktop checks the cached credential's expiry before each turn. When the credential has expired or is about to expire, Claude Desktop re-runs the helper before sending the turn, with no sign-in prompt and no app relaunch. With a TTL of 120 seconds or less, Claude Desktop skips the per-turn check; the helper then re-runs at the next session start, or mid-session when the provider rejects the credential (see [Turn off mid-session re-runs](#turn-off-mid-session-re-runs)).

Each run is bounded by `inferenceCredentialHelperTimeoutSec` seconds (default 60, maximum 600). When Claude Desktop re-runs the helper to recover a session mid-turn (`CLAUDE_HELPER_CONTEXT=mid-session-refresh`), the timeout is also capped at 20 seconds so a slow helper can't stall the turn. A helper's silent path should comfortably finish within that window.
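
A helper can enforce its own deadline slightly under these limits so it fails with a clear message instead of being cut off. In this sketch, the 5-second margin and both function names are assumptions, and `configured` is assumed to be a copy of your `inferenceCredentialHelperTimeoutSec` value kept in the script.

```python
import subprocess
import sys


def effective_timeout(context, configured=60):
    """Seconds allowed for one run, following the limits described above."""
    if context == "mid-session-refresh":
        return min(configured, 20)
    return configured


def run_with_budget(command, context, configured=60, margin=5):
    """Run a token CLI within the limit; return its output or None."""
    # Assumed safety margin, leaving time to log an error and exit.
    budget = max(effective_timeout(context, configured) - margin, 1)
    try:
        result = subprocess.run(
            command,
            stdin=subprocess.DEVNULL,  # the CLI can't wait on a stdin prompt
            capture_output=True,
            text=True,
            timeout=budget,
            check=True,
        )
    except (subprocess.TimeoutExpired, subprocess.CalledProcessError) as error:
        print(f"token command failed: {error}", file=sys.stderr)
        return None
    return result.stdout.strip()


print(effective_timeout("mid-session-refresh"))  # 20
print(effective_timeout("interactive"))  # 60
```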

## Turn off mid-session re-runs

By default, when a running session's credential is rejected, Claude Desktop re-runs the helper with `CLAUDE_HELPER_CONTEXT=mid-session-refresh` to recover without interrupting the user. If your helper can't run safely outside the `interactive` context, set `inferenceCredentialHelperSilentRefreshEnabled` to `false`. Claude Desktop then keeps the cached credential until the next session start and shows an expiry prompt instead of re-running the helper mid-session.
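
As an illustration, this sketch builds a configuration for a helper that only works with the user present, and models the two outcomes when a credential is rejected. The 300-second timeout is an assumed value, and `on_credential_rejected` is a hypothetical model rather than the app's code.

```python
import json

config = {
    "inferenceCredentialHelper": "/opt/corp/bin/corp-cred-helper",
    # Assumed value: allow time for a browser sign-in (maximum 600).
    "inferenceCredentialHelperTimeoutSec": 300,
    "inferenceCredentialHelperSilentRefreshEnabled": False,
}


def on_credential_rejected(config):
    """Hypothetical model of the mid-session behavior; re-runs are the default."""
    if config.get("inferenceCredentialHelperSilentRefreshEnabled", True):
        return "re-run helper with mid-session-refresh"
    return "show expiry prompt"


print(json.dumps(config, indent=2))
print(on_credential_rejected(config))  # show expiry prompt
```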

## Install the helper for Claude Code in the terminal

If you [manage Claude Code in the terminal from the Enterprise Admin Console](/docs/third-party/claude-desktop/admin-console-claude-code), Claude Code can also run the **Helper script** set on your **Connection** page and the **OTLP headers helper script** set on your **Telemetry & updates** page. Claude Code checks each script before running it:

* **On macOS and Linux**: the script runs only if the developer's account can't change the script, the interpreter on its `#!` line, any file that an argument names, or any folder above those files. For example, make them all owned by root with mode `755`. Start the script with the full path of its interpreter, such as `#!/bin/bash`, not `#!/usr/bin/env`. The script doesn't run when Claude Code runs as root.
* **On Windows**: install the script, and any file that an argument names, under `C:\Program Files`, not `C:\Program Files (x86)`. Give the full path of each file. Claude Code checks only where the files are, so keep that folder's default permissions.

Claude Code doesn't check the programs that your script starts, or code that its interpreter loads from the developer's folders.
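
You can approximate the macOS and Linux check before rollout. The `audit` function below is a hypothetical pre-check, not Claude Code's own logic. It assumes "can't change" means owned by root and not writable by group or others, it ignores ACLs, and it checks only the resolved target of any symlink.

```python
import os
import stat
from pathlib import Path


def read_interpreter(script):
    """Return the interpreter named on the #! line, or None."""
    with open(script, "rb") as handle:
        first = handle.readline().decode(errors="replace").strip()
    parts = first[2:].split() if first.startswith("#!") else []
    return parts[0] if parts else None


def is_locked_down(path):
    """Assumed rule: root-owned and not group- or world-writable."""
    info = os.stat(path)
    writable = info.st_mode & (stat.S_IWGRP | stat.S_IWOTH)
    return info.st_uid == 0 and not writable


def audit(script, argument_files=()):
    """Return a list of problems; an empty list means none were found."""
    problems = []
    files = [script, *argument_files]
    interpreter = read_interpreter(script)
    if interpreter is None or not interpreter.startswith("/"):
        problems.append("no full interpreter path on the #! line")
    elif Path(interpreter).name == "env":
        problems.append("the #! line uses env")
    else:
        files.append(interpreter)
    for name in files:
        resolved = Path(name).resolve()
        if not resolved.exists():
            problems.append(f"{resolved} does not exist")
            continue
        # Check the file itself and every folder above it.
        for path in (resolved, *resolved.parents):
            if not is_locked_down(path):
                problems.append(f"{path} is not locked down")
    return problems
```

For example, run `audit("/opt/corp/bin/corp-cred-helper")` on a test device. An empty result doesn't guarantee that Claude Code accepts the script.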

If your **Helper script** fails these checks, Claude Code in the terminal doesn't use your gateway or base URL. Claude Code [uses the provider and credentials that are set on the computer](/docs/third-party/claude-desktop/admin-console-claude-code-reference#credentials-and-gateways) instead, or doesn't start if no provider is set. For a cloud provider without a base URL, the developer needs their own credentials. To see why the script didn't run, the developer runs `/status` in Claude Code.

Your **Helper script** also doesn't run on a computer whose Claude Code managed settings set a credential for your cloud provider, such as `AWS_PROFILE`. If you set a base URL, also see [Managed settings that conflict with the console](/docs/third-party/claude-desktop/admin-console-claude-code-reference#managed-settings-that-conflict-with-the-console).

If your **OTLP headers helper script** doesn't run, Claude Code sends telemetry without its headers. To see why, the developer runs `/status` in Claude Code.