# User identity and local data
Source: https://claude.com/docs/third-party/claude-desktop/data-storage

How Claude Desktop on 3P identifies users and where it stores conversations, settings, and credentials on disk

Claude Desktop on third-party (3P) keeps conversations, settings, and credentials on the device. For [SSH remote sessions](/docs/third-party/claude-desktop/ssh-remote-sessions), the remote host also stores their conversations and, for most credential kinds, receives your [inference credential](/docs/third-party/claude-desktop/ssh-remote-sessions#inference-credentials-on-the-remote-host).

Data handling at the inference endpoint depends on the provider, as described under [Data handling by provider](/docs/third-party/claude-desktop/overview#data-handling-by-provider).

Start with what you need to do:

* **Find data and logs**: see [Where data lives](#where-data-lives)
* **Set retention**: [delete idle sessions automatically](#automatic-deletion-of-idle-sessions), or [keep some users' sessions](#keep-sessions-for-some-users), for example under a legal hold
* **Answer a security review**: see [Identity](#identity), [File permissions and encryption](#file-permissions-and-encryption), [Chat conversations](#chat-conversations), [Credentials](#credentials), and [What can leave and enter a device](#what-can-leave-and-enter-a-device)
* **Replace or reset a device**: [move the user's data](/docs/third-party/claude-desktop/move-to-new-device), or [remove it](#removing-data)

> [!WARNING]
>
> If you use `sessionRetentionHold`, [replace it now](#keep-sessions-for-some-users). Claude Desktop stopped reading the key on December 17, 2026. It deletes the idle sessions of the users that the key covered, according to the retention periods set for those users. Deleted sessions can't be recovered.

## Identity

User accounts vary by deployment:

* **Your cloud provider or gateway, configured from MDM, a local file, or a bootstrap server**: users need no Claude account.
* **[Enterprise Admin Console](/docs/third-party/claude-desktop/admin-console)**: users sign in with a Claude account to receive their settings. [Where your data goes](/docs/third-party/claude-desktop/admin-console-data) lists the main kinds of data and whether Anthropic stores each one.
* **[Claude API](/docs/third-party/claude-desktop/claude-api)**: users can sign in with Claude Console.
* **[Claude for Government](/docs/government/deploy-desktop/configure)**: users sign in with a Claude for Government account.

When the app first launches in 3P mode, it generates a random identifier for the device and OS user account and writes it to the `ant-did` file in the application-data directory. The identifier holds no name or email address. If a person signs in to Claude or Claude Console from the app, Anthropic can link the identifier to that account or its organization.

While [essential or non-essential telemetry](/docs/third-party/claude-desktop/telemetry#telemetry-categories) is on, the app sends this identifier to Anthropic with an [organization ID](/docs/third-party/claude-desktop/configuration#deploymentorganizationuuid). On Claude Platform on AWS and Claude Models on Google Cloud (Anthropic managed), Anthropic can link usage metrics to your organization's workspace. On macOS and Windows, update checks also send the identifier until you [turn off auto-updates](/docs/third-party/claude-desktop/telemetry#auto-updates). With the Enterprise Admin Console, [usage analytics](/docs/third-party/claude-desktop/admin-console-analytics#usage-analytics) reports carry it too.

The OpenTelemetry export goes to your own collector, not to Anthropic, and it identifies the user directly. [User attribution](/docs/third-party/claude-desktop/telemetry-export#user-attribution) describes which attributes identify the user, where the identity comes from, and what the `endUserAttribution` key controls.

## Where data lives

Claude Desktop on 3P keeps its application data and logs in directories of its own, separate from those of standard Claude Desktop. A few locations in the user's home directory are outside these directories, and [standard Claude Desktop uses them too](#data-shared-with-standard-claude-desktop).

| Platform | Application data | Logs |
| - | - | - |
| macOS | `~/Library/Application Support/Claude-3p/` | `~/Library/Logs/Claude-3p/` |
| Windows | `%LOCALAPPDATA%\Claude-3p\` | (under the application-data directory) |
| Linux | `~/.config/Claude-3p/` | (under the application-data directory) |

On Windows, also check the [other data locations](#other-data-locations-on-windows).

The logs directory contains `main.log` (application and configuration-validation events), `ssh.log` (SSH connection events), `cowork_vm_node.log` (sandbox VM activity), `claude.ai-web.log` (renderer events), and `mcp.log` / `mcp-server-<name>.log` (MCP connection events).
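
For collection scripts, here is a minimal sketch that resolves these locations and finds the log files. The paths and file names come from this page. The function names are hypothetical, and because the table doesn't name the logs subfolder on Windows and Linux, the sketch searches the application-data directory instead of assuming one.

```python
import os
import sys
from pathlib import Path

# Log file names listed on this page.
LOG_PATTERNS = (
    "main.log", "ssh.log", "cowork_vm_node.log",
    "claude.ai-web.log", "mcp.log", "mcp-server-*.log",
)


def app_data_dir(platform=sys.platform, home=None, env=os.environ):
    """Hypothetical helper: return the 3P application-data directory."""
    home = Path(home) if home else Path.home()
    if platform == "darwin":
        return home / "Library" / "Application Support" / "Claude-3p"
    if platform == "win32":
        return Path(env["LOCALAPPDATA"]) / "Claude-3p"
    return home / ".config" / "Claude-3p"  # Assumption: any other platform is Linux


def find_logs(platform=sys.platform, home=None, env=os.environ):
    """Hypothetical helper: return the log files that exist, sorted by path."""
    if platform == "darwin":
        root = (Path(home) if home else Path.home()) / "Library" / "Logs" / "Claude-3p"
    else:
        root = app_data_dir(platform, home, env)
    if not root.is_dir():
        return []
    return sorted(
        {p for pattern in LOG_PATTERNS for p in root.rglob(pattern) if p.is_file()}
    )
```

On Windows and Linux, the recursive search can also match a file with the same name in a session's working directory, so review the list before you collect the files.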

Separately from the application-data directory, Claude Desktop writes live artifacts (interactive pages) and the instructions of scheduled tasks to `~/Claude/` in the user's home directory, or `~/Documents/Claude/` on legacy installs. In Claude Desktop 20.3155.0 or later, the files that users add to a project also go there [by default](/docs/third-party/claude-desktop/chat#project-folders-in-chat), in a folder for the project under `~/Claude/Projects/`. The same applies in Claude Desktop 19.56994.0 or later where [project chats](#project-chats) are on.

Users can browse `~/Claude/` directly, and the folder stays when you delete the application-data directory. To back up a user's data, copy every location listed under [Copy the data to the new device](/docs/third-party/claude-desktop/move-to-new-device#copy-the-data-to-the-new-device).

### Other data locations on Windows

With the MSIX installer, a user's data can also be in these folders under `%LOCALAPPDATA%\Packages\Claude_pzs8sxrjxfjjc\LocalCache\`, so check there too:

* **`Local\Claude-3p\` on Windows versions before Windows 11 (build 22000)**, for example on Windows 10: the application-data directory can be here. On Windows 10 version 21H2 or later and on Windows Server 2022, Claude Desktop 7.37095.0 or later instead creates the directory at `%LOCALAPPDATA%\Claude-3p\` for a user who has no data yet. This doesn't apply to the Microsoft Store package, or when [endpoint security software blocks the program that creates the directory](/docs/third-party/claude-desktop/installation-troubleshooting#endpoint-security-software). Data that is already in the `Packages` folder stays there.
* **`Local\Claude-3p\` on a device that was upgraded in place from Windows 10 to Windows 11**: data from before the upgrade can still be here. After the upgrade, the app uses `%LOCALAPPDATA%\Claude-3p\` and doesn't read this folder, so the user's earlier chats, tasks, and settings can be missing from the app. Before you upgrade a Windows 10 device in place, [back up each user's data](/docs/third-party/claude-desktop/offline-installation#back-up-user-data-before-a-package-change).
* **`Roaming\Claude-3p\`**: data from Claude Desktop versions earlier than 1.5186.0 can still be here.

> [!WARNING]
>
> An uninstall or a reset of the MSIX package can delete the data in these folders, so [back up that data](/docs/third-party/claude-desktop/offline-installation#back-up-user-data-before-a-package-change) first. The data at `%LOCALAPPDATA%\Claude-3p\`, including sign-ins, stays on the device after an uninstall or a reset. To delete that data, see [Removing data](#removing-data).

On Windows, Claude Desktop versions earlier than 1.5186.0 stored the application data under `%APPDATA%\Claude-3p\`. On first launch after an update from one of those versions, the app moves the existing directory to `%LOCALAPPDATA%` automatically, unless `%LOCALAPPDATA%\Claude-3p\` already exists. Update any external tooling, backup jobs, or endpoint policies that reference `%APPDATA%\Claude-3p\`.
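
To see which of these locations a user has before a backup, you could check each one in turn. In this minimal sketch, the paths come from this page, the function name and labels are hypothetical, and the script is assumed to run as the user, so that `%LOCALAPPDATA%` and `%APPDATA%` point to that user's profile.

```python
import os
from pathlib import Path


def windows_data_locations(env=os.environ):
    """Hypothetical helper: map a label to each 3P data folder that exists."""
    # Assumption: env holds the variables of the user whose data you want.
    local = Path(env["LOCALAPPDATA"])
    cache = local / "Packages" / "Claude_pzs8sxrjxfjjc" / "LocalCache"
    candidates = {
        "current": local / "Claude-3p",
        "msix-local": cache / "Local" / "Claude-3p",
        "msix-roaming": cache / "Roaming" / "Claude-3p",
        "before-1.5186.0": Path(env["APPDATA"]) / "Claude-3p",
    }
    return {label: path for label, path in candidates.items() if path.is_dir()}
```

If the result has more than one entry, back up all of them, because the app doesn't necessarily read every folder that holds data.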

### Contents of the application-data directory

Within the application-data directory:

| Path | Contents |
| - | - |
| `ant-did` | The random device identifier. See [Identity](#identity). |
| `configLibrary/` | [Locally authored configuration](/docs/third-party/claude-desktop/configuration-format#where-claude-desktop-reads-configuration-on-a-device), from the in-app configuration window. API keys in these files are encrypted where the app can use the device's secure storage (see [Credentials](#credentials)). A managed profile [can replace this configuration](/docs/third-party/claude-desktop/configuration-format#which-configuration-source-applies-on-a-device). |
| `local-agent-mode-sessions/.../cowork_account_settings.json` | User-level preferences set in the app, such as locale, the memory toggle, and the text entered under **Instructions for Claude**. In Claude Desktop 20.3155.0 or later, this file also holds the name that the user wants Claude to call them. |
| `local-agent-mode-sessions/.../cowork_profile_photos.json` | In Claude Desktop 20.3155.0 or later, the profile photo that the user chose under **Settings > Account**. |
| `local-agent-mode-sessions/` | Conversation history of the Claude tab. One `local_<uuid>.json` file plus a working directory per session, scoped by the `ant-did` device identifier and the organization ID, not by who is signed in to the app. The working directory includes an `uploads/` subdirectory with copies of files attached to the conversation and [of long pasted texts](#chat-conversations), and an `outputs/` subdirectory for files Claude creates. |
| `local-agent-mode-sessions/.../memory/` | Memory: a `CLAUDE.md` instructions file plus a `memory/` subdirectory of Markdown notes Claude writes about the user's preferences, projects, and feedback. See [Memory](#memory). |
| `local-agent-mode-sessions/.../spaces/<projectId>/memory/` | Markdown memory notes for one project. Sessions in the Claude tab inside that project read and update them. In Claude Desktop 20.10192.0 or later, sessions outside the project can also read them by default. See [Project memory](#project-memory). |
| `local-agent-mode-sessions/.../<working-directory>/audit.jsonl` | The [session audit log](#session-audit-log) of one task or Chat conversation, in its [working directory](#session-working-directory-names). |
| `typed-artifacts/` | [Designs and slide decks](/docs/third-party/claude-desktop/design-and-slides), with the comments on them, and the design systems that users added on the computer. The files of up to 20 of the newest saves of each design or deck stay here, and in Claude Desktop 20.10192.0 or later those of each design system too, so those files can include content that users have since removed. |
| `claude-code-sessions/` | Code session records holding each session's working folder, settings, title, and sometimes a short summary. The conversation transcripts themselves are in Claude Code's own store at `~/.claude/projects/`, outside this directory. |
| `scratch-workspaces/` | The private working folders of Code sessions that users start without choosing a folder. When a user deletes such a session, the app deletes its folder, with its files, about a week later. [Automatic deletion of idle sessions](#automatic-deletion-of-idle-sessions) deletes the folder when it deletes the session. A folder that another session still uses stays. A folder that a [scheduled task](/docs/third-party/claude-desktop/scheduled-tasks) runs in also stays, unless automatic deletion deletes the session. Where [`codeSessionRetentionDays`](/docs/third-party/claude-desktop/configuration#codesessionretentiondays) is set, the folder stays only while the task's creation or last run falls within that period. |
| `claude-code/`, `claude-code-fixed/`, `claude-code-vm/` | The Claude Code binary, a copy of it on macOS that [Code sessions can start from](/docs/third-party/claude-desktop/installation-troubleshooting#endpoint-security-software), and a Linux build of it for Claude's virtual machine. |
| `import-bundles/` | The unzipped copy of a [Claude Desktop export](/docs/third-party/claude-desktop/move-to-new-device#move-data-with-an-export) that a user chose to import. |
| `vm_bundles/` | Cached copy of the VM workspace bundle, plus the data disk the app creates to hold tasks' home directories inside the VM. |
| `local-agent-mode-sessions/.../cowork_plugins/` | User-installed and [org-provisioned](/docs/third-party/claude-desktop/organization-plugins) plugins. Created on first plugin install. In Claude Desktop 20.10192.0 or later, this folder also holds up to 20 earlier versions of each plugin that the user uploaded. |
| `local-agent-mode-sessions/skills-plugin/` | Skills that the user created or uploaded. In Claude Desktop 20.10192.0 or later, this folder also holds up to 20 [earlier versions](/docs/third-party/claude-desktop/extensions#user-extensions) of each skill, which can include content that the user has since removed. |
| `plugin-mcp-auth/`, `connectors/*/plugin-mcp/` | On Windows and Linux, the `.credentials.json` file that holds the plugin server sign-ins that the user made outside **Code**. See [Credentials](#credentials). |
| `IndexedDB/`, `Local Storage/`, `Session Storage/` | Renderer-side UI state (window layout, recent folders, preferences), and messages that the user typed and didn't send, which can include the files attached to them. In Claude Desktop 19.28495.1 or later, `Local Storage/` can also hold the text of a file that the user edited in the **Code** tab and didn't save, so that the edit survives a quit. Such an edit expires after 14 days, and the app deletes an expired edit the next time it starts. `Local Storage/` can also hold the text and the file paths of a message in the Claude tab that failed to send, or that Claude hadn't read when the app quit. In Claude Desktop 20.3155.0 or later, `IndexedDB/` can also hold the pictures of such a message. The app keeps the message and its pictures until the user sends or discards the message, for about a week at most. In Claude Desktop 20.10192.0 or later, the app can keep them for up to 37 days, in some cases even after the task is deleted. `IndexedDB/` and `Local Storage/` can also hold data that connectors' [MCP Apps](/docs/third-party/claude-desktop/managed-mcp-servers#mcp-apps) save. In Claude Desktop 20.10192.0 or later, when the app deletes a conversation, it also deletes the data that an MCP App saved for that conversation alone. Data that an MCP App shares between conversations can stay. |

### File permissions and encryption

Other standard OS accounts on the same machine can't read the files in the [application-data directory](#where-data-lives), but administrators can. On macOS and Linux, the app creates the directory with owner-only permissions. On Windows, the directory takes the permissions of the user's profile.
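
To confirm the permissions on macOS or Linux, for example after you restore a backup, you could inspect the directory's mode bits. This minimal sketch uses a hypothetical function name and takes "owner-only" to mean that no group or other permission bit is set.

```python
import stat
from pathlib import Path


def is_owner_only(path):
    """Hypothetical helper: True if group and others have no permission bits."""
    # Assumption: mode bits decide access. ACLs aren't checked.
    mode = Path(path).stat().st_mode
    return (mode & (stat.S_IRWXG | stat.S_IRWXO)) == 0
```

The check doesn't apply to Windows, where access depends on the permissions of the user's profile.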

The app doesn't encrypt conversations, settings, or the locally applied configuration other than its API keys. On Windows and Linux, it also doesn't encrypt the user's sign-ins to plugin servers or secret plugin settings entered in **Code**. Protection at rest for those files depends on the device's full-disk encryption, such as FileVault or BitLocker. The app encrypts some credentials with the operating system's secure storage, such as API keys saved from the in-app configuration window and the OAuth tokens of managed MCP servers (see [Credentials](#credentials)).

### Crash files

When Claude Desktop crashes, the app can write a crash dump to `Crashpad/`, `Crashpad-local/`, or `Crashpad-log/` in the [application-data directory](#where-data-lives). A dump isn't encrypted and can hold conversation text or a credential. Leave those folders out of backups, along with `sentry/queue/`, which holds unsent crash reports. To clear the dumps and reports, quit Claude Desktop, then delete `sentry/queue/` and the `.dmp` files under the other three folders.
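
A minimal sketch of both tasks follows, assuming that Claude Desktop isn't running. The folder names come from this page, and the function names and the `dry_run` parameter are hypothetical.

```python
import shutil
from pathlib import Path

DUMP_DIRS = ("Crashpad", "Crashpad-local", "Crashpad-log")
EXCLUDED = set(DUMP_DIRS) | {"sentry/queue"}


def back_up(app_data, destination):
    """Hypothetical helper: copy the directory without the crash folders."""
    app_data = Path(app_data)

    def ignore(directory, names):
        # Compare paths relative to the root, so only these exact folders match.
        relative = Path(directory).relative_to(app_data)
        return [n for n in names if (relative / n).as_posix() in EXCLUDED]

    shutil.copytree(app_data, destination, ignore=ignore)


def clear_crash_files(app_data, dry_run=True):
    """Hypothetical helper: list the dumps and queue, and delete them if asked."""
    # Assumption: Claude Desktop has quit before this runs.
    app_data = Path(app_data)
    dumps = sorted(
        p for name in DUMP_DIRS for p in (app_data / name).rglob("*.dmp") if p.is_file()
    )
    queue = app_data / "sentry" / "queue"
    targets = dumps + ([queue] if queue.is_dir() else [])
    if not dry_run:
        for dump in dumps:
            dump.unlink()
        if queue.is_dir():
            shutil.rmtree(queue)
    return targets
```

`clear_crash_files` deletes nothing unless you pass `dry_run=False`, so you can review the list first.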

### Windows Error Reporting

When Claude Desktop stops responding or crashes, Windows Error Reporting can make its own dump of the app's memory, which can hold conversation text or a credential. On a device where Windows sends optional diagnostic data, Windows can upload the dump to Microsoft, even with [Claude Desktop's telemetry turned off](/docs/third-party/claude-desktop/telemetry#turn-off-connections-to-anthropic).

To exclude Claude Desktop from Windows Error Reporting, run this command in an elevated PowerShell window, or have your device management tool write the value to the 64-bit registry view:

```powershell
reg add "HKLM\SOFTWARE\Microsoft\Windows\Windows Error Reporting\ExcludedApplications" /v claude.exe /t REG_DWORD /d 1 /f /reg:64
```

The command prints `The operation completed successfully.` The value doesn't cover [helper programs](/docs/third-party/claude-desktop/installation-troubleshooting#allow-other-helper-programs-on-windows) that have other file names. If you've set up the `LocalDumps` registry key, Windows still saves crash dumps to the folder that the key specifies.

Claude Desktop can also write the `claude.exe` value itself, under `HKCU` and, with the `.msix` package, under `HKLM`. To be sure that a device has the value, set the value yourself. If you delete a value that Claude Desktop writes, the value returns when the app or its Windows service next starts. Uninstalling the app leaves the values in place.
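
To check whether a device has the machine-wide value, a compliance script could read it from the 64-bit registry view. This minimal sketch uses the key, value name, and data from the `reg add` command. The function name is hypothetical.

```python
KEY = r"SOFTWARE\Microsoft\Windows\Windows Error Reporting\ExcludedApplications"


def wer_excludes_claude():
    """Hypothetical helper: True if HKLM has claude.exe set to the DWORD 1."""
    import winreg  # Imported here because the module exists only on Windows

    # KEY_WOW64_64KEY reads the same view that /reg:64 writes to.
    access = winreg.KEY_READ | winreg.KEY_WOW64_64KEY
    try:
        with winreg.OpenKey(winreg.HKEY_LOCAL_MACHINE, KEY, 0, access) as key:
            value, kind = winreg.QueryValueEx(key, "claude.exe")
    except FileNotFoundError:
        return False  # The key or the value is missing
    return kind == winreg.REG_DWORD and value == 1
```

The result doesn't show whether you or Claude Desktop wrote the value.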

Windows can keep earlier dumps on the device, for example in `%ProgramData%\Microsoft\Windows\WER\ReportQueue`. In that folder, delete the subfolders that have `Claude` or `claude.exe` in their names.
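
To review those subfolders before you delete them, you could list them first. In this minimal sketch, the function name is hypothetical, and a case-insensitive match on `claude` is assumed to cover both names. Reading the folder might need an elevated session.

```python
import os
from pathlib import Path


def claude_report_folders(env=os.environ):
    """Hypothetical helper: list the ReportQueue subfolders that name Claude."""
    queue = Path(env["ProgramData"]) / "Microsoft" / "Windows" / "WER" / "ReportQueue"
    if not queue.is_dir():
        return []
    # Assumption: a lowercase match finds both "Claude" and "claude.exe".
    return sorted(
        p for p in queue.iterdir() if p.is_dir() and "claude" in p.name.lower()
    )
```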

### Entries in the operating system

Claude Desktop adds entries of its own to the operating system, such as the macOS Dock menu and Spotlight, the Windows taskbar jump list, and folder menus. These entries can include the titles of Code sessions and tasks, and the paths of folders. To remove the entries, set [`disableDeepLinkRegistration`](/docs/third-party/claude-desktop/configuration#disabledeeplinkregistration) to `true`, which also stops `claude://` links from opening the app. [Sign-in to a plugin server outside Code](/docs/third-party/claude-desktop/plugin-mcp-servers#requirements-for-plugin-server-sign-in-outside-code) needs those links.

### Virtual desktops

On Windows virtual desktops that reset when users sign out, keep each user's whole Windows profile, including `%LOCALAPPDATA%`, from one sign-in to the next, for example with a profile container. Roaming profiles alone aren't enough, because by default they leave out `%LOCALAPPDATA%`.

FSLogix profile containers aren't enough where a user's data is in a [`Packages` folder](#other-data-locations-on-windows), because FSLogix keeps `%LOCALAPPDATA%\Claude-3p\` but not the package's `LocalCache` folder. Users lose data that isn't kept, such as chats, tasks, memory, designs, and slide decks.

In Claude Desktop 20.3155.0 or later, the app can also ask users [what kind of work they do](/docs/third-party/claude-desktop/unified-claude#first-start-for-a-new-user) again after each reset of a desktop that doesn't keep this data, and Claude can then start the guided setup again as a new task. The app doesn't ask in these cases:

* Windows signed the user in with a temporary profile
* Windows created the user's profile folder less than a day ago, and the desktop is a remote session, runs multi-session Windows, or has a profile tool such as Citrix Profile Management
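
The second case needs a new profile folder and at least one of the three desktop traits. As a minimal sketch of how the conditions combine, with hypothetical names that don't reflect the app's own code:

```python
from datetime import timedelta


def skips_work_question(temporary_profile, profile_age,
                        remote_session, multi_session, profile_tool):
    """Hypothetical model: True in the two cases where the app doesn't ask."""
    if temporary_profile:
        return True
    new_profile = profile_age < timedelta(days=1)
    return new_profile and (remote_session or multi_session or profile_tool)
```

For example, a remote session with a two-day-old profile folder matches neither case.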

### Session working directory names

Each task or Chat conversation that runs on the device has a working directory beside its `local_<uuid>.json` file, under `local-agent-mode-sessions/` in the [application-data directory](#where-data-lives). If your backup, collection, or endpoint tooling finds working directories by name, match both of these names:

* **The first eight characters of the UUID**: the name that a new session gets. For example, the session in `local_9f8e7d6c-5b4a-4c3d-9e1f-0a1b2c3d4e5f.json` uses the directory `9f8e7d6c/`.
* **`local_<uuid>/`**: the name that a new session gets when the eight-character name is already in use. Working directories that an earlier version of Claude Desktop created also keep this name.

The parent directories can also have eight-character names, so look for working directories only in the directory that holds the `local_<uuid>.json` files.
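
One way to follow these rules is to start from each session file and look only beside it. In this minimal sketch, the function name is hypothetical, and the UUIDs are assumed to be lowercase, as in the example on this page.

```python
import re
from pathlib import Path

# Assumption: UUIDs in file names are lowercase hexadecimal.
SESSION_FILE = re.compile(
    r"local_([0-9a-f]{8}(?:-[0-9a-f]{4}){3}-[0-9a-f]{12})\.json"
)


def working_directories(sessions_root):
    """Hypothetical helper: map each session UUID to its working directory."""
    found = {}
    for session_file in sorted(Path(sessions_root).rglob("local_*.json")):
        match = SESSION_FILE.fullmatch(session_file.name)
        if not match or not session_file.is_file():
            continue
        uuid = match.group(1)
        # Try the full name first, then the eight-character name.
        for name in (f"local_{uuid}", uuid[:8]):
            candidate = session_file.parent / name
            if candidate.is_dir():
                found[uuid] = candidate
                break
    return found
```

The order matters. When a session has a `local_<uuid>/` directory, an eight-character directory with the same prefix can belong to a different session.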

### Data shared with standard Claude Desktop

Unless you [restrict a device to one deployment mode](/docs/third-party/claude-desktop/mdm#restrict-a-device-to-one-deployment-mode), a user can switch, in the same OS user account, between Claude Desktop on 3P and standard Claude Desktop, where users sign in to claude.ai. On a device where you haven't turned on the [migration to Claude Enterprise](/docs/third-party/claude-desktop/move-to-claude-enterprise), the two modes handle the user's data as follows:

* **Chats, tasks, projects, and memory**: standard Claude Desktop doesn't show, import, or upload those stored in the 3P [application-data directory](#where-data-lives). It reads and writes some settings files in that directory, such as the user's choice of mode. It also reads the Code session records in `claude-code-sessions/`, so that it doesn't list those sessions or delete their folders.
* **Code sessions**: each mode lists only its own, but **Code** in both modes and Claude Code in the terminal keep their transcripts in the same folder, `~/.claude/`. Each mode reads the transcripts there to count usage, and the figures that standard Claude Desktop shows for `/stats` in **Code** include sessions from both modes and the terminal. Claude Code in the terminal can resume a session from either mode, and then sends the earlier conversation to the provider that the terminal uses.
* **Claude Code setup**: `~/.claude/` and `~/.claude.json` also hold Claude Code's setup, such as skills, plugins, hooks, permission rules, trusted folders, and MCP servers, shared by **Code** in both modes and Claude Code in the terminal. Sign-ins to MCP servers made in **Code** are in [Claude Code's own credential store](https://code.claude.com/docs/en/authentication#credential-management), which **Code** in both modes and Claude Code in the terminal share too.
* **Connectors**: standard Claude Desktop doesn't load the connectors, plugins, or extensions that users added outside **Code**. From your [`managedMcpServers`](/docs/third-party/claude-desktop/configuration#managedmcpservers) entries, it loads only a built-in Microsoft 365 connector set in the device's managed profile.
* **Connector sign-ins**: on a device configured by MDM, a local file, or a bootstrap server, switching modes leaves [connector sign-ins](#credentials) made outside **Code** in place and doesn't revoke them. Standard Claude Desktop doesn't use them, and Claude Desktop on 3P uses them again when the user switches back.
* **Files in `~/Claude/`**: by default, both modes write live artifacts, scheduled tasks, and project files here, and each lists only its own. To give Claude Desktop on 3P a folder of its own, have the user go to **Settings > Desktop app** and click **Change** next to **Storage folder**. The app copies everything in the current folder, the other mode's files included, to the new location and leaves the old folder in place.

With the migration on, standard Claude Desktop also copies the data described under [What is migrated](/docs/third-party/claude-desktop/move-to-claude-enterprise#what-is-migrated). `~/.claude/`, `~/.claude.json`, and `~/Claude/` are still shared.

No configuration key moves these three locations. They are in the user's home directory, so each OS user account has its own.

A [diagnostic report](/docs/third-party/claude-desktop/installation-troubleshooting#generate-a-diagnostic-report), or the `.zip` file from **Help > Troubleshooting > Show Logs in Finder** (**Show Logs in File Explorer** on Windows), includes app log lines from both modes, whichever mode the user creates it in.

### Session audit log

As a session in the Claude tab runs on the device, the app writes an `audit.jsonl` file in the session's working directory, under `local-agent-mode-sessions/` in the [application-data directory](#where-data-lives). The file holds the conversation's content. The session's transcript, under the same directory, holds it too. The app appends the full text of:

* The user's prompts
* Claude's responses
* Tool inputs and results, such as the text of a file that Claude reads or writes

The file also records any thinking text that Claude returns, permission decisions, and session details such as the model and token usage. Code sessions don't write this file.

The app handles the file as follows:

* **Protection**: the file isn't encrypted, so protection at rest depends on the device's full-disk encryption
* **Transfer**: the app doesn't send the file off the device
* **Deletion**: the app deletes the file with its session. By default, a session stays until the user deletes it, as described under [Automatic deletion of idle sessions](#automatic-deletion-of-idle-sessions).
* **Configuration**: no configuration key, including [`otlpContentCapture`](/docs/third-party/claude-desktop/telemetry-export#content-capture), turns the file off or changes what it records
* **Signing**: when the app has a signing key for the session, in the `.audit-key` file beside the log, each entry carries a keyed hash (HMAC) linked to the signed entries before it. Otherwise, entries are unsigned. The app doesn't check these hashes, and they don't reveal entries removed from the end of the file.
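
A generic HMAC chain shows why linked hashes reveal an entry removed from the middle of a file but not one removed from the end. This is a sketch of the general technique, not the app's format. The entry layout, the SHA-256 digest, the key, and the function names are all assumptions, so the code can't verify a real `audit.jsonl` file.

```python
import hashlib
import hmac
import json


def chain_mac(key, previous_mac, entry):
    """Hypothetical scheme: HMAC-SHA256 over the previous MAC plus the entry."""
    body = json.dumps(entry, sort_keys=True).encode()
    return hmac.new(key, previous_mac + body, hashlib.sha256).digest()


def sign(key, entries):
    """Return (entry, MAC) pairs, each MAC linked to the one before it."""
    signed, previous = [], b""
    for entry in entries:
        previous = chain_mac(key, previous, entry)
        signed.append((entry, previous))
    return signed


def verify(key, signed):
    """Recompute the chain from the start and compare each MAC."""
    previous = b""
    for entry, mac in signed:
        if not hmac.compare_digest(mac, chain_mac(key, previous, entry)):
            return False
        previous = mac
    return True


key = b"example-key"  # Hypothetical key for illustration only
log = sign(key, [{"n": 1}, {"n": 2}, {"n": 3}])
print(verify(key, log))               # True
print(verify(key, [log[0], log[2]]))  # False: entry 3 no longer links to entry 1
print(verify(key, log[:-1]))          # True: nothing links to the removed entry
```

Each hash depends only on the entries before it, so any prefix of a valid chain is also valid.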

To retain an audit trail, use the [OpenTelemetry export](/docs/third-party/claude-desktop/telemetry-export) to your own collector.

## Memory

During tasks, Claude writes short Markdown files recording what it has learned about the user (working preferences, project context, and corrections) and reads them at the start of subsequent sessions. In Claude Desktop 20.3155.0 or later, Claude also reads and writes these files in Chat conversations outside a project, except in [Claude for Government](/docs/government/deploy-desktop/configure). In a scheduled task in the Claude tab outside a project, Claude can read these files but doesn't save to them.

In Claude Desktop 20.24353.0 or later, Claude also checks after an answer whether to save something to these files. Each check sends the conversation to your inference provider again, which uses more tokens. To avoid the cost, [turn off memory](#turn-off-memory-for-everyone).

In Claude Desktop 20.10192.0 or later, Claude is instructed to save what the user said, and not its own conclusions, and to save private details, such as health conditions, pay, or ID numbers, only when the user asks Claude to remember them. In Claude Desktop 20.12914.0 or later, Claude is also instructed to update a private detail that a file already holds when the user says that the detail has changed. These are instructions to Claude, and Claude Desktop doesn't check the files against them.

In Claude Desktop 20.12914.0 or later, before Claude saves a note in the Claude tab, a Claude model on your inference provider checks the note for planted instructions, such as ones from a web page. Each check sends the whole note to your provider and counts toward the user's token limit. Claude doesn't save a note that fails the check. If the check doesn't finish within 10 seconds or your provider answers with an error, Claude saves the note anyway, unless you set [`skillScanningEnabled`](/docs/third-party/claude-desktop/extensions#skill-scanning) to `true`. The check doesn't cover notes that users type themselves, imported notes, or the memory of Code sessions.
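
In other words, the check fails open by default and fails closed when `skillScanningEnabled` is `true`. As a minimal sketch of that decision, with hypothetical names for the outcomes and the function:

```python
from enum import Enum, auto


class Check(Enum):
    """Hypothetical names for the outcomes of the note check."""
    PASSED = auto()
    FAILED = auto()
    TIMED_OUT = auto()       # No result within 10 seconds
    PROVIDER_ERROR = auto()


def saves_note(outcome, skill_scanning_enabled=False):
    """Hypothetical model: True if Claude saves the note."""
    if outcome is Check.PASSED:
        return True
    if outcome is Check.FAILED:
        return False
    # No verdict: save unless skillScanningEnabled is true.
    return not skill_scanning_enabled
```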

These files live under `local-agent-mode-sessions/.../memory/memory/`. The app doesn't sync them to a server. The files themselves leave the device if the user [exports them](/docs/third-party/claude-desktop/move-to-new-device#turn-on-export-and-import) or you copy them. What Claude reads from them becomes part of the session, so it goes to your configured inference provider with the rest of the conversation.

### Turn off memory for everyone

To turn memory off for everyone, add `mcp__memory` to [`disabledBuiltinTools`](/docs/third-party/claude-desktop/configuration#disabledbuiltintools). You can also turn off the **Memory** switch, which adds this entry for you, under **Capabilities** in the [Enterprise Admin Console](/docs/third-party/claude-desktop/admin-console) or, in Claude Desktop 20.3155.0 or later, in the [in-app configuration window](/docs/third-party/claude-desktop/in-app-configuration). This entry works in Claude Desktop 19.9903.0 or later, and earlier versions leave memory on.

* **What stops**: Claude neither reads nor saves notes in tasks, chats, and scheduled tasks, inside a project or outside one. In Claude Desktop 20.24353.0 or later, once the app applies the entry, it also takes effect in a turn that is under way, except in a command or an upload that Claude had already begun. In earlier versions, a session that began before you added the entry follows the entry the next time the session starts.
* **What users see**: in **Settings > Your Claude**, the **Use memory in sessions** toggle is off and locked, with the line "Your organization manages this setting." **Claude’s memory** lists no notes.
* **What stays**: the notes stay on the device, and Claude uses them again once you remove the entry. The entry doesn't cover the memory that Claude Code keeps in Code sessions.
* **Which entry counts**: `mcp__memory` or `mcp__memory__*`. A wider pattern, such as `mcp__*`, doesn't turn memory off.
* **If the list already has either entry**: each also blocks an MCP server named `memory`. If you added the entry for that reason, memory turns off when a device updates.
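
To check a configuration against these rules, compare the entries exactly instead of expanding them as patterns. This minimal sketch assumes that you have already read `disabledBuiltinTools` into a list of strings. The function name is hypothetical.

```python
MEMORY_OFF_ENTRIES = {"mcp__memory", "mcp__memory__*"}
MIN_VERSION = (19, 9903, 0)  # Earlier versions leave memory on


def memory_turned_off(disabled_builtin_tools, version):
    """Hypothetical helper: True if the list turns memory off on this version."""
    # Assumption: the list holds strings, and version has the form "20.3155.0".
    parsed = tuple(int(part) for part in version.split("."))
    # Exact match only, because a wider pattern such as mcp__* doesn't count.
    has_entry = not MEMORY_OFF_ENTRIES.isdisjoint(disabled_builtin_tools)
    return has_entry and parsed >= MIN_VERSION


print(memory_turned_off(["mcp__memory"], "20.3155.0"))  # True
print(memory_turned_off(["mcp__*"], "20.3155.0"))       # False
print(memory_turned_off(["mcp__memory"], "7.37095.0"))  # False
```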

### Memory controls for users

Where sessions run on the device, users find the memory controls in these places:

* **Pause memory**: users go to **Settings > Your Claude** and turn off the **Use memory in sessions** toggle. Existing files are kept but not read or updated. In Claude Desktop 7.37095.0 or later, the app then asks how to turn off memory, and users select **Pause memory**.
* **Reset memory**: in Claude Desktop 7.37095.0 or later, users turn off the same toggle and select **Reset memory**. The app then turns off memory and deletes the notes that Claude uses in tasks, chats, and projects on that device. The `CLAUDE.md` instructions file stays, and so do notes that Claude saved on that device for a different organization.
* **Ask Claude to forget something**: in Claude Desktop 20.12914.0 or later, when a user asks Claude in a task or a chat to forget something, Claude can delete the note that holds it. The app doesn't ask for approval first, unless you set both `Write` and `Edit` to `"ask"` in [`builtinToolPolicy`](/docs/third-party/claude-desktop/configuration#builtintoolpolicy). A deleted note can't be restored. Claude can't delete notes in a scheduled task.
* **Start one task or chat without memory**: users open the **+** menu in the message box of a new task and turn off **Memory**. Claude doesn't use or update memory in that task. In Claude Desktop 20.3155.0 or later, users can do the same for a new chat.
* **Review, edit, and delete notes**: where your configuration turns on the Claude tab, users go to **Settings > Your Claude** and click **Open** next to **Claude’s memory**. The page lists each note with a summary and the time of its last update, and lists a project's notes under the project's name. Users can read, edit, and delete each note there. Before Claude Desktop 20.3155.0, the device must also be able to run Claude's virtual machine. In Claude Desktop 20.10192.0 or later, the page also has a box in which users tell Claude what to change, and Claude then adds, edits, or deletes notes. For such a change, Claude Desktop sends the list of notes, and the notes that Claude reads, to your inference provider.
* **Edit instructions**: users go to **Settings > Your Claude** and edit **Instructions for Claude**. Text that a user entered earlier under **Global instructions** shows in the same box. When the user saves the box, the app keeps that text there and empties the `CLAUDE.md` file that held it. In Claude Desktop 20.10192.0 or later, users can also ask Claude in a task or a chat to change the text, except in a HIPAA-ready organization on the [Enterprise Admin Console](/docs/third-party/claude-desktop/admin-console). Claude shows the change on a card, and the app saves the change only when the user clicks **Apply**. To turn this off, add `mcp__cowork__propose_setting_change` to [`disabledBuiltinTools`](/docs/third-party/claude-desktop/configuration#disabledbuiltintools).

A pause or a reset affects sessions that have already started as follows:

* **After a pause**: in Claude Desktop 19.9903.0 or later, the pause takes effect from the next message in every task and Chat conversation on the device. In Claude Desktop 20.24353.0 or later, the pause also takes effect in a turn that is under way, except in a command or an upload that Claude had already begun. Before Claude Desktop 19.9903.0, sessions that users started while memory was on can still read and save notes.
* **After a reset**: sessions that users started earlier keep what Claude already read from the deleted notes, and Claude can save it again if the user turns memory back on. Before Claude Desktop 20.24353.0, a turn that is under way can save a new note until it ends. Before Claude Desktop 19.9903.0, Claude can also save new notes when users continue those sessions.
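
To check a fleet against these thresholds, the pause rule can be sketched as a version lookup. The helper names and the return labels are hypothetical, and the sketch assumes that version numbers compare part by part as integers.

```python
def parse_version(text: str) -> tuple:
    # Assumption: each dot-separated part compares as an integer.
    return tuple(int(part) for part in text.split("."))


def pause_takes_effect(version: str) -> str:
    """Hypothetical helper: when a memory pause reaches a session that has started."""
    parsed = parse_version(version)
    if parsed >= (20, 24353, 0):
        # Except in a command or an upload that Claude had already begun.
        return "turn under way"
    if parsed >= (19, 9903, 0):
        return "next message"
    # Sessions started while memory was on can still read and save notes.
    return "not in existing sessions"


print(pause_takes_effect("19.56994.0"))  # prints "next message"
```

Integer comparison matters here: compared as text, `19.9903.0` sorts after `19.56994.0`.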

### Project memory

Each [project](/docs/cowork/guide/projects) keeps its own memory under `local-agent-mode-sessions/.../spaces/<projectId>/memory/`. Tasks inside a project, scheduled tasks included, read and update the project's memory, and don't change the files under `local-agent-mode-sessions/.../memory/memory/`. A Chat conversation inside a project can also read and update the project's memory, as described under [What a Chat conversation can reach](/docs/third-party/claude-desktop/chat#what-a-chat-conversation-can-reach).

In Claude Desktop 20.10192.0 or later, a project shares memory with the user's chats and tasks outside the project by default, scheduled tasks included. Claude can read the user's memory from outside the project while it works in the project, and can read the project's memory while it works outside the project. In both directions, Claude only reads the notes and doesn't change them. In a [project chat](#project-chats), and in a project's Chat conversations in Claude for Government, Claude reads only the project's memory.
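
As a rough model of these rules, the following sketch returns the memory that Claude can read from a session inside a project, in Claude Desktop 20.10192.0 or later. The function, its parameters, and the session labels are hypothetical. The sketch assumes that turning off a project's **Use account memory** setting removes access to the user's memory.

```python
def readable_memory(kind: str, use_account_memory: bool = True,
                    government: bool = False) -> set:
    """Hypothetical helper for sessions inside a project.

    kind is "task", "chat_conversation", or "project_chat" (labels made up here).
    """
    stores = {"project"}
    # A project chat reads only the project's memory.
    if kind == "project_chat":
        return stores
    # So does a project's Chat conversation in Claude for Government.
    if kind == "chat_conversation" and government:
        return stores
    # Assumption: the project setting controls read access to the user's memory.
    if use_account_memory:
        stores.add("user")
    return stores


print(sorted(readable_memory("task")))  # prints ['project', 'user']
```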

To keep a project's memory separate:

* **For one project**: the user opens the project's page, clicks the **Memory** row, and turns off **Use account memory**.
* **For everyone**: add `mcp__cowork__memory_list` and `mcp__cowork__memory_read` to [`disabledBuiltinTools`](/docs/third-party/claude-desktop/configuration#disabledbuiltintools). Claude then also can't read the user's memory in scheduled tasks outside a project.
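
If `disabledBuiltinTools` already lists other tools, add the two names without dropping the existing entries. A minimal sketch, assuming that the key holds a list of tool names. The helper `disable_tools` and the starting configuration are hypothetical.

```python
import json


def disable_tools(config: dict, names: list) -> dict:
    """Hypothetical helper: return a copy of config with names added once each."""
    # Assumption: disabledBuiltinTools is a list of tool names.
    existing = config.get("disabledBuiltinTools", [])
    # dict.fromkeys drops duplicates and keeps the original order.
    merged = list(dict.fromkeys([*existing, *names]))
    return {**config, "disabledBuiltinTools": merged}


# Hypothetical starting point with one tool already turned off.
current = {"disabledBuiltinTools": ["mcp__cowork__propose_setting_change"]}
updated = disable_tools(
    current, ["mcp__cowork__memory_list", "mcp__cowork__memory_read"]
)
print(json.dumps(updated, indent=2))
```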

To review a project's memory files, users open [the project's page](/docs/third-party/claude-desktop/import#open-the-page-of-a-project) and click the **Memory** row. Users click a file to read it, or right-click it and select **Copy path** to get its location on the device. To edit or delete a project's notes, users open **Claude’s memory** in **Settings**, as described under [Memory controls for users](#memory-controls-for-users).

## Chat conversations

[Chat](/docs/third-party/claude-desktop/chat) conversations are stored the same way as tasks, in the layout described under [Where data lives](#where-data-lives). A session state file under `local-agent-mode-sessions/` records the conversation, and a working directory holds:

* The transcript and the [session audit log](#session-audit-log)
* `uploads/`: copies (or hard links) of files attached to the conversation. Because attachments are hard-linked where the filesystem allows it, edits made to the original file while the conversation is open can be visible to the conversation. In Claude Desktop 20.12914.0 or later, this folder also holds a copy of each long text that the user pastes into a message, in tasks and in chats where Claude can run commands.
* `outputs/`: files Claude creates during the conversation (its scratch space)

Deleting a conversation's session state file and working directory removes all of this.
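
The following sketch shows why a hard-linked attachment in `uploads/` can reflect later edits while a copy can't. It uses temporary files with made-up names, not the app's own code, and assumes a filesystem that supports hard links.

```python
import os
import shutil
import tempfile
from pathlib import Path


def edit_shows_through(hard_link: bool) -> bool:
    """Return True if an edit to the original is visible in the attached file."""
    with tempfile.TemporaryDirectory() as tmp:
        # Hypothetical file names.
        original = Path(tmp, "report.txt")
        attached = Path(tmp, "attached.txt")
        original.write_text("draft 1")
        if hard_link:
            # Assumption: the filesystem supports hard links.
            os.link(original, attached)  # a second name for the same data
        else:
            shutil.copyfile(original, attached)  # independent data
        original.write_text("draft 2")  # rewrites the file in place
        return attached.read_text() == "draft 2"


print(edit_shows_through(hard_link=True))   # prints True
print(edit_shows_through(hard_link=False))  # prints False
```

An editor that saves by writing a new file and renaming it over the original leaves the hard link pointing at the old data, so not every edit shows through.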

Conversation content leaves the device by these routes:

* Inference requests to your configured provider
* Web search queries to your configured search backend, and web access your egress configuration allows
* [Sandbox network access](/docs/third-party/claude-desktop/chat#sandbox-network-access)
* Connector tool calls permitted by your `toolPolicy` configuration and the user's approvals
* Telemetry to your own collector, if you have enabled [content capture](/docs/third-party/claude-desktop/telemetry-export#content-capture)
* The zip files that users export, if you have [turned on export](/docs/third-party/claude-desktop/move-to-new-device#turn-on-export-and-import), and any copy that you make
* The memory dumps that [Windows Error Reporting](#windows-error-reporting) can upload
* The [hooks](/docs/third-party/claude-desktop/hooks#plugin-hooks) and [mods](/docs/third-party/claude-desktop/code-mods#claude-code-mods) of a plugin that the conversation loads, which receive prompts and tool results. A hook's command and a mod's code run on the device as the user, outside the sandbox, and `allowedEgressHosts` and your tool policies don't apply to the requests that they make themselves.

Security reviews most often ask about the following in Chat:

* **Claude can read and update memory in Chat.** In Claude Desktop 20.3155.0 or later, Claude uses the user's [memory](#memory) in a conversation outside a project, and the project's memory in a conversation inside a project. In Claude Desktop 20.10192.0 or later, except in Claude for Government, Claude can by default also [read the user's memory inside a project, and a project's memory outside it](#project-memory). Before Claude Desktop 20.3155.0, and in Claude for Government, Claude uses memory only in conversations inside a project. See [What a Chat conversation can reach](/docs/third-party/claude-desktop/chat#what-a-chat-conversation-can-reach).
* **Project folders are read-only.** See [Project folders in Chat](/docs/third-party/claude-desktop/chat#project-folders-in-chat).
* **Claude can search past chats.** In Claude Desktop 19.56994.0 or later, Claude can search and read the user's other chats and tasks on the device, unless the user or you turn that off. See [Access between chats and tasks](#access-between-tasks). Each search, by Claude or by the user, scans the per-session files on the device on demand. There is no index of conversation content, server-side or local. Each conversation's files stay in a directory of their own.
* **The advanced file analysis sandbox writes only inside the session directory.** The sandbox writes only to the conversation's `outputs/` directory. Commands in the sandbox can reach the hosts in `allowedEgressHosts`, as described under [Sandbox network access](/docs/third-party/claude-desktop/chat#sandbox-network-access). For what the sandbox can read, see [Advanced file analysis](/docs/third-party/claude-desktop/chat#advanced-file-analysis).

## Access between chats and tasks

Claude can read the user's other chats and [tasks](/docs/third-party/claude-desktop/unified-claude#what-users-see-with-unified-claude) on the device without asking first. What Claude reads becomes part of the conversation, which goes to your inference provider. Claude finds these sessions through a search or a list of tasks, and neither one reaches Code sessions. Before Claude Desktop 19.56994.0, Claude has only the list of tasks.

In a task, Claude can also find, open, and change the live artifacts, designs, and slide decks that other sessions made on the device. In Claude Desktop 20.3155.0 or later, Claude can do the same in a chat. In a chat, Claude makes most of these changes without asking, but asks first in some cases, such as for a live artifact that can use connectors. Before Claude Desktop 20.3155.0, Claude in a chat can reach only the artifacts that the chat itself made.

### Turn off access between chats and tasks

To turn off the search and the list of tasks for everyone, add these tool names to [`disabledBuiltinTools`](/docs/third-party/claude-desktop/configuration#disabledbuiltintools) in the [configuration source that applies on the device](/docs/third-party/claude-desktop/configuration-format#which-configuration-source-applies-on-a-device):

```json theme={null}
[
  "mcp__session_info__list_sessions",
  "mcp__session_info__read_transcript"
]
```

Either name turns off the search, and `mcp__session_info__read_transcript` also removes [project chats](#project-chats). While `disabledBuiltinTools` lists one of these names, Claude in a chat can't open the live artifacts, designs, and slide decks that other sessions made. In a task, Claude can still open them.

* **To keep project chats**: list `mcp__session_info__conversation_search` instead of those two names. In Claude Desktop 20.3155.0 or later, this name turns off both the search and the list of tasks, and Claude can still read a project's threads in its project chat. With this name listed, Claude in a chat also can't open the live artifacts, designs, and slide decks that other sessions made. In Claude Desktop 20.12914.0 or later, even with this name listed, Claude in a thread can also read the thread's project chat and that chat's other threads. Before Claude Desktop 20.3155.0, this name turns off only the search.
* **To let each user choose**: list none of these names. In Claude Desktop 19.56994.0 or later, a user can go to **Settings > Your Claude** and turn off **Search and reference chats**. That stops both the search and the list of tasks in the user's own chats and tasks. In Claude Desktop 20.12914.0 or later, Claude can still read a thread's [project chat](#project-chats) and that chat's other threads from the thread. The toggle doesn't cover live artifacts, designs, and slide decks: in Claude Desktop 20.3155.0 or later, Claude can still open and change those of other sessions in a chat.

The **Search and reference chats** toggle starts on, except in a [HIPAA-ready](https://support.claude.com/en/articles/13296973-hipaa-ready-enterprise-plans) organization on the [Enterprise Admin Console](/docs/third-party/claude-desktop/admin-console). A toggle that starts off stops only the search, so in a task Claude can still list and read the user's other tasks, and in a chat Claude can still open the artifacts of other sessions. To stop these as well, add both names from the JSON example to `disabledBuiltinTools`.
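
The choice of names can be sketched as a small function that takes your goal and the oldest version in use. The tool names come from this section. The function `names_to_disable` and the tuple form of the version are hypothetical.

```python
LIST_SESSIONS = "mcp__session_info__list_sessions"
READ_TRANSCRIPT = "mcp__session_info__read_transcript"
CONVERSATION_SEARCH = "mcp__session_info__conversation_search"


def names_to_disable(keep_project_chats: bool, oldest_version: tuple) -> list:
    """Hypothetical helper: names that turn off both the search and the list of tasks.

    Assumption: oldest_version is a tuple of integers, such as (20, 3155, 0).
    """
    if not keep_project_chats:
        # read_transcript also removes project chats.
        return [LIST_SESSIONS, READ_TRANSCRIPT]
    if oldest_version < (20, 3155, 0):
        # On these versions, conversation_search leaves the list of tasks on.
        raise ValueError("conversation_search turns off only the search here")
    return [CONVERSATION_SEARCH]


print(names_to_disable(keep_project_chats=True, oldest_version=(20, 12914, 0)))
```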

### What the search and the list of tasks reach

With [Unified Claude](/docs/third-party/claude-desktop/unified-claude), conversations that start from the home screen are usually tasks. The search and the list of tasks reach different sessions:

| Scope | Search | List of tasks |
| - | - | - |
| Where Claude can use it | In a chat or a task | In a task |
| Finds tasks | Yes | Yes |
| Finds chats | Yes | No |
| Finds archived sessions | Yes | No |
| Finds runs of [scheduled tasks](/docs/third-party/claude-desktop/scheduled-tasks) | No | Yes |
| Keeps [projects](/docs/cowork/guide/projects) apart | Yes | No |

In both cases, Claude reads what the user and Claude wrote. The search also lets Claude list recent chats and tasks and read one of them. These details apply to the search:

* **Projects**: in a project, Claude finds only that project's chats and tasks. Outside a project, Claude finds only those that are in no project.
* **Attachments and tools**: Claude also reads the names of attached files, text that the user added to a message (such as pasted text), and the names of the tools that Claude used with the paths of their files. Claude doesn't get the tools' results. In Claude Desktop 20.24353.0 or later, Claude does get the tools' input, such as commands and the text of files that Claude wrote. The app masks some passwords and keys in that input, but not all.
* **Links**: in Claude Desktop 20.10192.0 or later, the user can ask Claude for a link to a chat or task that the search found. When the user clicks the link, the chat or task opens in Claude Desktop.
* **Scheduled runs, [project chats](#project-chats), and their threads**: Claude can't search from these sessions, and the search doesn't find them.
* **Tasks and chats [without memory](#memory-controls-for-users)**: Claude can't search from such a task or chat, but other chats and tasks can find it. In Claude Desktop 20.10192.0 or later, Claude also can't use the list of tasks from such a task.
* **Chats and tasks that a safety check stopped**: in Claude Desktop 20.3155.0 or later, the search leaves out a chat or task in which a safety check blocked Claude's reply, unless another attempt got past the block.
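
The rows of the table and the **Projects** rule can be sketched as two filters. The `Session` type, its fields, and the sample data are hypothetical. The sketch leaves out project chats, threads, and sessions that a safety check stopped.

```python
from dataclasses import dataclass
from typing import Optional


@dataclass(frozen=True)
class Session:
    # Hypothetical fields. kind is "chat", "task", "scheduled_run", or "code".
    name: str
    kind: str
    project: Optional[str] = None  # None means the session is in no project
    archived: bool = False


def found_by_search(session: Session, current_project: Optional[str]) -> bool:
    # Chats and tasks, archived or not, only in the caller's project scope.
    return session.kind in {"chat", "task"} and session.project == current_project


def found_by_list(session: Session) -> bool:
    # Tasks and scheduled runs in any project, but not archived ones.
    return session.kind in {"task", "scheduled_run"} and not session.archived


sessions = [
    Session("a", "chat"),
    Session("b", "task", archived=True),
    Session("c", "task", project="p1"),
    Session("d", "scheduled_run"),
    Session("e", "code"),
]

print([s.name for s in sessions if found_by_search(s, None)])  # prints ['a', 'b']
print([s.name for s in sessions if found_by_list(s)])  # prints ['c', 'd']
```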

### Project chats

In a project chat, Claude starts a thread for each piece of work and reads what the threads write. In Claude Desktop 18.57950.1 or later, each project has a project chat where tasks run on the device and you set [`projectCoordinatorEnabled`](/docs/third-party/claude-desktop/configuration#projectcoordinatorenabled) to `true` in the [configuration source that applies on the device](/docs/third-party/claude-desktop/configuration-format#which-configuration-source-applies-on-a-device). The key is off until you set it.

* **Threads**: a thread is a task of the project, and up to five threads of a project work at a time. In Claude Desktop 20.12914.0 or later, a project can go over five until the number of threads at work across all projects reaches one for each 3 GB of the device's memory, or six on a device with less than 18 GB.
* **Files of a deleted thread**: in Claude Desktop 20.3155.0 or later, when a user deletes a thread on the project's page, the app first copies the files that Claude made in the thread to the project's folder, where they stay. If the app can't keep the files, it tells the user before it deletes the thread that the files will be deleted too.
* **Permission mode**: in Claude Desktop 19.56994.0 or later, a project chat starts in **Auto** where [`autoModeEnabled`](/docs/third-party/claude-desktop/configuration#automodeenabled) is `true` and the model can run Auto mode, unless the user has picked another mode for that chat. This includes the project chats that users already have. Before that release, and where the key is `false` or unset, a project chat starts in **Manual**.
* **Approvals**: a thread starts in the project chat's permission mode, but never in **Skip all approvals**, and only the user answers its approval prompts.
* **Web access**: in Claude Desktop 20.10192.0 or later, Claude can use [Web Search and Web Fetch](/docs/third-party/claude-desktop/web-tools) in a project chat, under the same settings as in a task. In earlier versions, Claude uses them only in the project's threads.
* **Automatic turns**: when a thread ends, or when a reminder that the user set on a thread comes due, Claude Desktop starts a turn in the project chat by itself. The project chat's permission mode decides whether Claude asks the user before it starts another thread in that turn. In Claude Desktop 20.12914.0 or later, Claude also starts threads in that turn without asking in **Manual** and **Accept edits** mode, unless you set [`autoModeEnabled`](/docs/third-party/claude-desktop/configuration#automodeenabled) to `false`. In these two modes, Claude also steers existing threads without asking. In Claude Desktop 20.24353.0 or later, Claude steers them without asking even if `autoModeEnabled` is `false`, from the project chat or from another thread. What one thread reports can therefore set another thread to work without anyone being asked. In **Auto**, the safety classifier decides in the automatic turn. Each thread still asks for approval as its own permission mode requires.
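
The limit under **Threads** can be sketched as follows for Claude Desktop 20.12914.0 or later. The function names are hypothetical.

```python
PER_PROJECT_LIMIT = 5


def device_thread_limit(memory_gb: int) -> int:
    # One thread for each 3 GB, or six on a device with less than 18 GB.
    return max(6, memory_gb // 3)


def can_start_thread(in_project: int, in_all_projects: int, memory_gb: int) -> bool:
    """Hypothetical helper: whether a project can start one more thread now."""
    if in_project < PER_PROJECT_LIMIT:
        return True
    # Past five, the total across all projects decides.
    return in_all_projects < device_thread_limit(memory_gb)


print(device_thread_limit(16))  # prints 6
print(device_thread_limit(24))  # prints 8
```

In this sketch, a project with five threads at work on a 24 GB device can start a sixth while fewer than eight threads are at work in all projects.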

If you turn `projectCoordinatorEnabled` off again, users keep their projects and tasks, but a project chat becomes read-only and shows **Project chats are turned off**. A thread that is at work keeps running. The project's scheduled tasks keep running unless you set [`scheduledTasksEnabled`](/docs/third-party/claude-desktop/configuration#scheduledtasksenabled) to `false`, which stops all scheduled tasks. Project chats also accept no messages when you hide Projects by setting [`projectsEnabled`](/docs/third-party/claude-desktop/configuration#projectsenabled) to `false`. Projects have no project chat where `disabledBuiltinTools` lists `mcp__session_info__read_transcript`.

## Credentials

Credentials are handled according to how they're delivered:

* **Managed configuration** (for example, `inferenceGatewayApiKey`, `inferenceBedrockBearerToken`): read from the OS preference store or registry at launch and held in memory.
* **API keys saved in the in-app configuration window**: stored in the `configLibrary/` files, encrypted with the operating system's secure storage where the app can use it (Keychain on macOS, DPAPI on Windows, GNOME Keyring or KWallet on Linux). Requires Claude Desktop 4.4212.0 or later, which also encrypts a key that an earlier version saved, at the next launch where secure storage is available. See [Unreadable saved API keys](#unreadable-saved-api-keys).
* **OAuth tokens** (in-app Google sign-in, MCP servers with `oauth: true` in `managedMcpServers` or in an `org-plugins/` plugin): stored in the application-data directory, encrypted with the operating system's secure storage (Keychain on macOS, DPAPI on Windows, GNOME Keyring or KWallet on Linux). On Linux without an unlocked keyring, Claude Desktop 20.10192.0 or later keeps these tokens only in memory, until the user quits the app. Claude Desktop 20.12914.0 or later does the same on a Mac whose keychain can't be opened, and on Windows while secure storage isn't available. While secure storage isn't available, Code sessions don't get the environment variables that the user saved in the app's settings (except `CLAUDE_CONFIG_DIR` in Claude Desktop 20.24353.0 or later), and on a Mac or on Windows the built-in browser keeps cookies and other website data only in memory. A restart of the app can bring secure storage back, so have the user try that first.
* **[Sign-ins to plugin servers](/docs/third-party/claude-desktop/plugin-mcp-servers#sign-in-to-a-plugin-server)**: the OAuth tokens from a sign-in outside **Code** are stored as follows, and any program that runs under the user's OS account can read them:

  * **Windows and Linux**: an unencrypted `.credentials.json` file under `plugin-mcp-auth/` or `connectors/*/plugin-mcp/` in the application-data directory
  * **macOS**: the login keychain, or that file if the keychain rejects the write

  The tokens from a sign-in in **Code** are in [Claude Code's own credential store](https://code.claude.com/docs/en/authentication#credential-management).
* **Secret plugin settings**: a plugin can ask the user for a value that it marks as sensitive, such as an API key. A value entered in **Code** is in [Claude Code's own credential store](https://code.claude.com/docs/en/authentication#credential-management):
  * **Linux, and Windows by default**: an unencrypted file
  * **macOS**: the login keychain, or that file if the keychain rejects the write
* **Credential-helper output**: held in memory for `inferenceCredentialHelperTtlSec` seconds, then discarded and re-fetched.
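
The handling of credential-helper output resembles an in-memory cache with a time to live. The following sketch shows that pattern, not the app's own code. The class name is hypothetical, and `ttl_sec` stands in for `inferenceCredentialHelperTtlSec`. Claude Desktop checks the cached credential's expiry before each turn, and re-runs the helper when the credential has expired or is about to expire. The sketch leaves out the re-run for a credential that is about to expire.

```python
import time
from typing import Callable, Optional


class HelperCache:
    """Hypothetical cache that holds a credential in memory only."""

    def __init__(self, fetch: Callable[[], str], ttl_sec: float,
                 clock: Callable[[], float] = time.monotonic) -> None:
        self._fetch = fetch      # runs the credential helper
        self._ttl_sec = ttl_sec  # stands in for inferenceCredentialHelperTtlSec
        self._clock = clock
        self._value: Optional[str] = None
        self._expires_at = 0.0

    def get(self) -> str:
        now = self._clock()
        # Called before each turn: an expired value is replaced by running the helper again.
        if self._value is None or now >= self._expires_at:
            self._value = self._fetch()
            self._expires_at = now + self._ttl_sec
        return self._value
```

In this model, a shorter time to live runs the helper more often and reuses each credential for less time. With a time to live of 120 seconds or less, Claude Desktop skips the check before each turn, and the helper re-runs at the next session start, or mid-session when the provider rejects the credential.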

### Transient credential files

Processes that cannot receive credentials through an in-memory channel read them from short-lived files that the app writes for them. All of these files are created with owner-only permissions and are cleaned up automatically:

| Path (within the application-data directory) | Contents | Lifecycle |
| - | - | - |
| `ccd-session-secrets/<session-id>/` | The short-lived AWS credentials files of a session on Amazon Bedrock or Claude Platform on AWS with [in-app AWS sign-in](/docs/third-party/claude-desktop/bedrock#in-app-aws-sign-in). A session on Google Cloud's Agent Platform writes no file here. The directory is created with owner-only permissions (mode `0700` on macOS; per-user ACLs on Windows). | Created when the session starts; removed when the session ends; the whole directory is swept at each launch, at each quit, and when the user signs out of the inference provider. |
| `cli-probe/` | The same kind of AWS credentials files, for **Test connection** in the in-app configuration window. | Removed when the test ends, and at each quit. |
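
To spot-check these permissions during a review, a sketch like the following lists session directories that a group or other users can access. The helper names are hypothetical, and you pass in the application-data directory yourself. It reads POSIX mode bits, so it doesn't check Windows ACLs.

```python
import os
import stat
from pathlib import Path


def is_owner_only(path: Path) -> bool:
    # Assumption: POSIX mode bits apply. Windows ACLs aren't checked.
    mode = stat.S_IMODE(os.stat(path).st_mode)
    return (mode & (stat.S_IRWXG | stat.S_IRWXO)) == 0


def loose_secret_dirs(app_data: Path) -> list:
    """Hypothetical helper: names of session directories that aren't owner-only."""
    root = Path(app_data, "ccd-session-secrets")
    if not root.is_dir():
        return []  # nothing to check
    return sorted(p.name for p in root.iterdir()
                  if p.is_dir() and not is_owner_only(p))
```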

### Unreadable saved API keys

An encrypted API key can be decrypted only through the secure storage of the OS user account that saved it, so a copy of the `configLibrary/` files alone can't be decrypted elsewhere. Where that account's secure storage moves with the user, for example in a Windows roaming profile that carries the user's DPAPI keys, the key also decrypts on the other device.

When Claude Desktop can't decrypt the key that its connection uses, it shows the banner **Claude can’t read your saved key** and doesn't start sessions. Connectors set in the same saved configuration aren't listed or started until the app can decrypt the key. The saved file stays as it is.

Have the user enter the key again in the in-app configuration window, then restart the app, after any of these:

* **The data moves without its secure storage**: the application-data directory is copied or restored to another device or another OS user account, for example by a setup script, disk image, or profile template
* **A Windows profile changes**: the profile is rebuilt, roams without the user's DPAPI keys, or belongs to a local account whose password an administrator reset
* **The macOS login keychain is reset**
* **The Claude Safe Storage item is removed from the macOS keychain**
* **The desktop environment changes on Linux**: a key saved under GNOME Keyring can't be decrypted in a KDE session, or the reverse
* **The app is rolled back**: versions earlier than Claude Desktop 4.29.0 send the encrypted text as the key, and the provider refuses it

These cases call for something else:

* **Windows profiles that don't keep the user's DPAPI keys between sign-ins**: the user has to enter the key at each sign-in, so deliver the key through managed configuration instead
* **Secure storage that isn't available as the app launches**: have the user restart the app once secure storage is available. They don't need to enter the key again. For example, on Linux the app can start at login before the keyring does.
* **A macOS keychain that the app can't access as it launches**: this happens, for example, when the user dismisses the keychain prompt. Have the user restart the app, and enter their password or click **Allow** if macOS asks. If the banner stays, have the user enter the key again.
* **A key entered again while secure storage isn't available**: the app saves the key unencrypted and uses it after a restart. At the next launch where secure storage is available, the app encrypts the key, so a later launch without secure storage shows the banner again.
* **Devices with no secure storage that the app can use**, such as Linux without GNOME Keyring or KWallet: the key stays unencrypted, and the configuration window shows **This key is saved unencrypted on this computer.** under the key
* **Tools that read or write the `configLibrary/` files**: a tool that reads the key gets the encrypted value. Don't write that value into another device's files, a managed profile, or a bootstrap response. A tool that writes an unencrypted key still works, and the app encrypts that key at the next launch where secure storage is available.

An API key that managed configuration delivers is never stored in the `configLibrary/` files or encrypted by the app, so it can't become unreadable this way. For users who don't have the key, deliver it through [managed configuration](/docs/third-party/claude-desktop/mdm), or send them an exported **JSON config** file to [import](/docs/third-party/claude-desktop/in-app-configuration#set-up-a-device-without-mdm). Where users type a key in, keep it somewhere they can get it again.

## Automatic deletion of idle sessions

By default, chats, tasks, and Code sessions stay on the device until the user deletes them, except [incognito chats](/docs/third-party/claude-desktop/unified-claude#let-users-start-incognito-chats). To delete them after a period without activity, set [`chatSessionRetentionDays`](/docs/third-party/claude-desktop/configuration#chatsessionretentiondays), [`taskSessionRetentionDays`](/docs/third-party/claude-desktop/configuration#tasksessionretentiondays), or [`codeSessionRetentionDays`](/docs/third-party/claude-desktop/configuration#codesessionretentiondays) to a number of days from 1 to 3650. Each key covers one kind of session, and a kind you leave unset is kept until the user deletes it. On a [Claude apps gateway](https://code.claude.com/docs/en/claude-apps-gateway), and before Claude Desktop 19.28495.0, use `coworkSessionRetentionDays`, the earlier name of `taskSessionRetentionDays`.
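
A minimal sketch that builds these keys, checks the range, and leaves out any kind you want to keep. The key names come from this page. The helper `retention_config`, its parameters, the sample periods, and integer values are assumptions.

```python
import json
from typing import Optional


def retention_config(chat: Optional[int] = None, task: Optional[int] = None,
                     code: Optional[int] = None,
                     use_earlier_task_key: bool = False) -> dict:
    """Hypothetical helper. Assumption: each key takes an integer number of days."""
    # Use the earlier name on a Claude apps gateway and before 19.28495.0.
    task_key = ("coworkSessionRetentionDays" if use_earlier_task_key
                else "taskSessionRetentionDays")
    wanted = {
        "chatSessionRetentionDays": chat,
        task_key: task,
        "codeSessionRetentionDays": code,
    }
    for key, days in wanted.items():
        if days is not None and not 1 <= days <= 3650:
            raise ValueError(f"{key} must be from 1 to 3650")
    # An unset key keeps that kind of session until the user deletes it.
    return {key: days for key, days in wanted.items() if days is not None}


# Sample periods: chats for 30 days, tasks for 90, Code sessions kept.
print(json.dumps(retention_config(chat=30, task=90), indent=2))
```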

Idle time counts from the session's last activity, such as a message, or from when the app imported the session, whichever is later. In Claude Desktop 20.10192.0 or later, opening a chat or a task also counts as activity. Before Claude Desktop 20.10192.0, opening one counts as activity only until the app quits. Pinned sessions aren't exempt. Before Claude Desktop 6.28899.6, the app can delete an imported Code session soon after the import if the session's last activity is older than the period.
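
The idle-time rule can be sketched as follows. The function name and the sample dates are hypothetical, and treating a session as past the period on the day the period ends is an assumption.

```python
from datetime import date, timedelta
from typing import Optional


def past_period(last_activity: date, today: date, days: Optional[int],
                imported_on: Optional[date] = None) -> bool:
    """Hypothetical helper: whether a session has been idle for the period."""
    if days is None:
        return False  # an unset key keeps the session
    # Idle time counts from the later of the last activity and the import.
    start = max(last_activity, imported_on) if imported_on else last_activity
    # Assumption: the boundary day counts as past the period.
    return today - start >= timedelta(days=days)


old, today = date(2026, 1, 1), date(2026, 3, 15)
print(past_period(old, today, 30))  # prints True
print(past_period(old, today, 30, imported_on=date(2026, 3, 1)))  # prints False
```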

> [!WARNING]
>
> If you set `chatSessionRetentionDays` or `taskSessionRetentionDays`, Claude Desktop 6.28899.2 and later delete idle chats and tasks that earlier versions keep past the period you set. The app can delete many of them at once, shortly after it first starts on 6.28899.2 or later. Users see no notice, and deleted sessions can't be recovered.
>
> Earlier versions keep an idle chat or task for one more period after actions such as these, which Claude Desktop 6.28899.2 and later don't count as activity:
>
> * **Turning a connector or tool on or off**: from Claude Desktop 3.1623.0 until 6.28899.2, when a user does this, the app can keep all of that user's idle chats and tasks
> * **Renaming or pinning a chat or task without sending a message**: this affects only that chat or task
>
> If you want those sessions deleted, you don't need to do anything. To keep some users' sessions, make the change described under [Keep sessions for some users](#keep-sessions-for-some-users) now, before their devices update.

With [Unified Claude](/docs/third-party/claude-desktop/unified-claude) on, a conversation started from the home screen is a task on every device that [can run tasks](/docs/third-party/claude-desktop/unified-claude#what-users-see-with-unified-claude). From Claude Desktop 20.3155.0, that includes devices that can't run Claude's virtual machine. From Claude Desktop 20.10192.0, that also includes Windows devices with the legacy `.exe` install. `taskSessionRetentionDays` covers such a conversation along with users' other tasks, and `chatSessionRetentionDays` still covers Chat conversations. While `taskSessionRetentionDays` is unset, neither key deletes a home-screen conversation that is a task, even if `chatSessionRetentionDays` is set. If you use `chatSessionRetentionDays`, keep it and set `taskSessionRetentionDays` as well.
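
The following sketch shows the gap that this can leave when only the chat key is set. The function is hypothetical, and it covers a home-screen conversation that is a task.

```python
from typing import Optional


def home_screen_retention(config: dict) -> Optional[int]:
    """Hypothetical helper: the period for a home-screen conversation that is a task, or None if kept."""
    return config.get("taskSessionRetentionDays")


chat_only = {"chatSessionRetentionDays": 30}
both = {"chatSessionRetentionDays": 30, "taskSessionRetentionDays": 30}

print(home_screen_retention(chat_only))  # prints None
print(home_screen_retention(both))  # prints 30
```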

### Chats and tasks in a project

In Claude Desktop 20.10192.0 or later, the chats and tasks of a [project](/docs/cowork/guide/projects) stay until nobody has used the project for the period, so some of them stay longer than the period. The app then deletes them, and keeps the project. Before Claude Desktop 20.10192.0, the app deletes each chat and task by its own idle time, even if the project is in use.

* **What counts as use of the project**: for example, a message in one of its chats or tasks, opening one of them or the project's page, a change to the project's name, instructions, or folders, a file that the user adds or removes in the app, and a run of one of its scheduled tasks. Code sessions don't count, and neither does a change that another program makes to the project's files.
* **What also keeps the chats and tasks**: a scheduled task in the project that is on, unless you set [`scheduledTasksEnabled`](/docs/third-party/claude-desktop/configuration#scheduledtasksenabled) to `false`. A reminder that the user set on one of the project's threads keeps them until the period has passed after the time of the reminder. In Claude Desktop 20.12914.0 or later, so does a reminder that [Claude set](/docs/third-party/claude-desktop/scheduled-tasks#reminders-that-claude-sets-in-a-task) in one of the project's tasks.
* **Each period on its own**: the app applies `chatSessionRetentionDays` to the project's chats and `taskSessionRetentionDays` to its tasks, so the chats can be deleted before the tasks.
* **Runs of scheduled tasks**: the app deletes a run by the run's own idle time, even while the project is in use. Where [project chats](#project-chats) are on, the runs stay with the project's other tasks instead.
* **A chat or task that leaves its project**: if the user takes it out of the project, or deletes the project, a new period starts for the chat or task.
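
These rules can be sketched as an earliest deletion date for a project's chats or tasks, in Claude Desktop 20.10192.0 or later. The function name, its parameters, and the sample dates are hypothetical. The sketch counts in whole days and leaves out runs of scheduled tasks.

```python
from datetime import date, timedelta
from typing import Iterable, Optional


def earliest_deletion(last_project_use: date, days: Optional[int],
                      scheduled_task_on: bool = False,
                      reminders: Iterable[date] = ()) -> Optional[date]:
    """Hypothetical helper: None means no deletion date applies yet.

    Pass scheduled_task_on=False if scheduledTasksEnabled is false.
    """
    if days is None or scheduled_task_on:
        return None
    # The period runs from the latest use of the project or the latest reminder.
    start = max([last_project_use, *reminders])
    # Assumption: whole days are precise enough for planning.
    return start + timedelta(days=days)


last_use = date(2026, 5, 1)
print(earliest_deletion(last_use, 30))  # chats, prints 2026-05-31
print(earliest_deletion(last_use, 90))  # tasks, prints 2026-07-30
```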

### What automatic deletion removes

The app deletes whole sessions in the background:

* **Chats**: the app deletes a chat, its copies of attached files, its outputs, and the live artifacts (interactive pages) that Claude created in the chat, except in the cases that the next two bullets describe. The live artifacts of chats deleted before Claude Desktop 4.16336.0 stay on the device.
* **Artifacts that are still in use**: in Claude Desktop 20.10192.0 or later, when automatic deletion deletes a chat, a live artifact, a design, or a deck that the chat made stays if the user or Claude opened or changed it within the period that `chatSessionRetentionDays` sets. The app deletes the artifact later, once nobody has opened or changed it for that period. While a run of a scheduled task is due or under way, the app keeps these artifacts for up to 30 days longer. Claude Desktop 20.12914.0 or later also keeps them after a scheduled task's run fails, or starts without one of the task's folders or without your bootstrap server's settings. In that case, they stay until a run of that task ends successfully, and for no more than the same 30 days. Before Claude Desktop 20.10192.0, automatic deletion deletes the artifact with the chat, even if the artifact is still in use.
* **Artifacts that several chats changed**: in Claude Desktop 20.3155.0 or later, a live artifact, a design, or a deck that a chat made can stay after that chat is deleted:
  * **Automatic deletion**: an artifact that another chat has also changed is deleted with the last of those chats, or later if the artifact is still in use. Before Claude Desktop 20.10192.0, a change made in a task or a Code session doesn't keep the artifact.
  * **Deletion by the user**: an artifact that another chat, a task, or a Code session has also changed stays. If another chat has changed it, automatic deletion can still delete it with the last of those chats.
* **Tasks**: the app deletes a task, its copies of attached files, and its outputs. The task's live artifacts stay. A home-screen conversation that is a task is deleted the same way, and its live artifacts stay.
* **[Designs and slide decks](/docs/third-party/claude-desktop/design-and-slides)**: when the app or the user deletes a chat, the app also deletes the designs and decks made in the chat, if `artifactsEnabled` is `true` at that time. A design or a deck stays in the cases described under **Artifacts that are still in use** and **Artifacts that several chats changed**.
  * A copy that the user made of a design or deck with **Duplicate** isn't deleted with the chat, and stays on the device until the user deletes the copy.
  * In Claude Desktop 20.24353.0 or later, a design or deck can stay in other cases too, and some stay past the period. For example, when the user deletes a chat, the app keeps a deck that the user had worked on before the chat began, and a design that a remaining deck shows.
  * The designs and decks made in a task, in a home-screen conversation that is a task, or in a Code session stay on the device until the user [deletes them](/docs/third-party/claude-desktop/design-and-slides#use-design-and-slides).
* **Code sessions**: the app deletes a session and its conversation.
  * **Working folder**: the app also removes the session's [Git worktree](https://code.claude.com/docs/en/worktrees), except in some cases, such as when the worktree has uncommitted changes or the session is pinned. Other files in a working folder that the user chose stay.
  * **A session that another session came from**: in Claude Desktop 20.3155.0 or later, the app keeps an idle session, even past the period, while a session that was forked or started from it is in use or hasn't itself been idle for the period.
  * **Addresses visited in the built-in browser**: in Claude Desktop 20.3155.0 or later, the app also deletes the [visited addresses](/docs/third-party/claude-desktop/browser#site-approvals-and-protections-in-the-built-in-browser) that are older than the period.
  * **A session started without choosing a folder**: the app also deletes the private folder that it made, with every file in it. In Claude Desktop 19.28495.1 or later, the app keeps such a session and its folder while any file in the folder has changed within the period. If another session still uses that folder, the folder stays.
  * **On an SSH host or in WSL**: sessions aren't affected, unless you set [`codeSessionRetentionIncludeSshAndWsl`](/docs/third-party/claude-desktop/configuration#codesessionretentionincludesshandwsl) to `true`. Even with that key, every file on the SSH host or inside the WSL distribution stays, including worktrees and Claude Code's own transcripts. See [Delete idle SSH and WSL sessions](#delete-idle-ssh-and-wsl-sessions).
* **Task folders with no session record**: if both `chatSessionRetentionDays` and `taskSessionRetentionDays` are set, the app also deletes the folder of a new task that stopped before the app saved it, once nothing in the folder has changed for the longer of the two periods.
* **Code sessions from the terminal**: a session that the user resumes in **Code** from Claude Code in the terminal, or imports with **Help > Troubleshooting > Import Claude Code CLI Sessions…**, uses the terminal's own transcript in `~/.claude/projects/`, not a copy. When the app deletes the session, it deletes that transcript too, except in some cases, such as when Claude Code is running the conversation or wrote to the transcript in the last `codeSessionRetentionDays` days.

The app keeps each project, with its files, instructions, and memory, and keeps the user's memory. Files that Claude made in a project's chats and tasks, and didn't save in the project's folders, are outputs of those chats and tasks, so the app deletes them too. A session that is running or open on screen is skipped until a later pass. On a device that gets its configuration from a server, the app stops deleting idle sessions shortly after it loses contact with that server.
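
Two of these rules depend on more than one value: a Code session can stay because of the sessions that came from it, and a task folder with no session record uses two periods. The following is a minimal sketch of those two rules, not the app's code. The class, field, and function names are hypothetical. The sketch assumes that a session that has been idle for exactly the period counts as past it, and it leaves out the other exceptions.

```python
from dataclasses import dataclass, field
from typing import List, Optional


@dataclass
class CodeSession:
    """Hypothetical record of a local Code session."""

    idle_days: int
    in_use: bool = False  # Assumption: running or open on screen
    derived: List["CodeSession"] = field(default_factory=list)  # Forked or started from it


def can_delete_code_session(session: CodeSession, period_days: int) -> bool:
    """Return True if the session and every session that came from it are idle for the period."""
    # Assumption: being idle for exactly the period counts as past it.
    if session.in_use or session.idle_days < period_days:
        return False
    return all(not d.in_use and d.idle_days >= period_days for d in session.derived)


def can_delete_unsaved_task_folder(
    unchanged_days: int, chat_days: Optional[int], task_days: Optional[int]
) -> bool:
    """Apply the rule only if both periods are set, and use the longer one."""
    if chat_days is None or task_days is None:
        return False
    return unchanged_days >= max(chat_days, task_days)


parent = CodeSession(idle_days=120, derived=[CodeSession(idle_days=10)])
print(can_delete_code_session(parent, 90))         # False: the fork is too recent
print(can_delete_unsaved_task_folder(60, 30, 90))  # False: 90 days is the longer period
```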

### Delete idle SSH and WSL sessions

To have `codeSessionRetentionDays` also cover Code sessions on an SSH host or in WSL, set `codeSessionRetentionIncludeSshAndWsl` to `true` in the same source as `codeSessionRetentionDays`. Users get no warning and no notice, and the app can't restore a deleted session.

This key requires Claude Desktop 18.19841.0 or later. Update each device before you add `codeSessionRetentionIncludeSshAndWsl`, because a version that doesn't recognize the key [can turn off other settings](/docs/third-party/claude-desktop/mdm#keys-that-an-earlier-version-does-not-recognize). On a Linux device, such a version can also leave automatic deletion of idle sessions off.

* **What the app deletes**: the session and the app's copy of its conversation on the user's device. The app also deletes pinned sessions.
* **When**: once the session has been idle for the period plus 7 days. If a session has already been idle that long, the app deletes it at the first pass after `codeSessionRetentionIncludeSshAndWsl` reaches the device, which can be within minutes.
* **On the host**: on an SSH host that the app is connected to, the app first ends the session's Claude Code process if it knows of no work in that process. Any work in the process that the app can't see ends too. The app can be connected to a host even if the user hasn't opened a session, because at startup it reconnects to the hosts that the user used most recently, however long ago that was. In WSL, the app doesn't end the process.
* **What delays the deletion**: in a session on an SSH host, a background command or a scheduled task that the app knows of delays the deletion, and so does a message that is waiting to be sent. A Claude Code process also delays the deletion if the app can't end it, because the host isn't connected or the session is in WSL.
  * The delay usually lasts until the session has been idle for the period plus 37 days, and then the app deletes the session anyway.
  * If the app is connected to the SSH host at that point, the app first ends the process, which also stops the process's background commands.
  * Messages that are waiting to be sent and unsaved edits are lost. A process that the app couldn't end can keep running on the host or in the WSL distribution.
* **What stays**: every file on the host or inside the WSL distribution, including project files, worktrees, and Claude Code's own transcripts. A WSL distribution is on the user's device, so a WSL session's conversation stays on that device. By default, Claude Code keeps these transcripts at any age, and you can [give them an age limit](#limit-the-age-of-ssh-and-wsl-transcripts).
* **What a user can resume**: where [resuming a saved session](/docs/third-party/claude-desktop/ssh-bedrock#where-resuming-a-saved-session-is-available) is available, a user can start a new session from a transcript that is still on the host. The app then copies the conversation back to the device. If the host or the WSL distribution no longer has the transcript, the conversation is gone.
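
The timing rules above can be sketched as a small function that estimates how many idle days pass before the app deletes a session. The function and parameter names are hypothetical, and the sketch assumes that the cause of a delay lasts until the usual limit of the period plus 37 days.

```python
def idle_days_before_deletion(
    period_days: int,
    location: str,                  # Hypothetical values: "ssh" or "wsl"
    known_work: bool = False,       # Background command, scheduled task, or waiting message
    process_running: bool = False,  # A Claude Code process for the session
    host_connected: bool = False,
) -> int:
    """Estimate the idle days after which the app deletes an SSH or WSL session."""
    if location == "wsl":
        # The app doesn't end the process in WSL, so a running process delays deletion.
        delayed = process_running
    else:
        # On SSH, known work delays deletion, and so does a process the app can't reach.
        delayed = known_work or (process_running and not host_connected)
    # Assumption: the cause of a delay lasts until the usual limit.
    return period_days + (37 if delayed else 7)


print(idle_days_before_deletion(30, "ssh"))                        # 37
print(idle_days_before_deletion(30, "wsl", process_running=True))  # 67
```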

To keep some users' sessions, see [Keep sessions for some users](#keep-sessions-for-some-users). To stop deleting SSH and WSL sessions, remove `codeSessionRetentionIncludeSshAndWsl` or set it to `false`.
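
Because an earlier version can turn off other settings, one option is to add the key only after every device reports a version that supports it. This is a minimal sketch, assuming that you have a list of device versions from your own inventory and that both keys sit side by side in the same source. The function names, versions, and 30-day period are hypothetical.

```python
import json

MIN_VERSION = (18, 19841, 0)  # First version that recognizes the key


def parse_version(text):
    """Turn a dotted version string into a tuple, so that versions compare numerically."""
    return tuple(int(part) for part in text.split("."))


def code_retention_keys(period_days, device_versions):
    """Add the SSH and WSL key only if every known device supports it."""
    # Assumption: both keys go at the same level of the same source.
    keys = {"codeSessionRetentionDays": period_days}
    if device_versions and all(parse_version(v) >= MIN_VERSION for v in device_versions):
        keys["codeSessionRetentionIncludeSshAndWsl"] = True
    return keys


# Hypothetical inventory in which every device is up to date.
print(json.dumps(code_retention_keys(30, ["18.19841.0", "20.3155.0"]), indent=2))
```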

### Limit the age of SSH and WSL transcripts

To [give Claude Code's own transcripts an age limit](https://code.claude.com/docs/en/claude-directory#cleaned-up-automatically), set one of these keys on each SSH host and in each WSL distribution:

* `cleanupPeriodDays` in [Claude Code managed settings](https://code.claude.com/docs/en/managed-settings)
* [`desktopSessionCleanupPeriodDays`](https://code.claude.com/docs/en/settings-reference#desktopsessioncleanupperioddays) in Claude Code's user or managed settings

If you use managed settings, follow [Add a key to Claude Code managed settings](/docs/third-party/claude-desktop/code-managed-settings), because new managed settings can replace Claude Desktop's policy, including the sandbox.
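
For the user settings option, the following sketch adds `desktopSessionCleanupPeriodDays` to a settings file and keeps the keys that are already there. It assumes that the file is a JSON object with the key at the top level. The function name, the existing key, and the 60-day limit are hypothetical, and the example writes only to a temporary folder.

```python
import json
import tempfile
from pathlib import Path


def set_transcript_age_limit(path: Path, days: int) -> dict:
    """Add the age limit to a JSON settings file without dropping its other keys."""
    settings = json.loads(path.read_text(encoding="utf-8")) if path.exists() else {}
    # Assumption: the key is a top-level number of days.
    settings["desktopSessionCleanupPeriodDays"] = days
    path.parent.mkdir(parents=True, exist_ok=True)
    path.write_text(json.dumps(settings, indent=2) + "\n", encoding="utf-8")
    return settings


with tempfile.TemporaryDirectory() as folder:
    demo = Path(folder) / "settings.json"
    demo.write_text('{"exampleExistingKey": true}', encoding="utf-8")  # Hypothetical key
    result = set_transcript_age_limit(demo, 60)
    print(result)
```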

### Keep sessions for some users

> [!WARNING]
>
> `sessionRetentionHold` is deprecated. Claude Desktop stopped reading it at 12:00 PM Pacific Time on December 17, 2026. The app deletes the idle sessions of the users that the key covered, under the periods that are set for them. Deleted sessions can't be recovered.
>
> If you use `sessionRetentionHold`, do the following. On a Claude apps gateway, and for devices before Claude Desktop 19.28495.0, use `coworkSessionRetentionDays`, the earlier name of `taskSessionRetentionDays`.
>
> 1. Change `chatSessionRetentionDays`, `taskSessionRetentionDays`, and `codeSessionRetentionDays` for the same users now, as described under [Keep sessions for some users](#keep-sessions-for-some-users).
> 2. If the hold is in the catch-all policy (`match: {}`) of a Claude apps gateway, it also covers the users of every other policy that leaves `sessionRetentionHold` out. If it is in the organization-wide settings of the Enterprise Admin Console, it also covers the users of every per-group permission policy that leaves it out. In either case, set all three keys to `3650` where the hold is and in every policy that sets any of the three keys. You don't need to add a policy or change the order of your policies.
> 3. Once the change has reached the devices of every user that the hold covers, remove `sessionRetentionHold`.
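
Step 2 can be sketched as follows for a hold in a catch-all policy or in organization-wide settings. The sketch assumes that each policy's settings are a flat dictionary. The function names and sample periods are hypothetical. It leaves `sessionRetentionHold` in place, because step 3 removes that key later.

```python
HOLD_DAYS = 3650
TASK_NAMES = ("taskSessionRetentionDays", "coworkSessionRetentionDays")
ALL_NAMES = ("chatSessionRetentionDays", "codeSessionRetentionDays") + TASK_NAMES


def with_hold(settings, task_key):
    """Return a copy with all three periods set to the longest value."""
    updated = dict(settings)
    for key in ("chatSessionRetentionDays", task_key, "codeSessionRetentionDays"):
        updated[key] = HOLD_DAYS
    # If the settings also have the other name of the task key, change that value too.
    for key in TASK_NAMES:
        if key in updated:
            updated[key] = HOLD_DAYS
    return updated


def replace_broad_hold(broad, others, task_key):
    """Update the settings that have the hold and every policy that sets any period."""
    changed = [
        with_hold(p, task_key) if any(k in p for k in ALL_NAMES) else dict(p)
        for p in others
    ]
    return with_hold(broad, task_key), changed


# Hypothetical gateway settings, which use the earlier name of the task key.
catch_all = {"sessionRetentionHold": True, "chatSessionRetentionDays": 30}
policies = [{"codeSessionRetentionDays": 14}, {}]
new_catch_all, new_policies = replace_broad_hold(
    catch_all, policies, "coworkSessionRetentionDays"
)
print(new_catch_all)
print(new_policies)
```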

To keep some users' idle sessions from being deleted, for example under a legal hold, change `chatSessionRetentionDays`, `taskSessionRetentionDays`, and `codeSessionRetentionDays` for those users. If your configuration has `coworkSessionRetentionDays`, the earlier name of `taskSessionRetentionDays`, change the value under that name. If it has both names, change both values. Make the change in the source that their devices get their configuration from:

* **[Bootstrap server](/docs/third-party/claude-desktop/bootstrap) or [MDM profile](/docs/third-party/claude-desktop/mdm)**: if those users' devices use a bootstrap server, make the change in the server's response, because the app then ignores these keys in the MDM profile. Set the three keys to `3650`, the longest period, or leave them out, which keeps sessions until the user deletes them.
* **MDM profile on macOS**: if those users' Macs get these keys from an MDM profile and have a [machine profile](/docs/third-party/claude-desktop/mdm#4-deploy-the-configuration) for the app, make the change in the machine profile, then remove the three keys from any user profile.
* **[Enterprise Admin Console](/docs/third-party/claude-desktop/admin-console)**: set the three keys to `3650` in a [per-group permission policy](/docs/third-party/claude-desktop/admin-console#per-group-permission-policies) for those users' group. Rank that policy above their other policies. If the policy leaves a key out, those users keep the period that they had. To keep every user's sessions, set the three keys to `3650` in the organization-wide settings and in every per-group permission policy that sets any of them.
* **[Claude apps gateway](https://code.claude.com/docs/en/claude-apps-gateway)**: set all three keys to `3650` in the `desktop` block of a policy that matches only those users, and put that policy before every other policy that matches them. There, use `coworkSessionRetentionDays`, the earlier name of `taskSessionRetentionDays`.
  * If this policy leaves one of the keys out, those users can [get a shorter period for it from a policy listed after it](https://code.claude.com/docs/en/claude-apps-gateway-config#claude-desktop-overlay), such as the catch-all policy.
  * By default, the gateway applies only the [first policy that matches a user](https://code.claude.com/docs/en/claude-apps-gateway-config#managed), and takes any setting that policy leaves out from the catch-all policy. Copy into this policy any other settings that those users need.
  * To keep every user's sessions, set all three keys to `3650` in the catch-all policy, keep it last, and set them to `3650` in every other policy that sets any of the three keys.
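
The gateway's default behavior explains why the policy for these users must set all three keys. The following is a minimal model of that behavior, not the gateway's code. The 30-day periods are hypothetical.

```python
def effective_desktop_settings(first, catch_all):
    """Apply the first matching policy, and fill the gaps from the catch-all policy."""
    return {**catch_all["desktop"], **first["desktop"]}


policies = [
    {
        # The first policy that matches the users under the hold.
        # This policy leaves out codeSessionRetentionDays.
        "desktop": {"chatSessionRetentionDays": 3650, "coworkSessionRetentionDays": 3650},
    },
    {
        "match": {},  # Catch-all policy, listed last
        "desktop": {
            "chatSessionRetentionDays": 30,
            "coworkSessionRetentionDays": 30,
            "codeSessionRetentionDays": 30,
        },
    },
]

held = effective_desktop_settings(policies[0], policies[-1])
print(held["chatSessionRetentionDays"])  # 3650
print(held["codeSessionRetentionDays"])  # 30, taken from the catch-all policy
```

In this model, the users under the hold still lose idle Code sessions after 30 days, until their policy sets `codeSessionRetentionDays` too.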

A running app finds a change on a server at its next [configuration check](/docs/third-party/claude-desktop/configuration-format#when-a-configuration-change-on-a-device-takes-effect) (every 10 minutes by default), and a change to an MDM profile once the profile reaches the device. It then stops deleting under the old period, without a restart. Until then, it can still delete sessions under the old period.

Other deletions continue, such as these:

* **By users**: users can delete their own sessions, for example from the sidebar. In the [**Storage** window](#how-users-free-up-disk-space), they can delete inactive chats and tasks and remove the Git worktrees of Code sessions, including uncommitted changes and files that Git ignores.
* **By Claude Code**: [Claude Code's own cleanup](https://code.claude.com/docs/en/claude-directory#cleaned-up-automatically) deletes some of its older files, such as checkpoints and large tool outputs. If [Claude Code managed settings](https://code.claude.com/docs/en/managed-settings) set `cleanupPeriodDays`, it also deletes Code session conversations older than that number of days. Other Claude Code settings can also give those conversations an age limit, such as [`desktopSessionCleanupPeriodDays`](https://code.claude.com/docs/en/settings-reference#desktopsessioncleanupperioddays) in user or managed settings.

For users whose sessions you must keep, also make these changes to Claude Code's settings, and deploy them together:

* Set `cleanupPeriodDays` to `36500` in each of these places:
  * The Claude Code managed settings on their devices
  * Server-managed settings or a Claude apps gateway's `code` settings, if their Code sessions get them
  * Each SSH host or WSL distribution where they run Code sessions
* Where a device, host, or distribution has no Claude Code managed settings yet, also set `parentSettingsBehavior` to `"merge"` in the settings that you create, so that Claude Code still applies the [managed policy](/docs/third-party/claude-desktop/code-keys#applied-as-managed-policy) that Claude Desktop supplies. Follow [Add a key to Claude Code managed settings](/docs/third-party/claude-desktop/code-managed-settings).
* If developers on those devices sign in to the Enterprise Admin Console from Claude Code, also set `forceLoginOrgUUID` to your organization's ID in those settings, as described under [Keep managed settings beside the console](/docs/third-party/claude-desktop/admin-console-claude-code-reference#keep-managed-settings-beside-the-console). Otherwise, Claude Code ignores your console settings on those devices.

Claude Code then keeps the conversations, checkpoints, and large tool outputs of those users' sessions.
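
The three changes can be combined as in this minimal sketch, which builds the managed settings for one device, host, or distribution. It assumes that the keys are top-level entries of a JSON object. The function name and the organization ID placeholder are hypothetical.

```python
import json


def managed_settings_for_hold(existing=None, org_id=None):
    """Build the settings. Pass existing=None if no managed settings exist yet."""
    if existing is None:
        # New settings merge with the managed policy that Claude Desktop supplies.
        settings = {"parentSettingsBehavior": "merge"}
    else:
        settings = dict(existing)
    settings["cleanupPeriodDays"] = 36500
    if org_id is not None:
        # Only if developers sign in to the Enterprise Admin Console from Claude Code.
        settings["forceLoginOrgUUID"] = org_id
    return settings


# Hypothetical placeholder: replace it with your organization's ID.
print(json.dumps(managed_settings_for_hold(org_id="YOUR_ORG_ID"), indent=2))
```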

## How users free up disk space

The **Storage** window shows how much disk space Claude uses on the device. To open it, users go to **Settings > Desktop app** and click **Manage** next to **Storage**. They can also enter `/storage` in the message box in the Claude or Code tab. The window requires Claude Desktop 3.6556.1 or later.

In the window, users can free up disk space that their own sessions use on the device, except for pinned sessions:

* **Chats and tasks**: the app deletes inactive ones, including runs of scheduled tasks, together with the files, live artifacts, designs, and slide decks that [automatic deletion](#what-automatic-deletion-removes) deletes with a chat or task.
  * In Claude Desktop 20.3155.0 or later, an artifact that another chat, a task, or a Code session has also changed stays, as when the user deletes the chat.
  * In Claude Desktop 20.10192.0 or later, the window deletes a chat's artifacts even if they're still in use, which automatic deletion doesn't do.
  * The window also deletes inactive chats and tasks of a project that is in use. Where [project chats](#project-chats) are on, the window in Claude Desktop 20.10192.0 or later first copies the files that Claude made in a project's thread to the project's folder. If the window can't copy the files, it keeps the thread.
  * Other files stay too, such as a task's live artifacts, designs, and slide decks, the rest of `~/Claude/`, and files in folders that the user connected.
* **Code sessions**: the user selects sessions in a list, and the app removes their [Git worktrees](https://code.claude.com/docs/en/worktrees), including files that Git ignores. The list leaves out worktrees that the app can't safely remove and those of sessions that are running or open. If a selected worktree has uncommitted changes, the app asks the user to confirm, and then those changes are lost. The sessions and their conversations stay. Before Claude Desktop 6.28899.2, the user could also use the window to delete inactive Code sessions and their conversations.

Users can't undo these deletions.

When the disk that holds the application-data directory has less than 10 GB free, the app shows a **Low disk space** notice. Users can click **Manage storage** in the notice to open the **Storage** window.
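
To estimate whether a device shows the notice, you could check the free space yourself, as in this sketch. It assumes that 10 GB means 10^10 bytes, which can differ from how the app counts. The function names are hypothetical.

```python
import shutil

LOW_SPACE_BYTES = 10 * 10**9  # Assumption: decimal gigabytes


def is_low_space(free_bytes: int) -> bool:
    """Return True if the free space is under the threshold."""
    return free_bytes < LOW_SPACE_BYTES


def likely_shows_notice(app_data_dir: str) -> bool:
    """Check the disk that holds the given directory."""
    return is_low_space(shutil.disk_usage(app_data_dir).free)


# Placeholder: pass the application-data directory instead of the current folder.
print(likely_shows_notice("."))
```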

You can't hide the **Storage** window or the **Low disk space** notice with a configuration key.

## Move a user to a new device

You can [move a user's Claude Desktop data to a new device](/docs/third-party/claude-desktop/move-to-new-device) with an export or a copy:

* **Export**: review [what can leave and enter a device](#what-can-leave-and-enter-a-device), [turn on export and import](/docs/third-party/claude-desktop/move-to-new-device#turn-on-export-and-import), or [fix the `UNPACK_FOLDER_BLOCKED` error](/docs/third-party/claude-desktop/move-to-new-device#fix-the-unpack_folder_blocked-error)
* **Copy**: check [what a copy moves and requires](/docs/third-party/claude-desktop/move-to-new-device#move-data-with-a-copy), then [copy the data to the new device](/docs/third-party/claude-desktop/move-to-new-device#copy-the-data-to-the-new-device)

## What can leave and enter a device

You [turn on export and import](/docs/third-party/claude-desktop/move-to-new-device#turn-on-export-and-import) with `exportEnabled` and `enabled` under [`claudeAiImport`](/docs/third-party/claude-desktop/configuration#claudeaiimport). `exportEnabled` works only when `enabled` is on.
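
The following sketch shows how the two settings combine. It assumes that `claudeAiImport` is an object that holds both settings and that a setting you leave out is off. The function name is hypothetical.

```python
def transfer_permissions(config):
    """Return what users can do under the claudeAiImport settings."""
    section = config.get("claudeAiImport", {})
    # Assumption: a setting that is left out counts as off.
    can_import = section.get("enabled") is True
    # exportEnabled has no effect unless enabled is on.
    can_export = can_import and section.get("exportEnabled") is True
    return {"import": can_import, "export": can_export}


print(transfer_permissions({"claudeAiImport": {"enabled": True, "exportEnabled": True}}))
# {'import': True, 'export': True}
print(transfer_permissions({"claudeAiImport": {"exportEnabled": True}}))
# {'import': False, 'export': False}
```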

> [!WARNING]
>
> The export zip file isn't encrypted. Sessions, project files, designs, slide decks, memory, scheduled tasks, skills, plugins, and the arguments of local MCP servers are copied as they are, with any passwords or API keys written in them. Sign-ins, connector tokens, saved provider API keys, and the environment variable values of the local MCP servers that users added stay on the old device. Tell users to import only their own exports, to keep the file private, and to delete every copy when they no longer need it.

### What an export file contains

With `exportEnabled`, users can export their data to a zip file anywhere they can save files. The file contains:

* Sessions with attached and output files
* Projects, and the files of each project's folder directly inside the **Projects** folder of the user's Claude files folder (`~/Claude/Projects` by default). If the user chose several folders there for a project, the export includes only the first. The export also includes the files that the user added under **Files**, and the folders there that [**Merge into existing**](/docs/third-party/claude-desktop/import#if-a-project-already-exists) added. In Claude Desktop 20.24353.0 or later, the export also covers project folders in a `Claude/Projects` folder that the app [created inside an allowed folder](/docs/third-party/claude-desktop/local-access#workspace-folder-allowlist).
* Memory, scheduled tasks, saved skills, uploaded plugins, and some app preferences
* The commands, arguments, and environment variable names of local MCP servers
* The paths of the other folders that projects use, and of the folders and files that scheduled tasks use
* [Designs and slide decks](/docs/third-party/claude-desktop/design-and-slides), without the comments on them, even while `artifactsEnabled`, `artifactsDesignEnabled`, or `artifactsSlidesEnabled` is off. For each design or deck, the file holds the files of up to five saves and the design's or deck's uploads, which can include content that the user has since removed. The file also holds the contents of the design's or deck's own database, where a script in the design or deck can store data.

If you set `allowedOrganizationUuids`, the file contains only sessions, their files, and project names and instructions.

Versions before Claude Desktop 4.23118.0 export only sessions, their output files, and project names. If `enabled` or `exportEnabled` is already on, that setting applies to the other data in this list as soon as a user's app [updates](/docs/third-party/claude-desktop/updates) to 4.23118.0 or later. The setting applies to designs and slide decks as soon as the app updates to 18.19841.0 or later. With `enabled`, users can import that data. With `exportEnabled` too, users can export it. To stop either one, turn off that setting.
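
For a security review, the version rules can be summarized as in this sketch, which lists what an export can contain. The function name and the short labels are hypothetical. The sketch assumes that, on a version before 4.23118.0, the shorter list for that version applies whether or not `allowedOrganizationUuids` is set.

```python
def export_contents(version, allowed_orgs_set=False):
    """List the kinds of data in an export, with hypothetical short labels."""
    v = tuple(int(part) for part in version.split("."))
    # Assumption: the limit for earlier versions is checked first.
    if v < (4, 23118, 0):
        return ["sessions", "output files", "project names"]
    if allowed_orgs_set:
        return ["sessions", "session files", "project names and instructions"]
    contents = [
        "sessions", "session files", "projects and project files", "memory",
        "scheduled tasks", "saved skills", "uploaded plugins", "some app preferences",
        "local MCP server definitions", "folder and file paths",
    ]
    if v >= (18, 19841, 0):
        contents.append("designs and slide decks")
    if v >= (20, 24353, 0):
        contents.append("project folders inside an allowed folder")
    return contents


print("designs and slide decks" in export_contents("6.28899.2"))   # False
print("designs and slide decks" in export_contents("18.19841.0"))  # True
```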

### What an import adds to a device

With `enabled`, users can import an export file from another device, a claude.ai data export, and earlier sessions on the device. Claude Desktop can't verify who made an export file, so it asks the user to confirm that the file is their own. If the user doesn't confirm, only the sessions are imported, with the projects and attached files that they use.

In Claude Desktop 20.10192.0 or later, a claude.ai data export can also bring the memory that Claude has of the user on claude.ai. The import wizard has a checkbox for that memory, which starts out selected if the user signed in to claude.ai to get the export. Claude uses the imported memory right away, including when scheduled tasks run. To keep that memory out, [turn off memory for everyone](#turn-off-memory-for-everyone).

For an export file from another device, after the user confirms:

* **Memory**: Claude uses it right away, including when scheduled tasks run. Paused memory is in the file but isn't imported.
* **App preferences**: those that the user hasn't set on the new device apply right away.
* **Project instructions**: Claude uses them after the user accepts them.
* **Project files**: the import copies them into a new folder for each project.
* **Designs and slide decks**: they're imported only if [`artifactsEnabled`](/docs/third-party/claude-desktop/design-and-slides#turn-on-design-and-slides) is `true`, and users find them under **Artifacts**. To keep designs out of an import, set `artifactsDesignEnabled` to `false`, and to keep decks out, set `artifactsSlidesEnabled` to `false`. Leaving out either key doesn't keep designs or decks out. While tasks are turned off, designs and decks are imported only if Chat is on or users can run Code sessions on the device.
* **The Design and Slides switches in the [Enterprise Admin Console](/docs/third-party/claude-desktop/design-and-slides#in-the-enterprise-admin-console)**: a **Design** or **Slides** switch whose row shows **Default** sets no key, so that switch doesn't keep designs or decks out of an import. To set that switch's key to `false`, turn the switch on, turn it off again, and then click **Save changes**.
* **Folders**: the import doesn't connect any to a project or a task. It imports a Code session or a Code scheduled task only if the new device trusts its folder. The new device normally doesn't trust the private folder of a Code session that the user started without choosing a folder, so the import leaves that session out.
* **Uploaded plugins, saved skills, and scheduled tasks**: they stay off until the user turns them on. Setting [`userPluginUploadsEnabled`](/docs/third-party/claude-desktop/configuration#userpluginuploadsenabled), [`skillCreationEnabled`](/docs/third-party/claude-desktop/configuration#skillcreationenabled), or [`scheduledTasksEnabled`](/docs/third-party/claude-desktop/configuration#scheduledtasksenabled) to `false` keeps that kind of data out of the import.
* **Local MCP servers**: for each import, a second dialog lists up to five servers with their full commands and environment variables. Claude Desktop tries right away to start the servers that the user adds.
  * Blocks that the user set on tools on the old device don't apply, because tool permissions aren't imported.
  * The app writes no values of these servers' environment variables into an export. Until the user enters the values, a server might not work, or might run without a limit that the user set in a variable.
  * Setting [`isLocalDevMcpEnabled`](/docs/third-party/claude-desktop/configuration#islocaldevmcpenabled) to `false` keeps local MCP servers out of the export and the import.
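
The keys for designs and slide decks don't all work the same way: `artifactsEnabled` must be `true`, while `artifactsDesignEnabled` and `artifactsSlidesEnabled` keep data out only when they're `false`. The following is a minimal sketch of that difference after the user confirms. The function name and labels are hypothetical. The sketch uses a flat configuration, and it leaves out the case where tasks are turned off.

```python
def gated_data_in_import(config):
    """Return the kinds of data that these keys let into a confirmed import."""
    blocking_keys = {}  # Hypothetical labels, mapped to the key that can block each one
    if config.get("artifactsEnabled") is True:
        blocking_keys["designs"] = "artifactsDesignEnabled"
        blocking_keys["decks"] = "artifactsSlidesEnabled"
    # Only an explicit False blocks designs or decks. A missing key doesn't.
    return {kind for kind, key in blocking_keys.items() if config.get(key) is not False}


allowed = gated_data_in_import({"artifactsEnabled": True, "artifactsSlidesEnabled": False})
print("designs" in allowed, "decks" in allowed)  # True False
```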

## Removing data

> [!WARNING]
>
> Except for SSH remote sessions and any export or copy that was made, conversation history exists only on this device, so deleting it is unrecoverable.
>
> On a device that also runs standard Claude Desktop, `~/Claude/` and `~/.claude/` hold that mode's files too, so deleting them deletes those as well. See [Data shared with standard Claude Desktop](#data-shared-with-standard-claude-desktop).

To fully reset a device's Claude Desktop on 3P state:

1. On macOS, end the sign-ins to plugin servers that the user made outside **Code**, because they stay in the login keychain after you delete the application-data directory. Have the user [disconnect each server](/docs/third-party/claude-desktop/plugin-mcp-servers#sign-in-to-a-plugin-server) before you delete the directory, or revoke the sign-ins at the server's authorization server.
2. Set `disableDeepLinkRegistration` to `true` and have each user quit and reopen Claude Desktop. Otherwise, Claude Desktop's [entries in the operating system](#entries-in-the-operating-system) can stay on the device after you delete its folders or uninstall the app.
3. Delete the [application-data directory](#where-data-lives) and the `~/Claude/` user-files folder. On Windows, also delete these folders if they exist: `%APPDATA%\Claude-3p\`, and any folder in `%LOCALAPPDATA%` named `Claude-3p.` followed by a date, in which Claude Setup kept the user's earlier data.
4. On macOS, also delete `~/Library/Caches/claude-hostloop-plugins/`, which holds copies of plugins, and the logs in `~/Library/Logs/Claude-3p/`.
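
Because deletion can't be undone, it can help to list the folders from steps 3 and 4 before you delete them. This sketch only lists folders and deletes nothing. The function names are hypothetical, and you pass the application-data directory yourself. On Windows, the sketch matches any name that starts with `Claude-3p.`, so check that each match ends in a date.

```python
import os
import platform
from pathlib import Path


def reset_candidates(system, home, app_data_dir, env):
    """Return the existing folders that steps 3 and 4 name. Deletes nothing."""
    paths = [app_data_dir, home / "Claude"]
    if system == "Windows":
        paths.append(Path(env["APPDATA"]) / "Claude-3p")
        # Assumption: a broad match, because the date format isn't checked here.
        paths.extend(sorted(Path(env["LOCALAPPDATA"]).glob("Claude-3p.*")))
    elif system == "Darwin":  # The name that platform.system() returns on macOS
        paths.append(home / "Library" / "Caches" / "claude-hostloop-plugins")
        paths.append(home / "Library" / "Logs" / "Claude-3p")
    return [path for path in paths if path.is_dir()]


def print_reset_candidates(app_data_dir):
    """Print the folders for the current user on this device."""
    for path in reset_candidates(platform.system(), Path.home(), Path(app_data_dir), os.environ):
        print(path)
```

Call `print_reset_candidates` with the path of the application-data directory, as the user whose data you want to reset.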

Other data stays unless you remove it separately, including:

* **Code session transcripts**: in `~/.claude/projects/`, which Claude Code in the terminal and standard Claude Desktop also use, so deleting the folder deletes their transcripts too.
* **Feedback reports from Code sessions**: in Claude Desktop 20.3155.0 or later, a user can save a report on a Code session with **Send feedback** or `/feedback`. Claude Code writes the user's words and the session's transcript, with known API keys and tokens removed, to a zip file in `~/.claude/feedback-bundles/`, and doesn't send the report to Anthropic. For a session over SSH, the file is on the remote host. [Claude Code's own cleanup](https://code.claude.com/docs/en/claude-directory#cleaned-up-automatically) can delete older reports. To turn off these reports, set [`disableNonessentialTelemetry`](/docs/third-party/claude-desktop/configuration#disablenonessentialtelemetry) to `true`.
* **[SSH remote sessions](/docs/third-party/claude-desktop/ssh-hosts#files-on-the-host)**: transcripts are in `~/.claude/projects/` and attached files in `~/.claude/uploads/` in the SSH user's home directory on the remote host. Claude Desktop also copies those transcripts to the device, into folders in `~/.claude/projects/` whose names start with `ssh-`, so delete them in both places. Deleting an SSH remote session in the app doesn't delete its transcript on the remote host.
* **Sign-ins to plugin servers made in Code, and [secret plugin settings](#credentials) entered there**: in [Claude Code's own credential store](https://code.claude.com/docs/en/authentication#credential-management), which Claude Code in the terminal also uses.
* **Project files inside an allowed folder**: in Claude Desktop 20.24353.0 or later, the files that users add to a project can be in a `Claude/Projects` folder that the app [created inside an allowed folder](/docs/third-party/claude-desktop/local-access#workspace-folder-allowlist).
* **Memory dumps that Windows made**: see [Windows Error Reporting](#windows-error-reporting).
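
To find the device's copies of SSH transcripts without touching other transcripts, you could list the folders whose names start with `ssh-`, as in this sketch. The function name is hypothetical. The sketch only lists folders on the device, so the transcripts on the remote host need a separate check.

```python
from pathlib import Path


def ssh_transcript_copies(home: Path):
    """List the folders in ~/.claude/projects/ whose names start with ssh-."""
    projects = home / ".claude" / "projects"
    if not projects.is_dir():
        return []
    return sorted(path for path in projects.glob("ssh-*") if path.is_dir())


for folder in ssh_transcript_copies(Path.home()):
    print(folder)  # Review each folder before you delete it
```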

To return to standard Claude Desktop without removing data, click **Or sign in with Claude.ai** on the sign-in screen. If your organization uses the Enterprise Admin Console, click **Return to Claude.ai sign-in** instead. To also remove the locally authored 3P configuration, delete the `configLibrary/` directory.