# Design and Slides in Claude Desktop on 3P
Source: https://claude.com/docs/third-party/claude-desktop/design-and-slides

Turn on Design and Slides in Claude Desktop on 3P so that users can make designs and slide decks with Claude, and give Claude your brand with a design system.

Design and Slides let users of [Claude Desktop on third-party (3P)](/docs/third-party/claude-desktop/overview) ask Claude for a slide deck or a design, such as a wireframe, and edit the result directly in the artifact. With design systems, you can provide brand and style templates that Claude follows when it creates designs and slides. Design and Slides require Claude Desktop 4.16336.0 or later, and they're off by default.

## Turn on Design and Slides

### In the Enterprise Admin Console

In the [Enterprise Admin Console](/docs/third-party/claude-desktop/admin-console):

1. Go to **Organization settings > Desktop 3P > Capabilities**.
2. Turn on the **Artifacts** switch. The **Design** and **Slides** switches appear under it.
3. Turn on the **Design** switch, the **Slides** switch, or both.
4. Click **Save changes**.

A [group's permission policy](/docs/third-party/claude-desktop/admin-console#per-group-permission-policies) has the same switches, and its settings override the organization's settings for that group.

### In MDM or a bootstrap server

Set these keys in your [MDM configuration](/docs/third-party/claude-desktop/configuration-format) or [bootstrap response](/docs/third-party/claude-desktop/bootstrap#response-schema). To turn on only one of Design and Slides, leave out the other's key.

```json theme={null}
{
  "artifactsEnabled": true,
  "artifactsDesignEnabled": true,
  "artifactsSlidesEnabled": true
}
```

`artifactsDesignEnabled` and `artifactsSlidesEnabled` work only while `artifactsEnabled` is `true`. `artifactsEnabled` controls only Design and Slides artifacts, not [live artifacts](#settings-for-live-artifacts). In Claude Desktop 20.3155.0 or later, the three keys also decide whether users have Design and Slides in [Code](/docs/third-party/claude-desktop/code) sessions.
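
The following minimal sketch shows how the three keys combine, using a configuration that turns on only Slides. The `enabled_features` helper is hypothetical and isn't part of Claude Desktop. It assumes that a missing key counts as off, because Design and Slides are off by default.

```python
import json


# Hypothetical helper for checking a configuration before you deploy it.
def enabled_features(config: dict) -> list:
    """Return the features that the configuration turns on."""
    # Without artifactsEnabled, the other two keys have no effect.
    if config.get("artifactsEnabled") is not True:
        return []
    keys = {"Design": "artifactsDesignEnabled", "Slides": "artifactsSlidesEnabled"}
    # Assumption: a missing key counts as off.
    return [name for name, key in keys.items() if config.get(key) is True]


# Slides only: leave out the Design key.
slides_only = {"artifactsEnabled": True, "artifactsSlidesEnabled": True}
print(json.dumps(slides_only, indent=2))
print(enabled_features(slides_only))  # ['Slides']
```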

### Settings for live artifacts

Live artifacts are interactive pages that Claude saves on the device. In Claude Desktop 20.10192.0 or later, Claude can also make and change live artifacts in [Code](/docs/third-party/claude-desktop/code) sessions that run on the user's computer, including live artifacts that a chat or task made. In **Manual** mode, Claude asks before it makes a live artifact in a Code session, and before it first changes one that it hasn't saved in that session.

These keys control live artifacts, in Code sessions too, whatever the value of `artifactsEnabled`:

* **Turn off live artifacts**: set [`liveArtifactsEnabled`](/docs/third-party/claude-desktop/configuration#liveartifactsenabled) to `false`.
* **Stop live artifacts from asking Claude**: set [`artifactsClaudeEnabled`](/docs/third-party/claude-desktop/configuration#artifactsclaudeenabled) to `false`. Requires Claude Desktop 19.9903.0 or later.
* **Stop live artifacts from calling users' connectors**: set [`artifactsConnectorsEnabled`](/docs/third-party/claude-desktop/configuration#artifactsconnectorsenabled) to `false`. Requires Claude Desktop 19.9903.0 or later. In Claude Desktop 20.10192.0 or later, this setting also stops users from [sending designs to other apps](#send-a-design-to-another-app).
* **Let live artifacts use the camera and the microphone**: set [`artifactsDeviceAccessEnabled`](/docs/third-party/claude-desktop/configuration#artifactsdeviceaccessenabled) to `true`. The key is off until you set it, and requires Claude Desktop 20.3155.0 or later, so [update your devices first](/docs/third-party/claude-desktop/mdm#keys-that-an-earlier-version-does-not-recognize). Claude Desktop asks the user before a live artifact first uses the camera or the microphone, and the user can change the answer under **Permissions** in the live artifact's **⋯** menu. On Windows, the camera starts working the next time Claude Desktop starts after it receives the key. The camera doesn't work on Windows if **Keep only your organization ID and restrictions on disk** is on in the [Enterprise Admin Console](/docs/third-party/claude-desktop/admin-console-data#configuration-kept-on-devices). While the key is on, Windows can also ask the user to let Claude use the camera even when the user only chooses a microphone in Claude Desktop, for example to dictate a message. A live artifact can save what it captures or send it to Claude.
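
Because some of these keys need a minimum version, it can help to compare a configuration with the oldest version on your devices before you deploy it. This is a sketch, and both helpers are hypothetical. It assumes that versions compare part by part as numbers, so 20.10192.0 is later than 20.3155.0.

```python
import json

# Minimum versions for the live artifact keys that list one.
MIN_VERSION = {
    "artifactsClaudeEnabled": "19.9903.0",
    "artifactsConnectorsEnabled": "19.9903.0",
    "artifactsDeviceAccessEnabled": "20.3155.0",
}


# Hypothetical helper. Assumption: each part of a version compares as a number.
def parse_version(version: str) -> tuple:
    return tuple(int(part) for part in version.split("."))


# Hypothetical helper: list the keys that need a later version than `oldest`.
def keys_needing_update(config: dict, oldest: str) -> list:
    return sorted(
        key
        for key in config
        if key in MIN_VERSION
        and parse_version(oldest) < parse_version(MIN_VERSION[key])
    )


# Example policy: block Claude and connectors, allow the camera and microphone.
policy = {
    "artifactsClaudeEnabled": False,
    "artifactsConnectorsEnabled": False,
    "artifactsDeviceAccessEnabled": True,
}
print(json.dumps(policy, indent=2))
print(keys_needing_update(policy, "19.56994.0"))  # ['artifactsDeviceAccessEnabled']
```

Comparing the versions as plain text would give the wrong order, because `"20.10192.0"` sorts before `"20.3155.0"` as a string.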

In Claude Desktop 20.3155.0 or later, users can click **Comment** on a live artifact that is open beside its chat or task, and the comment goes into the message box for Claude. In Claude Desktop 20.10192.0 or later, users can also comment on the live artifact's own page. Claude Desktop then opens the chat or task that the comment goes to. If that task is archived or deleted, the comment starts a new task.

In Claude Desktop 20.3155.0 or later, users can also export a live artifact from **Export** in its **⋯** menu, as PDF, HTML, or Markdown.

## Use Design and Slides

Design and Slides work in [Unified Claude](/docs/third-party/claude-desktop/unified-claude), which is on by default. In Claude Desktop 20.3155.0 or later, they also work in [Code](/docs/third-party/claude-desktop/code) sessions that run on the user's computer.

All of a user's designs and decks are listed under **Artifacts** in the sidebar:

* **To export one**: users open it and click **Export**.
* **To copy one**: users open it, click its name, and click **Duplicate**.
* **To delete one**: users right-click it in the list and click **Delete**.

You don't need to allow any hosts for Design and Slides, with two exceptions: your plugin marketplace, if you provide design systems, and the video sites, if users play [videos on slides](#videos-on-slides). Design and Slides work with [`disableNonessentialServices`](/docs/third-party/claude-desktop/configuration#disablenonessentialservices) on, without videos.

On the home screen, users can start a design or a deck by typing `/design` or `/slides` in the message box, followed by what they want to make. In Claude Desktop 20.3155.0 or later, the same commands work in a Code session that runs on the user's computer, and the design or deck opens beside the session. Claude's design and deck tools aren't available in Code sessions that run over [SSH](/docs/third-party/claude-desktop/ssh-remote-sessions) or in WSL, or that start through a [launcher](/docs/third-party/claude-desktop/code-launcher). Before Claude Desktop 20.3155.0, the tools aren't available in any Code session.

In Claude Desktop 19.56994.0 or later, Claude can also create and change designs and decks in runs of [scheduled tasks](/docs/third-party/claude-desktop/scheduled-tasks). In those versions, **Manual** mode has these approvals:

* **In a task**: Claude asks before it creates a design or a deck, and before the task first saves each one. In Claude Desktop 20.24353.0 or later, Claude also asks each later time that it saves files to one, until the user chooses **Allow for this task**. After the first save, Claude can make small changes without asking.
* **In a chat, or in a scheduled run in the Claude tab**: Claude can create and save designs and decks without asking.
* **In a Code session**: in Claude Desktop 20.3155.0 or later, Claude asks before it creates a design or a deck and before it saves files to one. After Claude has saved a design or a deck in the session, Claude can make small changes to it without asking. The user can choose **Always allow** on these approvals, and **Always allow** for saves then also covers files from the session's folders. Scheduled runs in Code have the same approvals.
* **In all of these sessions**: Claude still asks before some changes, such as uploading an image or a font. Outside Code, Claude also asks before it adds a file directly from one of the user's folders, unless the user's **Allow for this task** choice covers that file.
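
The approvals for saving files can be summarized as a small decision function. This sketch is one reading of the list above, not Claude Desktop's code, and the function, parameter names, and session labels are hypothetical. It leaves out small changes, uploads, and files from the user's folders, and it assumes that a task doesn't ask about later saves before 20.24353.0.

```python
# Hypothetical model of Manual mode. Session labels are made up for this sketch.
def asks_before_saving_files(
    session: str, version: tuple, first_save: bool, allowed: bool = False
) -> bool:
    """`allowed` means the user chose Allow for this task or Always allow."""
    if session in ("chat", "scheduled_run_in_claude_tab"):
        return False
    if session == "task":
        if allowed:
            return False
        # Assumption: before 20.24353.0, only the first save asks.
        return first_save or version >= (20, 24353, 0)
    if session in ("code", "scheduled_run_in_code"):
        return not allowed
    raise ValueError(f"unknown session: {session}")


print(asks_before_saving_files("task", (20, 24353, 0), first_save=False))  # True
print(asks_before_saving_files("chat", (20, 24353, 0), first_save=True))  # False
```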

In Claude Desktop 20.3155.0 or later, when Claude asks to create a design or a deck, save one, or upload a file to one in a task, the user can choose **Allow for this task**. Claude then doesn't ask again in that task for the same kind of change to any of the user's designs and decks, within these limits:

* **Files from the user's folders**: in Claude Desktop 20.10192.0 or later, the choice for saves also covers files in folders that the user connected to the task, if Claude can read the file in that task without asking. In Claude Desktop 20.12914.0 or later, the choice for uploads also covers files in these folders, and both choices cover files that the user attached to the task. Earlier versions ask before each upload of a file from outside the task's outputs folder. With either choice, Claude still asks in three cases: about a file in a connected folder whose name looks like a file of passwords or keys, about attached files with certain names of that kind, such as `.env`, and whenever a [hook](/docs/third-party/claude-desktop/hooks) could run when Claude reads a file. Before Claude Desktop 20.10192.0, Claude asks about every change that uses a file from outside the task's outputs folder.
* **How long the choice lasts**: in Claude Desktop 20.10192.0 or later, the choice for creating and saving stays with the task after the app restarts, and after the same user signs out and signs in again. The choice ends when the task is deleted or when another person writes in the task. Where the sign-in doesn't name the user, as with an API key, the choice also ends when the user signs out. The choice for uploads ends at the latest when the app quits. Before Claude Desktop 20.10192.0, every choice ends at the latest when the app quits.
* **How you remove the choice**: set [`mcpPersistentAlwaysAllowEnabled`](/docs/third-party/claude-desktop/configuration#mcppersistentalwaysallowenabled) to `false`. Claude Desktop then also offers **Allow for this session** instead of **Always allow** in Code.
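
The rules for how long **Allow for this task** lasts can be sketched as follows. The function and its labels for kinds and events are hypothetical. Where this page doesn't describe a case, the sketch raises an error instead of guessing.

```python
# Hypothetical model. The kind and event labels are made up for this sketch.
def choice_survives(
    kind: str, event: str, version: tuple, sign_in_names_user: bool = True
) -> bool:
    """Return True if the Allow for this task choice remains after the event."""
    # Only the choices for creating and saving persist, from 20.10192.0.
    persistent = kind in ("create", "save") and version >= (20, 10192, 0)
    if event == "app_restart":
        return persistent
    if not persistent:
        raise ValueError("this page doesn't describe this case")
    if event == "same_user_signs_out_and_in":
        # A sign-in that doesn't name the user, such as an API key, ends it.
        return sign_in_names_user
    if event in ("task_deleted", "other_person_writes"):
        return False
    raise ValueError(f"unknown event: {event}")


print(choice_survives("save", "app_restart", (20, 10192, 0)))  # True
print(choice_survives("upload", "app_restart", (20, 10192, 0)))  # False
```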

These restrictions and behaviors apply to Design and Slides in Claude Desktop on 3P:

* **Sharing with other users**: not available.
* **Comments**: users can comment on designs and decks. They can also send a comment to Claude, with **Send to Claude** or `@claude`. The comment goes to the chat or task that the design or deck was last open beside, or else to the one that made it. If neither is available, a comment sent from the design's or deck's own page starts a new task, unless the Claude tab is off. In Claude Desktop 20.3155.0 or later, a comment sent while the design or deck is open beside a Code session goes to that Code session.
* **Comments that Claude sees**: in Claude Desktop 19.56994.0 or later, when Claude reads the comments on a design or a deck, Claude also sees the comments that the user didn't send to Claude. Before that release, Claude sees only the comment threads sent to Claude. Claude can mark the threads that it sees as resolved without asking the user. Claude can also reply to them without asking in a chat, a task, or a scheduled run in the Claude tab, but asks before it replies in a Code session.
* **Export**: designs export to HTML, PDF, and PNG, and **Entire project (.zip)** exports a design's pages, files, and uploads. Decks export to PowerPoint, PDF, and HTML. In Claude Desktop 6.28899.2 or later, users can also export a slide as PNG. Users can't export a design to PowerPoint, or send designs and decks to Google Slides. In Claude Desktop 20.10192.0 or later, users can [send a design to some other apps](#send-a-design-to-another-app). Where users have Code sessions on the computer, they can also open a design's menu and click **Hand off to Claude Code** to open the **Code** tab with a prompt that asks Claude to build the design. Neither sending to another app nor **Hand off to Claude Code** is available for decks.
* **Connectors**: designs and decks can't use connectors.
* **Web content**: designs and decks don't load images, fonts, or scripts from the web in Claude Desktop. Their exported HTML files can, when someone opens them in a browser. In Claude Desktop 20.3155.0 or later, decks can play [videos](#videos-on-slides) from some sites. In Claude Desktop 18.57950.0 or later, links in designs and decks open in the user's web browser. In Claude Desktop 20.10192.0 or later, a link to another of the user's designs or decks opens in Claude Desktop instead.
* **Migration**: the [migration to Claude Enterprise](/docs/third-party/claude-desktop/move-to-claude-enterprise) leaves out designs, decks, and the design systems that users added on the computer. Before you move to Claude Enterprise, have users export to files the designs and decks that they need. The originals stay on the computer. In Claude Desktop 7.37095.0 or later, the [automatic import of earlier third-party sessions](/docs/third-party/claude-desktop/import#automatic-import-of-earlier-third-party-sessions) includes designs and decks. In Claude Desktop 18.19841.0 or later, a [Claude Desktop export](/docs/third-party/claude-desktop/move-to-new-device#what-a-claude-desktop-export-moves) also includes designs and decks. The automatic import and the export leave out the design systems that users added on the computer. To use those design systems on a new device, users [add the design systems again](#add-a-design-system-on-one-computer) on the new device.
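
The **Comments** item above describes an order of fallbacks for where a comment sent to Claude goes. This minimal sketch assumes Claude Desktop 20.3155.0 or later. The function, its parameters, and the example names are hypothetical, and `None` stands for a conversation that isn't available.

```python
from typing import Optional


# Hypothetical model of where a comment sent to Claude goes.
def comment_target(
    open_code_session: Optional[str],
    last_open_beside: Optional[str],
    made_by: Optional[str],
    from_own_page: bool,
    claude_tab_on: bool,
) -> Optional[str]:
    # Take the first available: open Code session, last neighbor, creator.
    for candidate in (open_code_session, last_open_beside, made_by):
        if candidate is not None:
            return candidate
    if from_own_page and claude_tab_on:
        return "new task"
    # The Comments item doesn't cover the other cases.
    return None


print(comment_target(None, None, "task A", True, True))  # task A
print(comment_target(None, None, None, True, True))  # new task
```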

### Videos on slides

In Claude Desktop 20.3155.0 or later, decks can play videos from YouTube, Vimeo, Loom, and Google Drive. Users paste the video's link onto a slide. The video's player loads directly from the video's site, so the device must be able to reach the [hosts of that site](/docs/third-party/claude-desktop/firewall#hosts-for-optional-features).

Videos are on by default. In these cases, a slide links to the video instead of playing it:

* **You turn videos off**: set [`artifactsEmbeddedVideosEnabled`](/docs/third-party/claude-desktop/configuration#artifactsembeddedvideosenabled) to `false`. Update your devices to Claude Desktop 20.3155.0 or later first, because an [earlier version doesn't recognize the key](/docs/third-party/claude-desktop/mdm#keys-that-an-earlier-version-does-not-recognize).
* **You turn off non-essential services**: [`disableNonessentialServices`](/docs/third-party/claude-desktop/configuration#disablenonessentialservices) is `true`.
* **Your organization is [HIPAA-ready](https://support.claude.com/en/articles/13296973-hipaa-ready-enterprise-plans)**: this applies to organizations on the [Enterprise Admin Console](/docs/third-party/claude-desktop/admin-console).
* **You use [Claude for Government](/docs/government/deploy-desktop/configure)**: videos are off by default.
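
The four cases above can be checked in one place. This is a sketch with a hypothetical helper, for Claude Desktop 20.3155.0 or later. It assumes that in Claude for Government, where videos are off by default, setting `artifactsEmbeddedVideosEnabled` to `true` turns them on.

```python
import json


# Hypothetical helper: True if a slide plays a video, False if it links to it.
def slide_plays_video(
    config: dict, hipaa_ready: bool = False, government: bool = False
) -> bool:
    if hipaa_ready or config.get("disableNonessentialServices") is True:
        return False
    # Assumption: the key overrides the default, which is off for Government.
    return config.get("artifactsEmbeddedVideosEnabled", not government)


videos_off = {"artifactsEmbeddedVideosEnabled": False}
print(json.dumps(videos_off, indent=2))
print(slide_plays_video(videos_off))  # False
print(slide_plays_video({}))  # True
```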

### Send a design to another app

In Claude Desktop 20.10192.0 or later, users can send a design to an app such as Canva, Gamma, or Miro. When a user opens a design and clicks **Export**, **Send to** lists the supported apps whose [connector](/docs/third-party/claude-desktop/extensions#provide-connectors-and-plugins) is set up for the user and that the user hasn't turned off.

After the user selects an app and confirms, Claude Desktop gives Claude the design as a file, in the chat or task beside the design or in a new task. Claude reads the file and makes a copy in the other app with the connector's tools. The content of the design therefore goes to your inference provider and, through the connector, to the other app. Your [tool permissions](/docs/third-party/claude-desktop/configuration#tool-permissions-for-managed-mcp-servers) for the connector apply to each call.

In these cases, users can't send a design to another app:

* **You turn off connectors for artifacts**: set [`artifactsConnectorsEnabled`](/docs/third-party/claude-desktop/configuration#artifactsconnectorsenabled) to `false`.
* **Your organization is [HIPAA-ready](https://support.claude.com/en/articles/13296973-hipaa-ready-enterprise-plans)**: this applies to organizations on the [Enterprise Admin Console](/docs/third-party/claude-desktop/admin-console).
* **The design is open beside a chat without [advanced file analysis](/docs/third-party/claude-desktop/chat#advanced-file-analysis)**: users can instead open the design from **Artifacts** in the sidebar and send it from there.
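
To work out why an app is missing from **Send to**, the conditions in this section can be sketched as a filter. The function and its parameters are hypothetical, the list of apps holds only the examples named above, and the sketch assumes that connectors for artifacts are on while `artifactsConnectorsEnabled` is unset.

```python
# Only the example apps from this page, not the full list of supported apps.
EXAMPLE_APPS = ["Canva", "Gamma", "Miro"]


# Hypothetical helper: the apps that a user can send a design to.
def send_to_apps(
    config: dict,
    connected: set,
    turned_off: set,
    hipaa_ready: bool = False,
    beside_chat_without_analysis: bool = False,
) -> list:
    # Assumption: an unset key leaves connectors on.
    if config.get("artifactsConnectorsEnabled") is False:
        return []
    if hipaa_ready or beside_chat_without_analysis:
        return []
    # Keep apps whose connector is set up and that the user hasn't turned off.
    return [a for a in EXAMPLE_APPS if a in connected and a not in turned_off]


print(send_to_apps({}, {"Canva", "Miro"}, {"Miro"}))  # ['Canva']
```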

## Design systems

A design system gives Claude your brand: your colors, type, logos, and rules, in a folder of plain files. Claude uses it when it creates designs and slide decks. Design systems require Claude Desktop 5.11492.0 or later. **Artifacts** must be on, along with **Design**, **Slides**, or both. Before Claude Desktop 6.6395.0, **Design** must be on, and **Slides** alone isn't enough.

| | On one computer | For your organization |
| - | - | - |
| **Who sets it up** | Any user, in Settings | An admin, as a plugin |
| **Who can use it** | The user who added it | All users your settings reach |
| **How you update it** | Choose the folder again, or [ask Claude](#ask-claude-to-change-a-design-system) | Publish a new version and change the commit in your settings |

Users can have both kinds and choose which one Claude uses.

### Create a design system

Write the files yourself, or have Claude draft them with a skill:

1. Put your brand's logos, fonts, guidelines, and any decks or code that show the brand well in one folder.
2. Start a conversation from the home screen, add that folder with **Project or folder**, type `/`, choose **draft-design-system**, and describe what you want. For example: "Draft a design system for Acme from the files in this folder."
3. Claude writes the design system as a new folder, and tells you what it assumed and what's missing.
4. In Claude Desktop 20.10192.0 or later, Claude can also give you the design system as one file. Click **Save plugin** on the file's card to add the design system under **Settings > Design systems** on your computer. If the card has no **Save plugin** button, [add the folder](#add-a-design-system-on-one-computer) instead.

In Claude Desktop 20.10192.0 or later, you can also start in **Settings > Design systems**: click **New design system** and select **Using Claude**. This option and **Save plugin** aren't available where an administrator sets [`userPluginUploadsEnabled`](/docs/third-party/claude-desktop/configuration#userpluginuploadsenabled) to `false`.

A design system has these files. To change them later, edit them yourself or ask Claude.

| File or folder | What it holds |
| - | - |
| `README.md` | Your brand in words: voice, look, and the rules that always apply. Claude reads all of it every time, so keep it short. Claude finds your other files through it, so name each one by its path. You can also use this file to list skills that you want Claude to follow, but Claude may not always use them, so write the rules that matter most here. |
| `tokens.json` | Your exact colors, text styles, spacing, and corner radius. Give each a name and a note on when to use it. |
| `tokens.css` | The same values as a stylesheet, which also loads your fonts in designs. If you edit `tokens.json`, make the same change here. |
| `fonts/` | Font files: `.woff2`, `.woff`, `.ttf`, or `.otf`. Include only fonts whose license lets you share them. |
| `assets/` | Logos, icons, and pictures, with one folder for each group. Leave out design source files such as `.ai`, `.psd`, and `.tiff`. |
| `components/` | Optional: interface parts, such as buttons, as code. |
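
The rules in the table can be checked before you share a folder. This is a minimal sketch, and `layout_problems` and the example paths are hypothetical. It checks for the three top-level files that you write for a design system. Plugins must always include `tokens.css`, but in Claude Desktop 6.6395.0 or later you can leave it out when you add a folder in Settings. The helper counts a file as named if its path appears anywhere in `README.md`.

```python
from pathlib import PurePosixPath

# Plugins must always include tokens.css.
REQUIRED = ("README.md", "tokens.json", "tokens.css")
FONT_TYPES = {".woff2", ".woff", ".ttf", ".otf"}
SOURCE_TYPES = {".ai", ".psd", ".tiff"}


# Hypothetical helper. `paths` are relative to the design system folder.
def layout_problems(paths: list, readme: str) -> list:
    problems = [f"missing {name}" for name in REQUIRED if name not in paths]
    for path in paths:
        parsed = PurePosixPath(path)
        top, suffix = parsed.parts[0], parsed.suffix.lower()
        if top == "fonts" and suffix not in FONT_TYPES:
            problems.append(f"{path}: not a listed font type")
        if top == "assets" and suffix in SOURCE_TYPES:
            problems.append(f"{path}: design source file")
        # Claude finds other files through README.md, so each needs its path there.
        if path != "README.md" and path not in readme:
            problems.append(f"{path}: not named in README.md")
    return problems


# Hypothetical folder with one design source file that the README doesn't name.
paths = ["README.md", "tokens.json", "tokens.css", "assets/logos/logo.psd"]
for problem in layout_problems(paths, "See tokens.json and tokens.css."):
    print(problem)
```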

To create a design system yourself instead of with the skill, write a `README.md`, a `tokens.json`, and a `tokens.css`. Below is an example `tokens.json`. Keep its structure, use each name only once, and write colors as hex, `rgb()`, `hsl()`, or `oklch()`.

> [accordion] Example tokens.json
>
> ```json tokens.json theme={null}
> {
>   "version": 1,
>   "color": {
>     "themes": [{ "id": "light", "name": "Light" }],
>     "tokens": [
>       { "name": "surface", "value": "#ffffff", "usage": "Page background." },
>       { "name": "ink", "value": "#1f2933", "usage": "Text on surface." },
>       { "name": "brand", "value": "#0b5fff", "usage": "Main buttons." },
>       { "name": "on-brand", "value": "#ffffff", "usage": "Text on brand." }
>     ]
>   },
>   "type": {
>     "fonts": [
>       { "family": "Acme Sans", "file": "fonts/AcmeSans-Regular.woff2", "weight": "400" },
>       { "family": "Acme Sans", "file": "fonts/AcmeSans-Bold.woff2", "weight": "700" }
>     ],
>     "families": { "sans": "\"Acme Sans\", Arial, sans-serif" },
>     "groups": [
>       {
>         "name": "Text",
>         "family": "sans",
>         "styles": [
>           { "name": "heading", "fontSize": "32px", "lineHeight": "40px", "fontWeight": 700, "usage": "Page and slide titles." },
>           { "name": "body", "fontSize": "16px", "lineHeight": "24px", "fontWeight": 400, "usage": "All other text." }
>         ]
>       }
>     ]
>   },
>   "spacing": {
>     "tokens": [
>       { "name": "space-1", "value": "8px", "usage": "Small gaps." },
>       { "name": "space-2", "value": "24px", "usage": "Large gaps." }
>     ]
>   },
>   "radius": {
>     "tokens": [{ "name": "radius-md", "value": "8px", "usage": "Cards." }]
>   }
> }
> ```

Below is an example `tokens.css` with the same values.

> [accordion] Example tokens.css
>
> ```css tokens.css theme={null}
> /* Acme Design System */
> :root {
>   --surface: #ffffff;
>   --ink: #1f2933;
>   --brand: #0b5fff;
>   --on-brand: #ffffff;
>   --space-1: 8px;
>   --space-2: 24px;
>   --radius-md: 8px;
>   --font-sans: "Acme Sans", Arial, sans-serif;
> }
>
> .heading {
>   font-family: var(--font-sans);
>   font-size: 32px;
>   line-height: 40px;
>   font-weight: 700;
> }
> .body {
>   font-family: var(--font-sans);
>   font-size: 16px;
>   line-height: 24px;
>   font-weight: 400;
> }
>
> @font-face {
>   font-family: "Acme Sans";
>   src: url("fonts/AcmeSans-Regular.woff2") format("woff2");
>   font-weight: 400;
> }
> @font-face {
>   font-family: "Acme Sans";
>   src: url("fonts/AcmeSans-Bold.woff2") format("woff2");
>   font-weight: 700;
> }
> ```

In Claude Desktop 6.6395.0 or later, you can leave out `tokens.css` when you add a folder in Settings, and Claude Desktop generates it from `tokens.json`. Claude Desktop also replaces any `tokens.css` whose first comment says that it was generated from `tokens.json`. Plugins must always include `tokens.css`.
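
For a plugin, a script can keep the two files in step. This sketch checks the naming and color rules for `tokens.json`, then writes CSS in the shape of the example above. It isn't the generator that Claude Desktop uses, and both functions are hypothetical. It assumes a single theme, and that names must be unique across the whole file.

```python
import re
from collections import Counter
from pathlib import PurePosixPath

SECTIONS = ("color", "spacing", "radius")
# A loose check of the color notation only, not of the values inside it.
COLOR = re.compile(r"#[0-9a-fA-F]{3,8}|(?:rgb|hsl|oklch)\(.+\)")
FORMATS = {".woff2": "woff2", ".woff": "woff", ".ttf": "truetype", ".otf": "opentype"}


# Hypothetical helper. Assumption: names are unique across the whole file.
def check_tokens(tokens: dict) -> list:
    names = [t["name"] for s in SECTIONS for t in tokens.get(s, {}).get("tokens", [])]
    for group in tokens.get("type", {}).get("groups", []):
        names += [style["name"] for style in group["styles"]]
    problems = [f"repeated name: {n}" for n, c in Counter(names).items() if c > 1]
    for token in tokens.get("color", {}).get("tokens", []):
        if not COLOR.fullmatch(token["value"]):
            problems.append(f"unsupported color: {token['name']}")
    return problems


# Hypothetical helper. Assumption: the file has one theme.
def tokens_to_css(tokens: dict, title: str) -> str:
    lines = [f"/* {title} */", ":root {"]
    for section in SECTIONS:
        for token in tokens.get(section, {}).get("tokens", []):
            lines.append(f"  --{token['name']}: {token['value']};")
    text = tokens.get("type", {})
    for name, stack in text.get("families", {}).items():
        lines.append(f"  --font-{name}: {stack};")
    lines.append("}")
    # One class for each text style.
    for group in text.get("groups", []):
        for style in group["styles"]:
            lines += [
                f".{style['name']} {{",
                f"  font-family: var(--font-{group['family']});",
                f"  font-size: {style['fontSize']};",
                f"  line-height: {style['lineHeight']};",
                f"  font-weight: {style['fontWeight']};",
                "}",
            ]
    # One @font-face rule for each font file.
    for font in text.get("fonts", []):
        family, path = font["family"], font["file"]
        fmt = FORMATS[PurePosixPath(path).suffix.lower()]
        lines += [
            "@font-face {",
            f'  font-family: "{family}";',
            f'  src: url("{path}") format("{fmt}");',
            f"  font-weight: {font['weight']};",
            "}",
        ]
    return "\n".join(lines) + "\n"


sample = {"color": {"tokens": [{"name": "brand", "value": "#0b5fff"}]}}
print(check_tokens(sample))  # []
print(tokens_to_css(sample, "Acme Design System"))
```

The first comment in the output holds only the title, as in the example `tokens.css`.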

### Add a design system on one computer

1. Go to **Settings > Design systems**, click **New design system**, and select **From a folder**. Before Claude Desktop 20.10192.0, **New design system** opens the folder picker directly.
2. Choose the folder, with `README.md` at its top level, and confirm. The folder's name becomes the design system's title.
3. Open the **⋯** menu on its row to make it the default, update it, or remove it.

![The Design systems page in Settings, with one design system named Acme Design System. Its menu offers Update, Set as your default, and Remove.](https://mintcdn.com/claude-ai/xEU5aUrWogVFdhjp/images/third-party/design-systems-settings.png?fit=max\&auto=format\&n=xEU5aUrWogVFdhjp\&q=85\&s=9e1936ba20dc3a271c2c5e7e419917b6)

A design system added from a folder, with its menu open.

A design system folder can have up to 4,080 files (1,024 files before Claude Desktop 20.10192.0) and 256 MB. Claude Desktop skips files larger than 20 MB. If you set [`allowedWorkspaceFolders`](/docs/third-party/claude-desktop/configuration#allowedworkspacefolders), the design system folder must be inside one of the folders you allow.

### Ask Claude to change a design system

In Claude Desktop 20.10192.0 or later, you can ask Claude, in a chat, a task, or a Code session that runs on the computer, to change a design system that you added on the computer. In **Manual** mode, Claude asks before the task first saves to the design system. In Claude Desktop 20.24353.0 or later, Claude also asks each later time that it saves files to the design system, until you choose **Allow for this task**. In a chat, Claude saves without asking. If you added the design system before Claude Desktop 20.10192.0, Claude asks before every save, in a chat too.

Claude changes the copy that Claude Desktop keeps, not the folder that you added. If you later click **Update** and choose that folder again, the folder's files replace Claude's changes.

### Package a design system as a plugin

To share a design system with your organization, put it in a [plugin marketplace](/docs/third-party/claude-desktop/plugin-marketplaces), such as a Git repository. Make one plugin for each design system. Inside the plugin, name the folder exactly `design-system`:

> [accordion] Example repository
>
> ```text theme={null}
> acme/brands                      your repository
>   .claude-plugin/
>     marketplace.json
>   acme-design-system/            one plugin
>     .claude-plugin/
>       plugin.json
>     design-system/               the design system folder
>       README.md
>       tokens.json
>       tokens.css
>       fonts/  assets/
> ```

Add the following to `.claude-plugin/marketplace.json`:

> [accordion] Example marketplace.json
>
> ```json .claude-plugin/marketplace.json theme={null}
> {
>   "name": "acme-brands",
>   "owner": { "name": "Acme" },
>   "plugins": [
>     {
>       "name": "acme-design-system",
>       "source": "./acme-design-system"
>     }
>   ]
> }
> ```

Add the following to `acme-design-system/.claude-plugin/plugin.json`:

> [accordion] Example plugin.json
>
> ```json acme-design-system/.claude-plugin/plugin.json theme={null}
> {
>   "name": "acme-design-system",
>   "displayName": "Acme Design System",
>   "version": "1.0.0",
>   "description": "The Acme brand."
> }
> ```

| Field | Value |
| - | - |
| `name` in `marketplace.json` | The marketplace's name, without spaces. |
| `owner.name` in `marketplace.json` | Your company or team. |
| `plugins[].name` in `marketplace.json` | The plugin's name, without spaces. Use the same value for `name` in `plugin.json`. |
| `plugins[].source` in `marketplace.json` | The plugin's folder. It must be in the same repository, not a Git submodule. |
| `displayName` in `plugin.json` | The title users see. If you leave it out, users see the plugin's name. |
| `version` in `plugin.json` | Raise it whenever you change the files. |
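
The names in the two files must agree, which is easy to check before you commit. This minimal sketch uses the example files above and a hypothetical `manifest_problems` helper. It checks only the name rules in the table.

```python
# Hypothetical helper. `manifests` maps each plugin's source to its plugin.json.
def manifest_problems(marketplace: dict, manifests: dict) -> list:
    problems = []
    if " " in marketplace["name"]:
        problems.append("marketplace name has spaces")
    for plugin in marketplace["plugins"]:
        name, source = plugin["name"], plugin["source"]
        if " " in name:
            problems.append(f"{name}: name has spaces")
        if source not in manifests:
            problems.append(f"{name}: no plugin.json for {source}")
        elif manifests[source].get("name") != name:
            problems.append(f"{name}: plugin.json has a different name")
    return problems


marketplace = {
    "name": "acme-brands",
    "owner": {"name": "Acme"},
    "plugins": [{"name": "acme-design-system", "source": "./acme-design-system"}],
}
manifests = {"./acme-design-system": {"name": "acme-design-system"}}
print(manifest_problems(marketplace, manifests))  # []
```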

If you don't use Git, a marketplace can also be a [file on a web server](/docs/third-party/claude-desktop/plugin-marketplaces#host-the-marketplace-over-https-instead-of-git). For design systems, serve it from your inference gateway or bootstrap server. In Claude Desktop 6.6395.0 or later, you can use another web server if you set `manifestSha256` in the marketplace's entry and `sha256` for the plugin's archive in `marketplace.json`.
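
This sketch shows one way to compute the two hashes. The `sha256_of` helper and the sample file are hypothetical. `manifestSha256` is the hex SHA-256 of the exact `marketplace.json` that you serve, and `sha256` is the SHA-256 of the plugin's archive.

```python
import hashlib
import tempfile
from pathlib import Path


# Hypothetical helper. Returns the file's SHA-256 as a hex digest.
def sha256_of(path: Path) -> str:
    digest = hashlib.sha256()
    with path.open("rb") as file:
        # Read in 1 MiB pieces so that a large archive doesn't fill memory.
        for chunk in iter(lambda: file.read(1024 * 1024), b""):
            digest.update(chunk)
    return digest.hexdigest()


# A temporary file stands in for the plugin's archive.
with tempfile.TemporaryDirectory() as folder:
    archive = Path(folder) / "example-archive"
    archive.write_bytes(b"abc")
    archive_hash = sha256_of(archive)
print(archive_hash)
```

Order matters: hash the archive first, write that value into `marketplace.json`, and hash `marketplace.json` last, because any later edit changes its digest.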

### Choose which plugins are design systems

Write each design system as `plugin@marketplace`, using the plugin's name and the marketplace's name from `marketplace.json`. The first design system that you list is your organization's default. In the marketplace entry, set `ref` to a full 40-character commit hash, not a branch or tag. For the other fields, see [Plugin marketplaces](/docs/third-party/claude-desktop/plugin-marketplaces).
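
A minimal sketch of both rules follows, with hypothetical helpers. It builds the names from `marketplace.json` and checks that `ref` looks like a full commit hash, assuming the lowercase hex form that `git rev-parse HEAD` prints.

```python
import re


# Hypothetical helper: one plugin@marketplace name for each plugin, in order.
def design_system_names(marketplace: dict) -> list:
    return [f"{p['name']}@{marketplace['name']}" for p in marketplace["plugins"]]


# Hypothetical helper. Assumption: the hash is written in lowercase hex.
def is_pinned(ref: str) -> bool:
    return re.fullmatch(r"[0-9a-f]{40}", ref) is not None


marketplace = {"name": "acme-brands", "plugins": [{"name": "acme-design-system"}]}
print(design_system_names(marketplace))  # ['acme-design-system@acme-brands']
print(is_pinned("3f9c1a7be04d52816f0c9d3e8a7b64125de0f983"))  # True
print(is_pinned("main"))  # False
```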

In the [Enterprise Admin Console](/docs/third-party/claude-desktop/admin-console):

1. Go to **Organization settings > Desktop 3P > Plugins** and add the marketplace. Enter the commit in **Ref**.
2. Go to **Organization settings > Desktop 3P > Capabilities** and list the plugins in the **Design systems** row.
3. Click **Save changes**.

![The Design systems row in the Enterprise Admin Console, listing acme-design-system@acme-brands and acme-events@acme-brands.](https://mintcdn.com/claude-ai/msdr55ad2blOjJDO/images/third-party/design-systems-console.png?fit=max\&auto=format\&n=msdr55ad2blOjJDO\&q=85\&s=8f02c0a866cc775591417eb7de33e560)

The Design systems row on the console's Capabilities page.

In MDM or on a bootstrap server, set `allowedPluginMarketplaces` and `artifactsDesignSystemPlugins`. In an MDM profile, write each list as a string, as shown in [Configuration format](/docs/third-party/claude-desktop/configuration-format#value-types-in-a-profile-or-registry-policy).

> [accordion] Example configuration
>
> ```json theme={null}
> {
>   "allowedPluginMarketplaces": [
>     {
>       "source": "github",
>       "repo": "acme/brands",
>       "ref": "3f9c1a7be04d52816f0c9d3e8a7b64125de0f983",
>       "credentialKind": "userGit"
>     }
>   ],
>   "artifactsDesignSystemPlugins": [
>     "acme-design-system@acme-brands"
>   ]
> }
> ```

After you change the list of design systems, users see the new list once they restart Claude Desktop.

![The Design systems page in Settings, with Acme Design System marked Org default and Acme Events marked Organization.](https://mintcdn.com/claude-ai/xEU5aUrWogVFdhjp/images/third-party/design-systems-organization.png?fit=max\&auto=format\&n=xEU5aUrWogVFdhjp\&q=85\&s=de8332f7979e60fa646e9948debde343)

What users see in Settings.

Users can choose their own default, but they can't update or remove your organization's design systems. When a user asks for a design or a deck, Claude uses the design system that the user requests, or else the default.

### Turn off design systems

To keep Design and Slides on without design systems, set [`artifactsDesignSystemsEnabled`](/docs/third-party/claude-desktop/configuration#artifactsdesignsystemsenabled) to `false`. Design systems are on while the key is unset. The key requires Claude Desktop 19.9903.0 or later.

While design systems are off:

* **Settings**: Claude Desktop hides **Settings > Design systems**, so users can't add, update, or remove a design system, or change their default. Claude can't change a design system either.
* **Conversations**: users can't pick a design system for a conversation, and Claude applies neither your organization's default nor the user's own.
* **Earlier work**: Claude Desktop deletes nothing, and a conversation keeps the design system that it already uses.

### If a design system doesn't appear

Open `main.log` in the app's [logs folder](/docs/third-party/claude-desktop/data-storage#where-data-lives) and look for the plugin's name and one of these words:

| Word in the log | What to fix |
| - | - |
| `unpinned` | For a Git marketplace, set `ref` to the full commit. For a web server, set `manifestSha256`. |
| `external` | Move the plugin into the marketplace's own repository. |
| `unverified` | In `marketplace.json`, add the `sha256` of the plugin's archive. |
| No line for the plugin | Check that `plugin@marketplace` is spelled correctly, that the computer can fetch the repository, and that **Artifacts** and **Design**, **Slides**, or both are on. |

If the design system appears but Claude can't read it, check that its folder is named `design-system`.