# Sign in through the OS identity broker
Source: https://claude.com/docs/third-party/claude-desktop/entra-broker

Use the operating system's native Microsoft Entra sign-in broker so Claude Desktop on 3P satisfies device-based Conditional Access policies.

Claude Desktop on 3P can run a Microsoft Entra ID sign-in through the operating system's native identity broker instead of a browser or device code. For the features that can use the broker and how to turn it on for each, see [Where the broker is used](#where-the-broker-is-used).

## What the broker is

The OS identity broker is the operating system's built-in Microsoft sign-in component. On Windows it is Web Account Manager (WAM), which ships with Windows 10 and later. On macOS it is provided by the Intune Company Portal app together with the Microsoft Enterprise SSO plug-in. When Claude Desktop signs in through the broker, the operating system shows its own account picker, the user selects or signs in to a work account, and the broker issues the token. Nothing opens in a web browser, and the app never handles the user's password.

## Where the broker is used

| Feature | How to enable it | Page |
| - | - | - |
| Microsoft Foundry inference provider | Set `inferenceFoundryAuthFlow` to `broker` | [Microsoft Foundry](/docs/third-party/claude-desktop/foundry#in-app-entra-id-sign-in) |
| LLM gateway single sign-on | Set `inferenceGatewayOidcAuthFlow` to `broker` | [LLM gateway single sign-on](/docs/third-party/claude-desktop/gateway-sso#single-sign-on-configuration-keys) |
| Workforce Identity sign-in for Google Cloud's Agent Platform | Set `inferenceVertexWorkforceAuthFlow` to `broker` | [Google Cloud's Agent Platform](/docs/third-party/claude-desktop/vertex#in-app-workforce-identity-sign-in) |
| Amazon Bedrock identity provider sign-in (through a proxy) | Set `inferenceIdpAuthFlow` to `broker` | [Amazon Bedrock](/docs/third-party/claude-desktop/bedrock#sign-in-with-your-identity-provider) |
| Managed MCP server | Set `authFlow` to `broker` in the entry's `oauth` object | [OAuth sign-in](/docs/third-party/claude-desktop/mcp-sign-in#oauth-sign-in) |

For the gateway, Amazon Bedrock, and Workforce Identity flows, the broker is available only when your identity provider is Microsoft Entra ID: the `issuer` in `inferenceGatewayOidc`, `inferenceIdpOidc`, or `inferenceVertexWorkforceOidc` must have the form `https://login.microsoftonline.com/TENANT_ID/v2.0`. For a managed MCP server, the `oauth` object must also set `tenantId`, `clientId`, and `scope`. For a GCC High or DoD tenant, see [GCC High and DoD tenants](#gcc-high-and-dod-tenants).
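A minimal sketch of these requirements, showing an issuer check, the gateway keys, and a managed MCP `oauth` object. The tenant ID, client ID, and `scope` values are hypothetical placeholders, and `issuer_supports_broker` is an illustrative helper, not part of Claude Desktop. The objects contain only the fields this page names, so see each feature's page for the rest.

```python
import json
import re

# Hypothetical placeholders: substitute your own tenant and app registration.
TENANT_ID = "11111111-2222-3333-4444-555555555555"
CLIENT_ID = "aaaaaaaa-bbbb-cccc-dddd-eeeeeeeeeeee"

# The issuer form required for gateway, Bedrock, and Workforce Identity brokering.
BROKER_ISSUER = re.compile(r"https://login\.microsoftonline\.com/[^/]+/v2\.0")


def issuer_supports_broker(issuer: str) -> bool:
    """Hypothetical helper: True if the issuer has the form the broker needs."""
    return BROKER_ISSUER.fullmatch(issuer) is not None


# Gateway single sign-on through the broker (other required fields omitted).
gateway_settings = {
    "inferenceGatewayOidcAuthFlow": "broker",
    "inferenceGatewayOidc": {
        "issuer": f"https://login.microsoftonline.com/{TENANT_ID}/v2.0",
    },
}

# A managed MCP server's oauth object needs all four fields for the broker.
mcp_oauth = {
    "authFlow": "broker",
    "tenantId": TENANT_ID,
    "clientId": CLIENT_ID,
    "scope": "api://example-mcp/.default",  # hypothetical scope
}

print(json.dumps({"gateway": gateway_settings, "oauth": mcp_oauth}, indent=2))
```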

The local [Microsoft 365 connector](/docs/third-party/claude-desktop/connectors-m365-local#how-users-sign-in) also uses the OS broker for its own Entra sign-in.

## Register the Entra ID application

Make these changes in the Entra ID app registration that the feature signs in against, in addition to any API permissions that the feature needs.

**1. Allow public client flows**

Under **Authentication**, set **Allow public client flows** to **Yes**. The control is on the **Settings** tab under **Web and SPA settings** (on older versions of the portal, under **Advanced settings**). Brokered token requests carry no client secret, so Entra ID rejects them unless this setting is on.

**2. Add the redirect URIs**

Under **Authentication**, in the **Mobile and desktop applications** platform, add the broker redirect URI for each operating system you deploy to:

* **Windows**: `ms-appx-web://Microsoft.AAD.BrokerPlugin/APPLICATION_CLIENT_ID`. Replace `APPLICATION_CLIENT_ID` with the registration's own Application (client) ID.
* **macOS**: `msauth.com.anthropic.claudefordesktop://auth`. This string is fixed, so enter it exactly as shown.
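If you script app registrations, both steps can be sketched as one set of application properties. This sketch assumes the Microsoft Graph property names `isFallbackPublicClient` and `publicClient.redirectUris` correspond to the two portal settings. The `broker_registration` helper and the client ID are hypothetical.

```python
import json


def broker_registration(client_id: str, platforms: list[str], existing: list[str]) -> dict:
    """Hypothetical helper: build the properties that enable brokered sign-in."""
    broker_uris = {
        "windows": f"ms-appx-web://Microsoft.AAD.BrokerPlugin/{client_id}",
        "macos": "msauth.com.anthropic.claudefordesktop://auth",
    }
    # Keep the URIs already registered and append only the missing ones.
    redirect_uris = list(existing)
    for platform in platforms:
        if broker_uris[platform] not in redirect_uris:
            redirect_uris.append(broker_uris[platform])
    return {
        # Assumed Graph name for "Allow public client flows".
        "isFallbackPublicClient": True,
        # Assumed Graph name for "Mobile and desktop applications" redirect URIs.
        "publicClient": {"redirectUris": redirect_uris},
    }


# Hypothetical client ID, with no redirect URIs registered yet.
body = broker_registration("aaaaaaaa-bbbb-cccc-dddd-eeeeeeeeeeee", ["windows", "macos"], [])
print(json.dumps(body, indent=2))
```

The helper takes the existing URIs as input so that writing the list back doesn't drop entries that other clients depend on.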

## Prepare devices

On Windows, WAM is built into the operating system. The device must be Entra joined, Entra hybrid joined, or Entra registered so the broker has a work account to present. For Conditional Access policies that require a compliant device, the device must also be marked compliant in Intune (or hybrid joined) as your policy requires.
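One way to check the join state is to read the output of the Windows `dsregcmd /status` command. This is a sketch that assumes the output contains `AzureAdJoined`, `DomainJoined`, and `WorkplaceJoined` lines with `YES` or `NO` values. The helper names are hypothetical, and the check doesn't report Intune compliance.

```python
import re
import subprocess
import sys
from typing import Optional


def parse_flags(output: str) -> dict[str, bool]:
    """Hypothetical helper: collect every 'Name : YES' or 'Name : NO' line."""
    pairs = re.findall(r"^[ \t]*(\w+)[ \t]*:[ \t]*(YES|NO)[ \t\r]*$", output, re.MULTILINE)
    return {name: value == "YES" for name, value in pairs}


def join_state(output: str) -> Optional[str]:
    """Hypothetical helper: map the flags to a join state, or None if there is none."""
    flags = parse_flags(output)
    # Assumed field names from dsregcmd /status.
    if flags.get("AzureAdJoined") and flags.get("DomainJoined"):
        return "Entra hybrid joined"
    if flags.get("AzureAdJoined"):
        return "Entra joined"
    if flags.get("WorkplaceJoined"):
        return "Entra registered"
    return None


if __name__ == "__main__" and sys.platform == "win32":
    result = subprocess.run(["dsregcmd", "/status"], capture_output=True, text=True, check=True)
    print(join_state(result.stdout) or "No join or registration found")
```

Run it as the user who signs in to Claude Desktop, because device registration is tied to that user's account.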

On macOS, Intune Company Portal provides the broker. Each device needs:

* Intune Company Portal installed.
* An Extensible SSO configuration profile of type Redirect, pointed at the Microsoft Enterprise SSO plug-in, deployed through your MDM. The broker is unavailable without it.
* Enrollment in an MDM and registration in Entra ID. If a Conditional Access policy requires a compliant device, the device must also be marked compliant in Intune. For MDMs other than Intune, use the partner device-compliance integration that reports compliance to Intune and Entra.
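The Extensible SSO profile in this list might look like the output of the following sketch. The extension identifier, team identifier, and URL list are assumptions to confirm against Microsoft's Enterprise SSO plug-in documentation, and the `com.example` identifiers are hypothetical. Most MDMs build this payload for you from a form.

```python
import plistlib
import uuid

sso_payload = {
    "PayloadType": "com.apple.extensiblesso",
    "PayloadVersion": 1,
    "PayloadIdentifier": "com.example.entra-sso.extension",  # hypothetical
    "PayloadUUID": str(uuid.uuid4()).upper(),
    # The broker needs the Redirect type.
    "Type": "Redirect",
    # Assumed identifiers for the Microsoft Enterprise SSO plug-in on macOS.
    "ExtensionIdentifier": "com.microsoft.CompanyPortalMac.ssoextension",
    "TeamIdentifier": "UBF8T346G9",
    # Assumed sign-in hosts whose requests macOS hands to the plug-in.
    "URLs": [
        "https://login.microsoftonline.com",
        "https://login.microsoft.com",
        "https://sts.windows.net",
    ],
}

# The outer profile wraps the payload for delivery through MDM.
profile = {
    "PayloadType": "Configuration",
    "PayloadVersion": 1,
    "PayloadIdentifier": "com.example.entra-sso",  # hypothetical
    "PayloadUUID": str(uuid.uuid4()).upper(),
    "PayloadDisplayName": "Microsoft Enterprise SSO",
    "PayloadContent": [sso_payload],
}

mobileconfig = plistlib.dumps(profile)
print(mobileconfig.decode("utf-8"))
```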

## Platform support

Brokered sign-in is available on Windows and macOS. Linux has no OS identity broker.

What happens on Linux, or on a Windows or macOS device where the broker is unavailable, depends on the feature. For the inference sign-in flows (Foundry, gateway, Amazon Bedrock, and Workforce Identity), the app by default doesn't fall back to a browser or device-code flow. It shows an error that names the browser flow as the alternative. Managed MCP servers and the local [Microsoft 365 connector](/docs/third-party/claude-desktop/connectors-m365-local#how-users-sign-in) fall back to the system browser. To make the local Microsoft 365 connector's sign-in fail rather than fall back, set [`microsoftAuthBroker`](/docs/third-party/claude-desktop/configuration#microsoftauthbroker) to `required` (Claude Desktop 1.49585.0 or later).
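These defaults can be summarized as a small lookup. It is a sketch of the behavior described here, not the app's implementation, and the function name, feature names, and return values are hypothetical labels.

```python
from typing import Optional

# Hypothetical labels for the features on this page.
INFERENCE_FLOWS = {"foundry", "gateway", "bedrock", "workforce_identity"}
BROWSER_FALLBACK = {"managed_mcp", "m365_local"}


def when_broker_unavailable(feature: str, microsoft_auth_broker: Optional[str] = None) -> str:
    """Hypothetical model of the default result when the broker is unavailable."""
    if feature in INFERENCE_FLOWS:
        return "error"
    # microsoftAuthBroker set to "required" affects the local Microsoft 365 connector.
    if feature == "m365_local" and microsoft_auth_broker == "required":
        return "error"
    if feature in BROWSER_FALLBACK:
        return "system browser"
    raise ValueError(f"unknown feature: {feature}")


print(when_broker_unavailable("gateway"))                 # error
print(when_broker_unavailable("m365_local"))              # system browser
print(when_broker_unavailable("m365_local", "required"))  # error
```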

### Turn on the browser fallback

If your sign-in uses `inferenceGatewayOidc` or `inferenceIdpOidc`, you can let the app fall back to the browser when the broker is missing, reports a fault, or can't use your `issuer`. Add `"browserFallback": true` to that key's JSON object, with `true` as an unquoted boolean, and keep the sign-in flow set to `broker`.

Even with the fallback on, the browser doesn't open if the user cancels the brokered sign-in, lets it time out, or is offline. Foundry and Workforce Identity sign-in have no fallback.
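A minimal sketch of a gateway configuration with the fallback on, plus a model of which failures open the browser. The failure labels and `opens_browser` are hypothetical. The gateway object omits fields this page doesn't name.

```python
import json

# Gateway settings with the fallback on; replace TENANT_ID with your tenant ID.
settings = {
    "inferenceGatewayOidcAuthFlow": "broker",
    "inferenceGatewayOidc": {
        "issuer": "https://login.microsoftonline.com/TENANT_ID/v2.0",
        "browserFallback": True,  # serializes to the unquoted JSON value true
    },
}

# Hypothetical labels for the failures that trigger the fallback.
FALLBACK_FAILURES = {"broker_missing", "broker_fault", "issuer_unusable"}


def opens_browser(oidc: dict, failure: str) -> bool:
    """Hypothetical model: True if this broker failure opens the browser."""
    # Set browserFallback to true, unquoted, to turn the fallback on.
    return oidc.get("browserFallback") is True and failure in FALLBACK_FAILURES


print(json.dumps(settings, indent=2))
print(opens_browser(settings["inferenceGatewayOidc"], "broker_fault"))    # True
print(opens_browser(settings["inferenceGatewayOidc"], "user_cancelled"))  # False
```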

Check the following before you turn on the fallback:

* **Broker test**: test brokered sign-in with the fallback off first, because a sign-in that falls back hides a broker fault.
* **App version**: the fallback requires Claude Desktop 19.28495.1 or later. An earlier version ignores `browserFallback` and uses only the broker.
* **Redirect URIs**: under **Mobile and desktop applications**, register the [broker's redirect URIs](#register-the-entra-id-application) and `http://127.0.0.1/callback`. With `http://127.0.0.1/callback` registered, Entra ID accepts a browser sign-in for that registration on any device, so leave the fallback off if you rely on brokered sign-in alone.
* **Conditional Access**: your policies also apply in the browser. If a policy requires a compliant or managed device, the default browser must be [integrated with device identity](#why-use-the-broker). If a policy requires token protection, leave the fallback off.
* **Refresh token**: the browser sign-in can ask for `offline_access`, which the broker never does, so grant consent for that scope if your tenant requires it. After a fallback, the app stores any refresh token that Entra ID returns. If your organization allows only the broker to hold refresh tokens, leave the fallback off.
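The checks above can be sketched as a preflight that lists the reasons to leave the fallback off. The `Deployment` fields and `fallback_blockers` are hypothetical names, and the sketch assumes versions compare as dotted integers.

```python
from dataclasses import dataclass

MIN_VERSION = (19, 28495, 1)
LOOPBACK_URI = "http://127.0.0.1/callback"


@dataclass
class Deployment:
    """Hypothetical record of the facts each check depends on."""
    app_version: str
    broker_tested: bool
    redirect_uris: list[str]
    broker_only_sign_in: bool
    requires_managed_device: bool
    browser_has_device_identity: bool
    requires_token_protection: bool
    broker_only_refresh_tokens: bool


def fallback_blockers(d: Deployment) -> list[str]:
    """Return the failed checks; an empty list means none of them failed."""
    # Assumption: versions compare numerically, one dotted part at a time.
    version = tuple(int(part) for part in d.app_version.split("."))
    checks = [
        (not d.broker_tested, "test the broker with the fallback off first"),
        (version < MIN_VERSION, "app version ignores browserFallback"),
        (LOOPBACK_URI not in d.redirect_uris, "loopback redirect URI is missing"),
        (d.broker_only_sign_in, "organization relies on brokered sign-in alone"),
        (d.requires_managed_device and not d.browser_has_device_identity,
         "browser is not integrated with device identity"),
        (d.requires_token_protection, "policy requires token protection"),
        (d.broker_only_refresh_tokens, "only the broker may hold refresh tokens"),
    ]
    return [reason for failed, reason in checks if failed]


example = Deployment("19.28495.1", True, [LOOPBACK_URI], False, True, True, True, False)
print(fallback_blockers(example))  # ['policy requires token protection']
```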

## GCC High and DoD tenants

Brokered sign-in for Microsoft Foundry, gateway, Amazon Bedrock, Workforce Identity, and managed MCP servers works with commercial and Microsoft 365 GCC tenants only. For these features, Claude Desktop asks the broker to sign in at `login.microsoftonline.com`. GCC High and DoD tenants sign in at `login.microsoftonline.us`. This limit doesn't apply to the local [Microsoft 365 connector](/docs/third-party/claude-desktop/connectors-m365-local#set-up-the-local-connector), which signs in at the host that its `azureCloud` setting selects.

For a GCC High or DoD tenant, set up the following features to sign in through the system browser:

* **Managed MCP server**: in the entry's [`oauth` object](/docs/third-party/claude-desktop/mcp-sign-in#oauth-fields), set `authorizationServer` to `["https://login.microsoftonline.us/TENANT_ID/v2.0"]` alongside `clientId` and `scope`. Leave `tenantId` and `authFlow` unset. Register the [loopback redirect URI](/docs/third-party/claude-desktop/mcp-sign-in#oauth-sign-in). If sign-in fails with Microsoft Entra error `AADSTS9010010`, see [Omit the resource parameter](/docs/third-party/claude-desktop/mcp-sign-in#omit-the-resource-parameter).
* **Gateway, Amazon Bedrock, and Workforce Identity**: set the `issuer` in `inferenceGatewayOidc`, `inferenceIdpOidc`, or `inferenceVertexWorkforceOidc` to `https://login.microsoftonline.us/TENANT_ID/v2.0`. Set `inferenceGatewayOidcAuthFlow`, `inferenceIdpAuthFlow`, or `inferenceVertexWorkforceAuthFlow` to `browser`, or leave the key unset. Register the redirect URI `http://127.0.0.1/callback`.
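A minimal sketch of both setups for a GCC High or DoD tenant. The tenant ID, client ID, `scope`, feature labels, and `browser_settings` helper are hypothetical, and the objects contain only the fields named above.

```python
import json

# Hypothetical placeholders: substitute your own values.
TENANT_ID = "11111111-2222-3333-4444-555555555555"
CLIENT_ID = "aaaaaaaa-bbbb-cccc-dddd-eeeeeeeeeeee"
ISSUER = f"https://login.microsoftonline.us/{TENANT_ID}/v2.0"

# Managed MCP server: tenantId and authFlow stay unset.
mcp_oauth = {
    "authorizationServer": [ISSUER],
    "clientId": CLIENT_ID,
    "scope": "api://example-mcp/.default",  # hypothetical scope
}

# Each feature (hypothetical label) pairs an OIDC key with an auth-flow key.
FEATURE_KEYS = {
    "gateway": ("inferenceGatewayOidc", "inferenceGatewayOidcAuthFlow"),
    "bedrock": ("inferenceIdpOidc", "inferenceIdpAuthFlow"),
    "workforce": ("inferenceVertexWorkforceOidc", "inferenceVertexWorkforceAuthFlow"),
}


def browser_settings(feature: str) -> dict:
    """Hypothetical helper: browser sign-in against the .us issuer."""
    oidc_key, flow_key = FEATURE_KEYS[feature]
    return {oidc_key: {"issuer": ISSUER}, flow_key: "browser"}


print(json.dumps({"oauth": mcp_oauth}, indent=2))
print(json.dumps(browser_settings("gateway"), indent=2))
```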

If your Conditional Access policy requires a compliant or managed device, browser sign-in satisfies it only when the browser is [integrated with device identity](#why-use-the-broker).

For Microsoft Foundry, the device-code and browser flows also sign in at `login.microsoftonline.com`, so switching to another sign-in flow doesn't move the sign-in to `login.microsoftonline.us`.

## Why use the broker

The broker is the most reliable sign-in flow for Microsoft Entra Conditional Access policies that require a compliant or managed device, or that require token protection, because it always carries the device identity claim those policies evaluate.

* **Device-code sign-in**: never carries that claim.
* **Browser sign-in**: carries it only when the browser itself is integrated with device identity (for example, Microsoft Edge signed in with the work account on an Entra-joined Windows device, or a macOS browser with Microsoft's Enterprise SSO integration deployed).
* **The broker**: satisfies these policies on any supported device without relying on browser configuration.

The broker also removes the need for a `localhost` or `127.0.0.1` loopback redirect on the device, which some network policies block, and it is not affected by Conditional Access policies that block the device-code authentication flow.
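The comparison can be sketched as a function from sign-in flow and policy to a result. It is a simplified model with hypothetical flow and policy labels, not Entra's evaluation logic, and it assumes the device itself is supported and compliant.

```python
# Hypothetical labels for the flows and policies discussed on this page.
FLOWS = ("broker", "browser", "device_code")
POLICIES = ("managed_device", "token_protection", "block_device_code")


def can_satisfy(flow: str, policy: str, browser_has_device_identity: bool = False) -> bool:
    """Hypothetical model; assumes the device itself is supported and compliant."""
    if flow not in FLOWS or policy not in POLICIES:
        raise ValueError(f"unknown flow or policy: {flow}, {policy}")
    if flow == "broker":
        return True
    if policy == "block_device_code":
        return flow != "device_code"
    if policy == "token_protection":
        return False
    # managed_device: only an integrated browser carries the device claim.
    return flow == "browser" and browser_has_device_identity


for flow in FLOWS:
    print(flow, {policy: can_satisfy(flow, policy) for policy in POLICIES})
```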

## Token storage

The operating system's broker holds the credential and renews it silently from the device's primary refresh token. The app stores only a reference to the signed-in account, not a refresh token, unless the sign-in [falls back to the browser](#turn-on-the-browser-fallback). When the broker can no longer renew silently (for example, the device falls out of compliance or the user's sessions are revoked in Entra), the app prompts the user to sign in again.

Claude Code in the terminal doesn't use the broker. If you [allow it to sign in with the browser instead](#allow-browser-sign-in-where-your-gateway-uses-the-entra-broker), Claude Code can store a refresh token on the computer.

## Allow browser sign-in where your gateway uses the Entra broker

Claude Code in the terminal can't use the OS identity broker. If you [manage Claude Code in the terminal from the Enterprise Admin Console](/docs/third-party/claude-desktop/admin-console-claude-code) and your connection's sign-in flow is `broker`, you can turn on a switch so that Claude Code signs in with the browser instead, while Claude Desktop still uses the broker. What the switch changes depends on the sign-in:

| Sign-in | While the switch is off | After you turn on the switch |
| :- | :- | :- |
| A gateway or an [Amazon Bedrock proxy](/docs/third-party/claude-desktop/admin-console-claude-code#prepare-your-gateway) | Claude Code can't use the gateway or proxy. After a developer signs in to your organization, Claude Code doesn't start unless the developer's computer sets a provider itself | The next time a signed-in developer starts Claude Code, your gateway or proxy replaces their own provider settings and `apiKeyHelper`. Claude Code refuses each prompt until the developer approves the gateway's address and signs in with `/login` |
| [In-app Workforce Identity](/docs/third-party/claude-desktop/vertex#in-app-workforce-identity-sign-in) or [in-app Entra ID](/docs/third-party/claude-desktop/foundry#in-app-entra-id-sign-in) sign-in | Claude Code uses your connection, and the developer's own Google Cloud or Azure credentials sign model requests | In Claude Code 2.1.345 or later, Claude Code refuses each prompt until the developer signs in with `/login`, and the developer's own credentials don't sign model requests. A computer whose managed settings set a cloud credential [keeps that credential](/docs/third-party/claude-desktop/admin-console-claude-code-reference#managed-settings-that-conflict-with-the-console). See [Prepare in-app sign-in to your cloud provider](/docs/third-party/claude-desktop/admin-console-claude-code#prepare-in-app-sign-in-to-your-cloud-provider) for what else changes |

With a gateway or an Amazon Bedrock proxy, Claude Code stores the browser sign-in on the developer's computer, including a refresh token if Entra returns one. On Linux and Windows, the sign-in is stored in the unencrypted file `.credentials.json`, although some Windows computers use Windows Credential Manager instead. For how Claude Code stores an in-app sign-in, see [Where data goes](/docs/third-party/claude-desktop/admin-console-claude-code-reference#where-data-goes).

**1. Add the redirect URI**

In the Entra app registration whose client ID is on your **Connection** page, add `http://127.0.0.1/gateway-sign-in/callback` under **Mobile and desktop applications**. If your **Redirect host** is `localhost`, add the URI with `localhost` as the host. If the portal refuses the address, add it in the app manifest as a redirect URI for a public client (mobile and desktop).
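A sketch of the manifest edit, assuming the manifest uses the Microsoft Graph format, where public client redirect URIs are in `publicClient.redirectUris`. The `add_gateway_redirect` helper and the starting manifest are hypothetical.

```python
import json


def add_gateway_redirect(manifest: dict, redirect_host: str = "127.0.0.1") -> dict:
    """Hypothetical helper: add Claude Code's redirect URI if it is missing."""
    uri = f"http://{redirect_host}/gateway-sign-in/callback"
    # Assumed Graph-format location of mobile and desktop redirect URIs.
    uris = manifest.setdefault("publicClient", {}).setdefault("redirectUris", [])
    if uri not in uris:
        uris.append(uri)
    return manifest


# Hypothetical manifest excerpt that already has the macOS broker URI.
manifest = {"publicClient": {"redirectUris": ["msauth.com.anthropic.claudefordesktop://auth"]}}
print(json.dumps(add_gateway_redirect(manifest), indent=2))
```

The broker URIs stay in the list, because Claude Desktop still signs in through the broker.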

**2. Check consent and Conditional Access**

If your tenant requires it, grant consent for `offline_access`. If your Conditional Access policies check the device, set up developers' browsers to identify the device, as described in [Why use the broker](#why-use-the-broker). A browser can't meet a policy that requires token protection.

**3. Turn on both switches**

Go to **Organization settings > Products > Claude Code**, and turn on the **Allow sign-in from Claude Code in terminals and IDEs** switch. Then turn on the **Allow Claude Code to sign in with the browser instead of the Entra broker** switch, which appears when the first switch is on, and click **Save changes**. If your organization has a parent organization, you can test with one group first by turning on both switches in the **Claude Code** section of that group's policy instead.

To keep Claude Code from storing a refresh token, change these fields on the **Connection** page. Developers then sign in again each time the token expires.

* **A gateway or an Amazon Bedrock proxy**: fill in **Scopes** without `offline_access`. If **Bearer token** is **Access token**, also turn off **Append offline_access**. **Scopes** also applies to Claude Desktop.
* **In-app Workforce Identity sign-in**: turn on **Omit offline_access**. If you filled in **Scopes**, leave out `offline_access`. **Scopes** also applies to Claude Desktop. While the sign-in flow is `broker`, **Omit offline_access** doesn't change Claude Desktop's sign-in.
* **In-app Entra ID sign-in**: no field turns off the refresh token. The scopes are fixed and include `offline_access`, so Claude Code stores the refresh token that Entra returns.
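The three cases can be sketched as a check for whether Claude Code asks for `offline_access`. The function, its parameters, and the sign-in labels are hypothetical, and the sketch assumes that an empty **Scopes** field on a gateway or proxy falls back to defaults that include `offline_access`.

```python
def requests_offline_access(
    sign_in: str,
    scopes: list[str],
    bearer_is_access_token: bool = False,
    append_offline_access: bool = True,
    omit_offline_access: bool = False,
) -> bool:
    """Hypothetical model of the Connection page fields."""
    listed = "offline_access" in scopes
    if sign_in == "gateway_or_proxy":
        # Assumption: empty Scopes means defaults that include offline_access.
        appended = bearer_is_access_token and append_offline_access
        return not scopes or listed or appended
    if sign_in == "workforce_identity":
        return listed or not omit_offline_access
    if sign_in == "entra_id":
        return True  # the scopes are fixed and include offline_access
    raise ValueError(f"unknown sign-in: {sign_in}")


# Removing the scope isn't enough while Append offline_access is still on.
print(requests_offline_access("gateway_or_proxy", ["openid"], bearer_is_access_token=True))  # True
```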

If you turn the browser sign-in switch off, the table's **While the switch is off** column applies again the next time each developer starts Claude Code. Turning the switch off revokes nothing, and the stored sign-in stays on the computer.

To delete the stored sign-in, the developer runs `claude auth logout` in their terminal. To stop the stored refresh tokens from working, revoke the developers' sessions in Entra. Revoking the sessions also ends the developers' other Microsoft sign-ins, and Claude Desktop asks the developers to sign in again.
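To revoke sessions for several developers, one option is the Microsoft Graph `revokeSignInSessions` action. This is a minimal sketch, assuming you already hold a Graph access token with permission to revoke sessions. The `GRAPH_TOKEN` variable, the user names, and the helper are hypothetical.

```python
import os
import urllib.parse
import urllib.request


def revoke_request(user: str, token: str) -> urllib.request.Request:
    """Hypothetical helper: build the Graph request that revokes one user's sessions."""
    user_part = urllib.parse.quote(user, safe="@")
    url = f"https://graph.microsoft.com/v1.0/users/{user_part}/revokeSignInSessions"
    return urllib.request.Request(url, method="POST", headers={"Authorization": f"Bearer {token}"})


if __name__ == "__main__":
    # Assumption: GRAPH_TOKEN holds a Graph token allowed to revoke sessions.
    token = os.environ.get("GRAPH_TOKEN")
    if token:
        for user in ["dev1@example.com", "dev2@example.com"]:  # hypothetical users
            with urllib.request.urlopen(revoke_request(user, token)) as response:
                print(user, response.status)
```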

## Troubleshoot

Find the section that matches the error the sign-in shows.

### `AADSTS7000218`

**Allow public client flows** is set to **No** on the app registration. Set it to **Yes** under **Authentication**.

### `AADSTS50011` or `AADSTS900971`

The platform's broker redirect URI is missing from the app registration or does not exactly match the value under [Register the Entra ID application](#register-the-entra-id-application). Add or correct it under **Authentication → Mobile and desktop applications**.
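Both kinds of registration error can be checked against a downloaded app manifest. This sketch assumes the Microsoft Graph manifest properties `appId`, `isFallbackPublicClient`, and `publicClient.redirectUris`. The `likely_errors` helper and the sample manifest are hypothetical.

```python
def likely_errors(manifest: dict, platform: str) -> list[str]:
    """Hypothetical helper: list the errors this registration could produce."""
    expected = {
        "windows": f"ms-appx-web://Microsoft.AAD.BrokerPlugin/{manifest['appId']}",
        "macos": "msauth.com.anthropic.claudefordesktop://auth",
    }[platform]
    errors = []
    # Assumed Graph name for "Allow public client flows".
    if not manifest.get("isFallbackPublicClient"):
        errors.append("AADSTS7000218")
    # Exact string comparison, so a trailing slash counts as a mismatch.
    if expected not in manifest.get("publicClient", {}).get("redirectUris", []):
        errors.append("AADSTS50011 or AADSTS900971")
    return errors


# Hypothetical manifest whose macOS URI has an extra trailing slash.
sample = {
    "appId": "aaaaaaaa-bbbb-cccc-dddd-eeeeeeeeeeee",
    "isFallbackPublicClient": True,
    "publicClient": {"redirectUris": ["msauth.com.anthropic.claudefordesktop://auth/"]},
}
print(likely_errors(sample, "macos"))  # ['AADSTS50011 or AADSTS900971']
```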

### The OS identity broker is unavailable

The device does not meet the requirements under [Prepare devices](#prepare-devices). On macOS, confirm Company Portal is installed and the Enterprise SSO configuration profile is deployed. On Windows, confirm the device is Entra joined, Entra hybrid joined, or Entra registered.

### Find the broker logs

The broker writes its own diagnostic log outside the app:

* **Windows**: WAM events appear in Event Viewer under **Applications and Services Logs → Microsoft → Windows → AAD → Operational**.
* **macOS**: Company Portal writes to the unified log. View it with `log show --predicate 'subsystem == "com.microsoft.CompanyPortalMac"' --last 1h` in Terminal.
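A sketch that reads either log and lists the `AADSTS` codes it mentions. The macOS command is the one above. Reading the Windows log with `wevtutil` under the channel name `Microsoft-Windows-AAD/Operational` is an assumption, and the helper names are hypothetical.

```python
import re
import subprocess
import sys


def broker_log_command(platform: str) -> list[str]:
    """Hypothetical helper: return the command that prints recent broker events."""
    if platform == "win32":
        # Assumed channel name; reads the 200 newest events as text.
        return ["wevtutil", "qe", "Microsoft-Windows-AAD/Operational",
                "/c:200", "/rd:true", "/f:text"]
    if platform == "darwin":
        return ["log", "show", "--predicate",
                'subsystem == "com.microsoft.CompanyPortalMac"', "--last", "1h"]
    raise ValueError("no OS identity broker on this platform")


def aadsts_codes(text: str) -> list[str]:
    """Hypothetical helper: return each distinct AADSTS code in the text, sorted."""
    return sorted(set(re.findall(r"AADSTS\d+", text)))


if __name__ == "__main__" and sys.platform in ("win32", "darwin"):
    result = subprocess.run(broker_log_command(sys.platform),
                            capture_output=True, text=True, errors="replace")
    print(aadsts_codes(result.stdout))
```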

The app's own log records when a brokered sign-in was attempted and the error it returned; see [User identity and local data](/docs/third-party/claude-desktop/data-storage#where-data-lives) for the log location.