# MCP, plugins, skills, and hooks
Source: https://claude.com/docs/third-party/claude-desktop/extensions

Choose how to provide connectors, plugins, skills, and hooks in Claude Desktop on 3P, control what users can add, and scan the skills and plugins that they add.

Claude Desktop on third-party (3P) supports [MCP connectors](/docs/connectors/getting-started), [skills](/docs/skills/overview), and [plugins](/docs/plugins/overview). As an administrator, you choose what your organization provides and [what users can add themselves](#controlling-user-extensions).

## Provide connectors and plugins

Find your goal in the first column:

| Your goal | Guide |
| - | - |
| Give users a connector | [Add a managed MCP server](/docs/third-party/claude-desktop/managed-mcp-servers), [set up its sign-in](/docs/third-party/claude-desktop/mcp-sign-in), and [allow MCP Apps](/docs/third-party/claude-desktop/managed-mcp-servers#mcp-apps) |
| Distribute plugins and skills | [Set up a plugin marketplace](/docs/third-party/claude-desktop/plugin-marketplaces) in git or [over HTTPS](/docs/third-party/claude-desktop/plugin-marketplaces#host-the-marketplace-over-https-instead-of-git) |
| Maintain a marketplace | [Set credentials](/docs/third-party/claude-desktop/plugin-marketplaces#marketplace-credentials), [roll out updates](/docs/third-party/claude-desktop/plugin-marketplaces#roll-out-marketplace-updates), [move to a new source](/docs/third-party/claude-desktop/plugin-marketplaces#move-a-marketplace-to-a-new-source), or [troubleshoot](/docs/third-party/claude-desktop/plugin-marketplaces#troubleshoot-a-git-marketplace-that-fails-to-load) |
| Distribute plugins without a git server or file host | [Deploy plugins from a directory](/docs/third-party/claude-desktop/organization-plugins) on each device |
| Control the connectors inside plugins | [Manage remote MCP servers in plugins](/docs/third-party/claude-desktop/plugin-mcp-servers) |
| Run your own hooks, or stop users' hooks | [Deploy and restrict hooks](/docs/third-party/claude-desktop/hooks) |

Managed MCP servers take precedence over your organization's plugins, and both take precedence over what users add.

In Claude Desktop 20.24353.0 or later, Claude Code 2.1.359 or later in a terminal also loads the user's skills and plugins from Claude Desktop when Claude Code uses the same model provider and account. Unless you use the Enterprise Admin Console, Claude Code can also load your remote managed MCP servers. To keep these skills, plugins, and servers out of the terminal, [add these keys to Claude Code managed settings](/docs/third-party/claude-desktop/code-managed-settings): `syncClaudeAiSkills` and `syncClaudeAiPlugins` set to `false`, and `disableClaudeAiConnectors` set to `true`.
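
This minimal sketch builds those three keys and prints them as JSON. It assumes that the keys sit at the top level of Claude Code managed settings. Merge the output into your existing settings instead of replacing them.

```python
import json

# Assumption: all three keys are top-level keys in Claude Code managed settings.
terminal_settings = {
    "syncClaudeAiSkills": False,
    "syncClaudeAiPlugins": False,
    # This key has the opposite polarity: True is the restrictive value.
    "disableClaudeAiConnectors": True,
}

print(json.dumps(terminal_settings, indent=2))
```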

## User extensions

Unless you [restrict them](#controlling-user-extensions), users can add these extensions in the app:

* **Plugins**: users install or upload plugins on the **Plugins** page. A plugin can bundle skills, hooks, slash commands, sub-agents, and [MCP servers](/docs/third-party/claude-desktop/plugin-mcp-servers).
* **Skills**: users create or upload skills, or ask Claude to save one. In Claude Desktop 19.39161.1 or later, they do so with **Create a plugin** and **Upload plugin** in the **Plugins** page's **Add** menu, which has no separate items for skills.
* **Local MCP servers**: users go to **Settings > Developer**. If that page is missing, they go to **Settings > Desktop app**, click **Manage** next to **Extensions**, and scroll to **Local MCP servers**.

Users can't add remote MCP servers from the app's settings or install desktop extension files (`.mcpb`). A plugin that a user installs [can still include remote servers](#restrict-mcp-servers). A Code session can also load the servers that a user defines in Claude Code's own configuration (`~/.claude.json`, a project's `.mcp.json`, or `claude mcp add`).

User-added extensions are stored in the user's [local data directory](/docs/third-party/claude-desktop/data-storage) and apply only to that device.

> [accordion] How user-added plugins and skills load
>
> * **Confirmation**: in the app, each time a user installs, uploads, or turns on a plugin that your organization didn't provide, Claude Desktop asks whether to continue, because the plugin may run code on the device.
>   * Claude Desktop doesn't ask when a session starts, when a plugin updates, or about a plugin that is already on.
>   * In Claude Desktop 20.10192.0 or later, it also doesn't ask about a plugin that starts nothing on the device by itself, such as a plugin that holds only remote MCP servers and skills that don't pre-approve tools with `allowed-tools`. If Claude Desktop can't tell what a plugin starts, for example because it can't read the plugin's files first, it asks.
>   * In Claude Desktop 20.3155, it doesn't ask about an uploaded plugin that holds only text and nothing that can run code or give Claude a tool.
>   * Your organization's plugins install and turn on without the question, with one exception in Claude Desktop 20.10192.0 or later. If the page of a plugin from your marketplace says **Only adds instructions for Claude**, but the files that Claude Desktop then downloads can do more, such as run code, Claude Desktop asks before it installs the plugin.
> * **Uploaded plugins**: an uploaded plugin loads in tasks, chats, scheduled tasks, and Code sessions, except where your organization's plugin of the same name loads. If a plugin uploaded with an earlier version of Claude Desktop loads in only one tab, have the user upload it again. Claude Desktop 20.10192.0 or later leaves symbolic links out of the plugins and skills that users upload, so an upload has to contain the files themselves.
> * **Earlier versions**: in Claude Desktop 20.10192.0 or later, each save of a skill or an uploaded plugin keeps the version that it replaces on the device, so that the user can go back to it with **Roll back** on the **Files** tab of the skill or plugin. Claude Desktop keeps up to 20 earlier versions of each skill or plugin, and fewer if they take up more than 1 GB (200 MB before Claude Desktop 20.24353.0). When the user deletes the skill or plugin, Claude Desktop deletes its earlier versions too.
> * **Marketplaces**: a marketplace that a user adds stays in the part of the app where they added it: **Code** or the rest of Claude Desktop. Plugins that the user installs from it in **Code** load only in Code sessions. In Claude Desktop 20.12914.0 or later, most plugins that the user installs from it outside **Code** also load in local Code sessions, including plugins that the user installed before the update. Claude Desktop keeps all of these plugins out of Code sessions if Claude Code's managed settings on the device or from the Enterprise Admin Console set `strictKnownMarketplaces` or `blockedMarketplaces`.
> * **Skills**: Claude Desktop keeps its own record of the skills each user creates or uploads, and it removes a skill folder that the record doesn't list. To deliver skills to users, [put them in a plugin](#provide-connectors-and-plugins).

## Controlling user extensions

To restrict what users add, set any of these keys to `false` in your managed configuration. Each defaults to `true`.

* **[`isLocalDevMcpEnabled`](/docs/third-party/claude-desktop/configuration#islocaldevmcpenabled)**: users can't add [local MCP servers](#restrict-mcp-servers) in **Settings**.
* **[`skillCreationEnabled`](/docs/third-party/claude-desktop/configuration#skillcreationenabled)**: users can't create or upload skills in the app, and Claude doesn't offer to create or update them. Existing skills keep working.
* **[`userPluginUploadsEnabled`](/docs/third-party/claude-desktop/configuration#userpluginuploadsenabled)**: users can't upload plugins or create them with Claude. Your organization's plugins and earlier uploads stay in place. In Claude Desktop 19.39161.0 or later, users still see **Upload plugin** and **Create a plugin**, because they add skills with these menu items. To hide both items, also set `skillCreationEnabled` to `false`.
* **[`userPluginMarketplacesEnabled`](/docs/third-party/claude-desktop/configuration#userpluginmarketplacesenabled)**: users can't add or use [their own marketplaces](#restrict-plugin-marketplaces) in the app.

Installed desktop extensions (`.mcpb`) don't load while [`isDesktopExtensionEnabled`](/docs/third-party/claude-desktop/configuration#isdesktopextensionenabled) is `false`, its default. For a complete example, see the [Locked down profile](/docs/third-party/claude-desktop/security-profiles#locked-down-profile).
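
This minimal sketch sets all four keys to `false` and prints them as JSON. It assumes that your managed configuration is JSON with these keys at the top level. An MDM profile may need a different encoding of the same values.

```python
import json

# Each key defaults to true, so each restriction needs an explicit false.
USER_EXTENSION_KEYS = (
    "isLocalDevMcpEnabled",
    "skillCreationEnabled",
    "userPluginUploadsEnabled",
    "userPluginMarketplacesEnabled",
)

# Assumption: the managed configuration is JSON with top-level keys.
managed_config = {key: False for key in USER_EXTENSION_KEYS}

print(json.dumps(managed_config, indent=2))
```

Remove a key from the tuple to leave that kind of extension open to users.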

### Restrict MCP servers

Setting `isLocalDevMcpEnabled` to `false` and leaving `isDesktopExtensionEnabled` unset restricts MCP servers to these:

* **Your servers**: the servers in `managedMcpServers`, and the servers of plugins in the [organization plugins directory](/docs/third-party/claude-desktop/organization-plugins), including local servers but not `.mcpb` or `.dxt` files.
* **In Code sessions, local servers of plugins that you require or install automatically** from `allowedPluginMarketplaces`, in Claude Desktop 20.24353.0 or later. To stop these servers, also set `isDesktopExtensionEnabled` to `false`. The **Allow desktop extensions** switch looks off while the key is unset, so turn the switch on and off again, and save your changes.
* **Remote servers that other installed plugins bundle**, whether the plugins come from your marketplaces or from users. To limit plugin-bundled servers to the ones that you name, set [`allowedPluginMcpServers`](/docs/third-party/claude-desktop/configuration#allowedpluginmcpservers) to a list of URL patterns. An empty list admits no plugin-bundled server.
* **In Code sessions, remote servers that users define in Claude Code's own configuration**. For the keys that stop them, see [Applied as managed policy](/docs/third-party/claude-desktop/code-keys#applied-as-managed-policy).

Unless [Claude Code's own managed settings](/docs/third-party/claude-desktop/code#interaction-with-claude-code%E2%80%99s-own-managed-settings) take precedence over the app's restrictions, setting `isLocalDevMcpEnabled` to `false` also stops the local MCP servers in user-added plugins and in marketplace plugins. The exception is that Code sessions can still start the servers of plugins that you require or install automatically. The setting doesn't stop the [hooks](/docs/third-party/claude-desktop/hooks) of these plugins or, in Code sessions, their language servers, which also run programs on the device.
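
This minimal sketch combines the three keys from this section into one restrictive fragment. It assumes a JSON managed configuration with top-level keys, and it uses an empty allowlist so that it doesn't depend on the URL pattern syntax.

```python
import json

# Assumption: the managed configuration is JSON with top-level keys.
mcp_restrictions = {
    # Users can't add local MCP servers.
    "isLocalDevMcpEnabled": False,
    # An explicit false, unlike an unset key, also stops the local servers of
    # required or automatically installed plugins in Code sessions.
    "isDesktopExtensionEnabled": False,
    # An empty list admits no plugin-bundled server.
    "allowedPluginMcpServers": [],
}

print(json.dumps(mcp_restrictions, indent=2))
```

This fragment doesn't cover hooks or language servers.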

In Claude Desktop 20.10192.0 or later, either of these settings keeps Claude Desktop from starting the servers that plugins bundle as `.mcpb` or `.dxt` files, in your organization's plugins too:

* **`isDesktopExtensionEnabled` set to `false`**: leaving the key unset doesn't stop plugins' files. In the [Enterprise Admin Console](/docs/third-party/claude-desktop/admin-console) and the [in-app configuration window](/docs/third-party/claude-desktop/in-app-configuration), the **Allow desktop extensions** switch looks off while the key is unset. To set the key to `false`, turn the switch on and off again, and save your changes.
* **[`isDesktopExtensionSignatureRequired`](/docs/third-party/claude-desktop/configuration#isdesktopextensionsignaturerequired) set to `true`**: this setting stops these files in plugins even when they are signed.

Before Claude Desktop 20.10192.0, the two desktop extension keys don't stop a plugin's `.mcpb` or `.dxt` files. For devices on those versions, use [`isLocalDevMcpEnabled`](/docs/third-party/claude-desktop/configuration#islocaldevmcpenabled) or [`allowedPluginMcpServers`](/docs/third-party/claude-desktop/configuration#allowedpluginmcpservers).
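
The rules for the two desktop extension keys can be sketched as a check for an audit script. The function name is hypothetical, and the sketch models only these two keys and the version cutoff.

```python
def desktop_keys_stop_bundled_files(desktop_version, config):
    """Hypothetical helper: do the two keys stop a plugin's .mcpb or .dxt files?"""
    if desktop_version < (20, 10192, 0):
        return False  # Earlier versions ignore both keys for plugins' files.
    # "is False" matters: an unset key returns None and doesn't stop the files.
    extensions_off = config.get("isDesktopExtensionEnabled") is False
    signature_required = config.get("isDesktopExtensionSignatureRequired") is True
    return extensions_off or signature_required


current = (20, 10192, 0)
print(desktop_keys_stop_bundled_files(current, {}))  # False
print(desktop_keys_stop_bundled_files(current, {"isDesktopExtensionEnabled": False}))  # True
```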

### Restrict plugin marketplaces

With `userPluginMarketplacesEnabled` set to `false`, Claude Desktop hides the marketplaces that your organization didn't [provision](/docs/third-party/claude-desktop/plugin-marketplaces), and neither installs nor loads their plugins. Installed plugins stay on the device and load again when you lift the setting. The organization plugins directory and uploaded plugins are unaffected.

* **Marketplaces registered from a terminal**: the app hides these too, including [Anthropic's official marketplace](https://code.claude.com/docs/en/plugins/anthropic-marketplaces). Provision that marketplace if users need it.
* **Code sessions**: in Claude Desktop 6.28899.2 or later, plugins in `.claude/skills` folders don't load, so their hooks and MCP servers don't run. Plain skills in those folders still load. The `/plugin-authoring` command is off.
* **Claude Code in a terminal**: the key doesn't apply, so set [marketplace restrictions in its managed settings](https://code.claude.com/docs/en/plugins/org#restrict-what-users-can-install). If you deploy Claude Code managed settings to the device, restrict marketplaces there too, because in Code sessions those settings can take precedence over the app's restrictions.

In Claude Desktop 20.24353.0 or later, you can also choose which marketplaces users can add. To do so, set `strictKnownMarketplaces` or `blockedMarketplaces` in the [Enterprise Admin Console's JSON](/docs/third-party/claude-desktop/admin-console-claude-code#add-claude-code-settings-as-json). Lists that you saved earlier apply too, so review them before your devices update.
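
This minimal sketch shows an allowlist with one marketplace. The entry shape (`source` and `repo`) is an assumption based on Claude Code's marketplace source format, and `example-org/plugins` is a hypothetical repository. Check the Claude Code settings reference before you deploy it.

```python
import json

claude_code_settings = {
    "strictKnownMarketplaces": [
        # Assumption: entries use Claude Code's marketplace source format.
        # "example-org/plugins" is a hypothetical repository.
        {"source": "github", "repo": "example-org/plugins"},
    ],
}

print(json.dumps(claude_code_settings, indent=2))
```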

### Allow hosts for user-added marketplaces

Users can add a marketplace outside **Code** on a device that runs Claude's virtual machine for tasks or for Chat's [advanced file analysis](/docs/third-party/claude-desktop/chat#advanced-file-analysis). To let them, add the marketplace's host, such as `github.com`, to [`allowedEgressHosts`](/docs/third-party/claude-desktop/configuration#allowedegresshosts). Claude Desktop fetches that marketplace, and each plugin that the user installs or updates from it, inside the sandbox of Claude's virtual machine, where `allowedEgressHosts` applies. In Claude Desktop 20.12914.0 or later, it can also fetch a plugin when the user opens the plugin's page or checks for updates. On a device that can't run the virtual machine, users can add a marketplace only in **Code**.

Also add any other host that serves a plugin's files or npm packages, such as `registry.npmjs.org`. Before Claude Desktop 19.28495.1, users can add a marketplace outside **Code** only on a device that runs tasks in the virtual machine.
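
This minimal sketch allows a marketplace on GitHub whose plugins install npm packages. It assumes that `allowedEgressHosts` accepts plain host names in a JSON list, and that these plugins need no other host.

```python
import json

# Assumption: entries are plain host names, and no other host serves plugin files.
egress_config = {
    "allowedEgressHosts": [
        "github.com",          # the marketplace's host
        "registry.npmjs.org",  # npm packages that come with the plugins
    ],
}

print(json.dumps(egress_config, indent=2))
```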

In Claude Desktop 20.24353.0 or later, users don't need these `allowedEgressHosts` entries in the two cases below. To keep users from adding marketplaces in these cases, set [`userPluginMarketplacesEnabled`](#restrict-plugin-marketplaces) to `false`.

* **A private GitHub repository**: if you set up the [local GitHub connector](/docs/third-party/claude-desktop/connectors-github#local-connector) for github.com or for your GitHub Enterprise server, a user can add a marketplace from a private repository on that server with **Connect GitHub**, even if `allowedEgressHosts` leaves the server out. A public repository on github.com still needs the entry, and so does a repository that the user opens with an access token.
* **A device whose only configuration is the local configuration file**, including a file that you copy to the device with a script: while `allowedEgressHosts` is unset, or holds only [entries for Web Fetch alone or for Code sessions alone](/docs/third-party/claude-desktop/web-tools#open-public-pages-or-package-sites), a user can add a marketplace from any public HTTPS address. Claude Desktop then allows the marketplace's host, the public hosts that the marketplace names for its plugins, and `registry.npmjs.org`, only for the commands that fetch the marketplace and its plugins. To keep these hosts closed, set `allowedEgressHosts` to an empty list (`[]`), which also [limits Code sessions](/docs/third-party/claude-desktop/web-tools#unset-allowlist-in-code-sessions).
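
In the second case, an unset `allowedEgressHosts` and an empty list have opposite effects. This minimal sketch shows the difference. The function name is hypothetical, and the sketch leaves out entries for Web Fetch alone or for Code sessions alone.

```python
def any_public_marketplace_allowed(local_config):
    """Hypothetical helper for a device with only a local configuration file.

    Simplification: entries for Web Fetch alone or for Code sessions alone
    aren't modeled.
    """
    if local_config.get("userPluginMarketplacesEnabled") is False:
        return False
    # Test for presence, not truthiness: an empty list is set, so it closes the hosts.
    return "allowedEgressHosts" not in local_config


print(any_public_marketplace_allowed({}))                          # True
print(any_public_marketplace_allowed({"allowedEgressHosts": []}))  # False
```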

> [!WARNING]
>
> Claude's [web fetch and shell commands](/docs/third-party/claude-desktop/web-tools#web-fetch) can also reach a host that you add for a marketplace or for a plugin's packages. When many organizations share that host, such as `registry.npmjs.org`, a command can send data to an account outside your organization.

> [accordion] Errors when a user adds a marketplace or plugin
>
> * **"Network access to “`<host>`” is blocked by egress settings."**: add the host that the message names to `allowedEgressHosts`.
> * **"`<plugin-name>` is installed, but some packages that come with it couldn’t be installed."**: check that `allowedEgressHosts` allows the download hosts in the plugin's lockfile.
> * **"Repository not found or not accessible."** or, before Claude Desktop 20.24353.0, **"This marketplace could not be accessed. Private repositories are only supported using the GitHub owner/repo format."**: the marketplace's host refused access, or the address is wrong. To give users the plugins of a private marketplace, add it to [`allowedPluginMarketplaces`](/docs/third-party/claude-desktop/plugin-marketplaces#configure-the-marketplace) with a [marketplace credential](/docs/third-party/claude-desktop/plugin-marketplaces#marketplace-credentials).

### Automatic plugin updates in local Code sessions

In Claude Desktop 7.37095.0 or later, Claude Code updates plugins in local Code sessions without asking or telling the user, if the plugin's marketplace has auto-update on. Claude Code doesn't update the marketplaces in `allowedPluginMarketplaces`, so a marketplace that you pinned stays at your pin. In Claude Desktop 20.24353.0 or later, auto-update is on by default for a marketplace in Claude Code's managed settings, unless you pin it to a commit. To turn it off for one marketplace, set `"autoUpdate": false` in that marketplace's entry.
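
This minimal sketch turns off auto-update for one marketplace. It assumes that the marketplace is an entry under `extraKnownMarketplaces` in Claude Code's managed settings, with Claude Code's marketplace source format. The names `example-marketplace` and `example-org/plugins` are hypothetical.

```python
import json

# Assumption: marketplaces live under "extraKnownMarketplaces" in this shape.
claude_code_settings = {
    "extraKnownMarketplaces": {
        "example-marketplace": {  # hypothetical marketplace name
            "source": {"source": "github", "repo": "example-org/plugins"},  # hypothetical repository
            "autoUpdate": False,  # turns off auto-update for this marketplace only
        },
    },
}

print(json.dumps(claude_code_settings, indent=2))
```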

To stop automatic plugin updates in local Code sessions, set one of the following keys. Each key also has another effect:

* **[`disableAutoUpdates`](/docs/third-party/claude-desktop/configuration#disableautoupdates) set to `true`** also stops Claude Desktop's own updates.
* **[`disableNonessentialTelemetry`](/docs/third-party/claude-desktop/configuration#disablenonessentialtelemetry) set to `true`** also stops product analytics and Claude Code's other nonessential requests to Anthropic. With a bootstrap server, this key is `true` by default. With the Enterprise Admin Console, turn on the **Block nonessential telemetry** switch on the **Telemetry & updates** page.
* **[`userPluginMarketplacesEnabled`](#controlling-user-extensions) set to `false`** also hides every marketplace that your organization didn't provision, and the app stops loading plugins from those marketplaces.

The [Restricted and Locked down profiles](/docs/third-party/claude-desktop/security-profiles) each set at least one of these keys. A key applies to Code sessions that start after it reaches the device, and a Code session that started earlier can still update plugins. A user can turn the updates back on by setting [`FORCE_AUTOUPDATE_PLUGINS`](https://code.claude.com/docs/en/env-vars) in their own Claude Code settings.

In Claude Desktop 20.12914.0 or later, a marketplace that a user adds outside **Code** has a **Sync automatically** switch. The switch is on by default in the window that adds a marketplace, and off for marketplaces that the user added before the update. While the switch is on, Claude Desktop updates the marketplace's plugins after each launch and then about once a day, without asking, and an update can bring new hooks and programs. Each of the three keys above also stops these updates. `DISABLE_AUTOUPDATER` doesn't stop them, and `FORCE_AUTOUPDATE_PLUGINS` doesn't turn them back on.
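
The two update paths react differently to the same settings, which this minimal sketch shows. The function names are hypothetical. The sketch assumes that the marketplace has auto-update on, that `1` turns on each environment variable, and that `config` already includes defaults such as the bootstrap server's.

```python
def desktop_keys_stop_updates(config):
    """Hypothetical helper: is any of the three Claude Desktop keys restrictive?"""
    return (
        config.get("disableAutoUpdates") is True
        or config.get("disableNonessentialTelemetry") is True
        or config.get("userPluginMarketplacesEnabled") is False
    )


def code_session_updates_run(config, env):
    """Hypothetical helper for local Code sessions, with marketplace auto-update on."""
    # Assumption: "1" is the value that turns each variable on.
    if env.get("FORCE_AUTOUPDATE_PLUGINS") == "1":
        return True  # The user's override wins.
    if env.get("DISABLE_AUTOUPDATER") == "1":
        return False
    return not desktop_keys_stop_updates(config)


def sync_updates_run(config, switch_on):
    """Hypothetical helper for Sync automatically, which ignores both variables."""
    return switch_on and not desktop_keys_stop_updates(config)


locked = {"disableAutoUpdates": True}
print(code_session_updates_run(locked, {"FORCE_AUTOUPDATE_PLUGINS": "1"}))  # True
print(sync_updates_run(locked, switch_on=True))                             # False
```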

> [accordion] Stop plugin updates without the other effects
>
> Set `DISABLE_AUTOUPDATER` to `1` in the `env` block of [Claude Code's managed settings](https://code.claude.com/docs/en/settings#settings-files). Where a user also runs Claude Code in a terminal on the device, this setting stops Claude Code's own updates and plugin updates in the terminal too. A user's `FORCE_AUTOUPDATE_PLUGINS` also overrides `DISABLE_AUTOUPDATER`.
>
> New managed settings can replace Claude Desktop's policy, including the sandbox, so follow [Add a key to Claude Code managed settings](/docs/third-party/claude-desktop/code-managed-settings).
>
> If your organization uses the Enterprise Admin Console and lets developers sign in from Claude Code, these managed settings make Claude Code in the terminal and in VS Code ignore your console settings on the device. In that case, use one of the Claude Desktop keys instead, or follow [Keep managed settings beside the console](/docs/third-party/claude-desktop/admin-console-claude-code-reference#keep-managed-settings-beside-the-console).
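
This minimal sketch adds `DISABLE_AUTOUPDATER` to existing Claude Code managed settings and keeps the other keys. The function name and the `EXAMPLE_VAR` entry are hypothetical, and the sketch assumes that `env` values are strings. For a device's first managed settings, follow the linked procedure, because new settings can replace Claude Desktop's policy.

```python
import copy
import json


def with_autoupdater_disabled(existing_settings):
    """Hypothetical helper: return a copy with DISABLE_AUTOUPDATER set."""
    settings = copy.deepcopy(existing_settings)
    # Assumption: values in the env block are strings.
    settings.setdefault("env", {})["DISABLE_AUTOUPDATER"] = "1"
    return settings


existing = {"env": {"EXAMPLE_VAR": "kept"}}  # hypothetical existing settings
updated = with_autoupdater_disabled(existing)
print(json.dumps(updated, indent=2))
```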

> [accordion] What updates, and which hosts Claude Code contacts
>
> * **Marketplaces**: [auto-update is on by default](https://code.claude.com/docs/en/plugins/loading#which-marketplaces-and-plugins-auto-update) for most of Anthropic's marketplaces and for Anthropic's list of plugins. In Claude Desktop 20.24353.0 or later, auto-update is also on by default for marketplaces that you add in Claude Code's managed settings, unless their `ref` is a full commit SHA. Auto-update is off by default for other marketplaces. Claude Desktop doesn't add Anthropic's marketplaces on a third-party install, but Claude Code adds the official marketplace when a user first starts Claude Code in a terminal on the device. A user can turn on auto-update for a marketplace, and so can Claude Code's managed settings or the settings of a repository that the user trusts.
> * **What an update brings**: the new version's hooks and MCP servers run, at the latest, when the user's next Code session starts. Claude Code also installs missing plugins that the new version depends on. A marketplace can also have Claude Code uninstall a plugin that it stops listing, which deletes the plugin's saved options and data folder.
> * **Network**: Claude Code fetches each marketplace from the marketplace's own host, with the user's Git credentials. A marketplace can name another host for a plugin's files, and Claude Code then fetches the files from that host. Claude Code fetches Anthropic's official marketplace from `downloads.claude.ai`, or from GitHub if that request fails, and reads Anthropic's list of plugins from `api.anthropic.com`. Claude Code makes these requests outside the sandbox, so [`allowedEgressHosts`](/docs/third-party/claude-desktop/configuration#allowedegresshosts) doesn't limit them.
> * **Sessions in which Claude Code makes no updates**:
>   * Tasks and Chat conversations
>   * All Code sessions when `inferenceGatewayAuthScheme` is `x-api-key`
>   * Code sessions on an SSH host or in WSL before Claude Desktop 20.3155.0 (before 19.39161.0 with the [Enterprise Admin Console](/docs/third-party/claude-desktop/admin-console))
>   * Code sessions that [your organization's launcher](/docs/third-party/claude-desktop/code-launcher) starts, when the launcher passes on the environment variables that it receives
>
>   `FORCE_AUTOUPDATE_PLUGINS` turns the updates on in these Code sessions too. A plugin that a local Code session updated can still reach an SSH host, because Claude Desktop copies the device's enabled plugins to the host when an SSH session starts.
> * **SSH hosts and WSL**: in Claude Desktop 20.3155.0 or later, or 19.39161.0 or later with the Enterprise Admin Console, Claude Code also updates the plugins that are installed on a Linux or macOS SSH host, or in WSL, with their hooks, without asking the user. The three Claude Desktop keys that stop these updates in local Code sessions stop them there too, but `DISABLE_AUTOUPDATER` in a device's managed settings doesn't. To stop them on one host, set `DISABLE_AUTOUPDATER` to `1` in the `env` block of Claude Code's managed settings on the host. If these are the host's first managed settings, also set `parentSettingsBehavior` to `"merge"` in them, or they replace the [policy that Claude Desktop supplies](/docs/third-party/claude-desktop/ssh-policy#managed-configuration-on-the-remote-host).
> * **Restrictions that stop updates on SSH hosts and in WSL**: Claude Desktop doesn't turn on these updates under restrictions such as `allowedWorkspaceFolders`, `blockReadsOutsideWorkingDirectories`, `allowedPluginMcpServers`, or `isLocalDevMcpEnabled` set to `false`.
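
This minimal sketch shows the first managed settings for one SSH host on which you want to stop plugin updates. It assumes that `parentSettingsBehavior` is a top-level key and that `env` values are strings.

```python
import json

host_managed_settings = {
    # Assumption: top-level key. Without it, the host's first managed settings
    # replace the policy that Claude Desktop supplies.
    "parentSettingsBehavior": "merge",
    # This has to be set on the host. The device's value doesn't stop updates there.
    "env": {"DISABLE_AUTOUPDATER": "1"},  # assumption: string value
}

print(json.dumps(host_managed_settings, indent=2))
```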

## Skill scanning

Skill scanning checks the [skills](/docs/skills/overview) that users create or upload in the app. In Claude Desktop 20.10192.0 or later, it also checks the plugins that users upload. A scan looks for signs that a skill or plugin is malicious, such as hidden code execution, credential exposure, or data exfiltration. Scanning is off until you turn it on.

With scanning on, a scan starts each time a user creates, uploads, or edits a skill or a plugin in the app, or has Claude save one. The user can't use the new version until the scan finishes, and the app blocks a version that fails the scan. Until the new version passes the scan, the version that the user had before stays in use. Before Claude Desktop 20.12914.0, this applies only to plugins, and the earlier version of a skill goes out of use as soon as the user saves the new one.

### Turn on skill scanning

With scanning on, Claude Desktop refuses skills and uploaded plugins that are outside the [size and file type limits](#size-and-file-type-limits-for-skills). It also [changes some characters](#changes-to-skill-files-after-a-scan) in the skills and plugins that it accepts, which can break them.

> [tab] Enterprise Admin Console
>
> 1. In **Organization settings**, go to the **Capabilities** page under **Desktop 3P**.
> 2. Under **General restrictions**, turn on the **Skill and plugin security scanning** switch.
> 3. Click **Save changes**.
>
> A [group's permission policy](/docs/third-party/claude-desktop/admin-console#per-group-permission-policies) has the same switch, and its setting overrides the organization's setting for that group. Changes take effect at the app's next [configuration check](/docs/third-party/claude-desktop/admin-console#configuration-updates), without a relaunch.

> [tab] MDM or bootstrap server
>
> Set [`skillScanningEnabled`](/docs/third-party/claude-desktop/configuration#skillscanningenabled) to `true` in the [MDM profile](/docs/third-party/claude-desktop/mdm) or the [bootstrap response](/docs/third-party/claude-desktop/bootstrap). A device that the console or a bootstrap server manages [ignores](/docs/third-party/claude-desktop/admin-console-migration#which-settings-apply-on-a-device-with-a-managed-profile) the MDM profile's value for this setting. Changes take effect at the app's next configuration check, without a relaunch.

> [tab] In-app configuration
>
> Turn on the **Skill and plugin security scanning** switch under **Capabilities** in the [in-app configuration window](/docs/third-party/claude-desktop/in-app-configuration), then click **Apply Changes**. The change takes effect after the app relaunches. Before Claude Desktop 20.10192.0, the switch is named **Scan user-created skills**.
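
For a bootstrap server, this minimal sketch prints the key that turns on scanning.

```python
import json

# Scanning is off until this key is true.
scanning_config = {"skillScanningEnabled": True}

print(json.dumps(scanning_config))  # {"skillScanningEnabled": true}
```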

### How a scan works

The app sends the text of the files in the skill or plugin to a Claude model on your organization's own inference provider, using the same credential that the user's sessions use. Your organization pays its inference provider for scans. A scan's tokens count toward the user's [token limit](/docs/third-party/claude-desktop/configuration#inferencemaxtokensperwindow). In Claude Desktop 20.12914.0 or later, while `skillScanningEnabled` is `true`, Claude also doesn't save a [memory note](/docs/third-party/claude-desktop/data-storage#memory) that a model couldn't check.

A scan ends in one of these results:

* **Pass**: the user can use the skill or plugin.
* **Caution**: the scan found something that could be unsafe but couldn't confirm that the skill or plugin is unsafe. In Claude Desktop 20.3155.0 or later, this result also applies when the skill or plugin contains certain [files that the scan can't open](#files-that-the-scan-can%E2%80%99t-open), such as programs. The user can use the skill or plugin.
* **Blocked**: the version that the user saved failed the scan, and the user can't use that version. The user can correct the skill or plugin and upload it again, which starts a new scan.
* **Not reviewed**: the scan didn't produce a result, and the user can't use the version that they saved. This happens, for example, when the provider returns an error or the user is over their token limit. Once the cause is fixed, the user can click **Retry** on the page of the skill or plugin. In Claude Desktop 20.12914.0 or later, Claude Desktop also repeats the scan by itself when the user opens the list of skills or plugins, after a wait that grows from 10 minutes to a day.
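
This minimal sketch shows which version is in use after a user edits an existing skill or plugin. The function name and the lowercase result labels are hypothetical, and `pending` stands for a scan that hasn't finished.

```python
def version_in_use(kind, scan_result, desktop_version):
    """Hypothetical helper: return "new", "earlier", or None after an edit.

    The result labels are illustrative: pass, caution, blocked,
    not_reviewed, and pending.
    """
    if scan_result in ("pass", "caution"):
        return "new"  # Both results let the user use the saved version.
    if kind == "skill" and desktop_version < (20, 12914, 0):
        return None  # The earlier skill version went out of use on save.
    return "earlier"


print(version_in_use("skill", "caution", (20, 12914, 0)))  # new
print(version_in_use("skill", "blocked", (20, 12914, 0)))  # earlier
print(version_in_use("skill", "blocked", (20, 10192, 0)))  # None
```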

In Claude Desktop 20.24353.0 or later, you can allow a blocked skill or plugin if its page has the **Copy fingerprint for your admin** button. Read its files first. Then have the user click the button, and add the fingerprint to `skillScanningAllowedFingerprints`. If an earlier version of Claude Desktop blocked the skill or plugin, the user must upload it again first. Turning scanning off doesn't unblock a skill or plugin. However, while scanning is off, a user who uploads a **Blocked** or **Not reviewed** skill or plugin again, or edits such a skill, can use it, because the app no longer scans it.
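
This minimal sketch adds a reviewed fingerprint to the key while scanning stays on. It assumes that `skillScanningAllowedFingerprints` is a list of strings. The function name is hypothetical, and the fingerprint is a placeholder for the value that the user copies.

```python
import json


def allow_fingerprint(config, fingerprint):
    """Hypothetical helper: add a reviewed fingerprint without duplicates."""
    # Assumption: the key holds a list of strings.
    allowed = config.setdefault("skillScanningAllowedFingerprints", [])
    if fingerprint not in allowed:
        allowed.append(fingerprint)
    return config


config = {"skillScanningEnabled": True}
allow_fingerprint(config, "<fingerprint copied by the user>")  # placeholder value
print(json.dumps(config, indent=2))
```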

> [accordion] Which model runs a scan
>
> How well a scan detects a malicious skill or plugin depends on the model that runs it. From your [model list](/docs/third-party/claude-desktop/models#model-list-and-default-model), Claude Desktop prefers Opus, then Sonnet, then Haiku, then another model. A skill with a text file over 100 KB, or a skill or plugin with over 400 KB of text in total, is scanned by one of the [models that allow larger skills](#models-that-allow-larger-skills). In Claude Desktop 20.12914.0 or later, if your model list has no such model, the usual model scans the plugin in parts.
>
> If your model IDs don't contain "opus", "sonnet", or "haiku", set `anthropicFamilyTier` to one of those values on the `inferenceModels` entry that should run scans. `anthropicFamilyTier` also makes that model [stand in for its tier](/docs/third-party/claude-desktop/configuration#inferencemodels) in tasks and Code sessions.
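
The model choice for Claude Desktop 20.12914.0 or later can be sketched as follows. The function names and the gateway aliases are hypothetical. Sizes are in KB.

```python
TIERS = ("opus", "sonnet", "haiku")
LARGE_MODELS = (
    "claude-opus-5-6", "claude-opus-5-5", "claude-sonnet-5-6", "claude-sonnet-5-5",
)


def usual_model(models):
    """Hypothetical helper: prefer Opus, then Sonnet, then Haiku, then another model."""
    for tier in TIERS:
        for model in models:
            # "name" holds the model ID.
            if model.get("anthropicFamilyTier") == tier or tier in model["name"]:
                return model["name"]
    return "another model"


def scan_model(models, kind, largest_file, total_text):
    """Hypothetical helper: sizes are in KB."""
    is_large = total_text > 400 or (kind == "skill" and largest_file > 100)
    if not is_large:
        return usual_model(models)
    for target in LARGE_MODELS:
        for model in models:
            if model.get("behavesAs") == target or target in model["name"]:
                return model["name"]
    # No model allows larger skills: the usual model scans a plugin in parts,
    # and the size limits refuse a skill.
    return usual_model(models) if kind == "plugin" else None


models = [  # hypothetical gateway aliases
    {"name": "gateway-alias-a", "anthropicFamilyTier": "opus"},
    {"name": "gateway-alias-b", "behavesAs": "claude-sonnet-5-5"},
]
print(scan_model(models, "skill", 20, 50))    # gateway-alias-a
print(scan_model(models, "skill", 150, 200))  # gateway-alias-b
```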

### Collect scan results

The Enterprise Admin Console doesn't show scan results. To collect them, set [`otlpEndpoint`](/docs/third-party/claude-desktop/configuration#otlpendpoint). Claude Desktop then sends scan records to your own [OpenTelemetry collector](/docs/third-party/claude-desktop/telemetry-export) as log records whose body is `custom3p_skill_scan_completed` for a skill. In Claude Desktop 20.10192.0 or later, the body is `custom3p_plugin_scan_completed` for a plugin. Claude Desktop sends no scan records while [`otlpDesktopLogLevel`](/docs/third-party/claude-desktop/configuration#otlpdesktoploglevel) is `off`.

A scan record identifies the user and includes the name of the skill or plugin, the result, and the model's summary when there is one. The summary can quote the skill or plugin, and Claude Desktop sends it even when [content capture](/docs/third-party/claude-desktop/telemetry-export#content-capture) is off. To keep the summary out of your backend, drop the `scan_summary` attribute in the collector.
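
One way to drop the attribute is the OpenTelemetry Collector's `attributes` processor. This minimal sketch prints the processor and its place in the logs pipeline, for you to merge into the collector configuration. It assumes that your collector distribution includes that processor and that `scan_summary` is a log record attribute. The `drop_scan_summary` suffix is a hypothetical name.

```python
import json

PROCESSOR = "attributes/drop_scan_summary"  # the suffix is a hypothetical name

collector_fragment = {
    "processors": {
        # Assumption: scan_summary is an attribute on the log record.
        PROCESSOR: {"actions": [{"key": "scan_summary", "action": "delete"}]},
    },
    # A processor runs only if a pipeline lists it. Receivers, exporters, and
    # your existing processors are left out of this fragment.
    "service": {"pipelines": {"logs": {"processors": [PROCESSOR]}}},
}

print(json.dumps(collector_fragment, indent=2))
```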

### Size and file type limits for skills

While skill scanning is on, Claude Desktop doesn't save a skill that contains any of these:

* More than 1 MB of text, if your model list has a [model that allows larger skills](#models-that-allow-larger-skills) under a recognized ID
* A text file over 100 KB, or more than 400 KB of text, with any other model list
* A file of an unknown kind that isn't UTF-8 text
* A `.zip` file inside the upload. Before Claude Desktop 20.10192.0, also a `.so`, `.pyc`, `.pyo`, or `.node` file
* A `.git` folder. Before Claude Desktop 20.24353.0, also any other version-control, build, or dependency folder, such as `dist`, `node_modules`, or `.venv`

In Claude Desktop 20.10192.0 or later, the app also doesn't save an uploaded plugin that contains any of these:

* More than 3.2 MB of text. Before Claude Desktop 20.12914.0, the limit is 1 MB, or 400 KB if your model list has no [model that allows larger skills](#models-that-allow-larger-skills).
* A text file of about 1 MB or more, or of about 400 KB or more if your model list has no model that allows larger skills
* A file of an unknown kind that isn't UTF-8 text
* A `.zip` file inside the upload, or a `.git` folder
* A file that the scan doesn't read, if `plugin.json` names it as something that Claude Code loads, such as hooks
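
The two text limits for plugins depend on the app version and on your model list. This sketch restates them as a lookup. The helper names are hypothetical, 1 KB as 1,000 bytes is an assumption, and the per-file limit is approximate.

```python
KB = 1000  # Assumption: decimal units.
MB = 1000 * KB


def parse_version(text: str) -> tuple:
    """Hypothetical helper: turn "20.12914.0" into (20, 12914, 0)."""
    return tuple(int(part) for part in text.split("."))


def plugin_text_limits(version: str, larger_model: bool):
    """Hypothetical helper: return (approximate per-file, total) in bytes."""
    parsed = parse_version(version)
    if parsed < (20, 10192, 0):
        return None  # These versions don't scan uploaded plugins.
    per_file = MB if larger_model else 400 * KB
    # Before 20.12914.0, the total limit is the same 1 MB or 400 KB figure.
    total = 3200 * KB if parsed >= (20, 12914, 0) else per_file
    return per_file, total


print(plugin_text_limits("20.12914.0", larger_model=False))  # (400000, 3200000)
print(plugin_text_limits("20.10192.0", larger_model=True))  # (1000000, 1000000)
```

Compare versions as numbers. As text, `20.3155.0` sorts after `20.10192.0`, although it is the earlier version.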

The limits don't apply to [files that a scan skips](#what-skill-scanning-doesn%E2%80%99t-cover), such as PNG and JPEG images and PDFs. When the app refuses a skill or plugin, it tells the user why and sends no scan record. Before Claude Desktop 18.35363.0, the skill limits are 100 KB per text file and 400 KB of text in total for every model list.

> [accordion] Models that allow larger skills
>
> Claude Desktop prefers these models for a larger skill, in this order: Claude Opus 5.6, Claude Opus 5.5, Claude Sonnet 5.6, and Claude Sonnet 5.5. Before Claude Desktop 19.56994.0, only Claude Opus 5.5 and Claude Sonnet 5.5 allow larger skills.
>
> To get the 1 MB limit, use a model ID in a form that providers use, such as `claude-opus-5-5` or `us.anthropic.claude-sonnet-5-5`. For another ID that routes to one of these models, such as a gateway alias or an Amazon Bedrock application inference profile ARN, set `behavesAs` on the `inferenceModels` entry for that ID. Use the matching value: `claude-opus-5-6`, `claude-opus-5-5`, `claude-sonnet-5-6`, or `claude-sonnet-5-5`. `behavesAs` also changes [how sessions on that ID behave](/docs/third-party/claude-desktop/models#map-an-unrecognized-model-id-to-a-claude-model). `anthropicFamilyTier` doesn't change the size limits.
>
> To check which limits apply on a device that has scanning on, go to **Help > Troubleshooting > Generate Diagnostic Report**, click **Export to file**, and open `skills.txt` in the saved `.zip` file. The line that starts with `Scan size limits in force:` gives both limits in bytes.
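
This sketch maps a gateway alias with `behavesAs` and then reads the limits line from an exported diagnostic report, so that you can confirm the change on a device. The alias `corp-large-context` and the helper `limits_line` are hypothetical, the `name` key is an assumption, and the sample report holds placeholder text instead of a real line.

```python
import io
import json
import zipfile
from typing import Optional

# Hypothetical alias. The "name" key is an assumption.
entry = {"name": "corp-large-context", "behavesAs": "claude-sonnet-5-5"}
print(json.dumps({"inferenceModels": [entry]}, indent=2))

PREFIX = "Scan size limits in force:"


def limits_line(report) -> Optional[str]:
    """Hypothetical helper: return the limits line from skills.txt, if any."""
    with zipfile.ZipFile(report) as archive:
        for name in archive.namelist():
            # Accept skills.txt at the top level or inside a folder.
            if name.rsplit("/", 1)[-1] != "skills.txt":
                continue
            text = archive.read(name).decode("utf-8", errors="replace")
            for line in text.splitlines():
                if line.startswith(PREFIX):
                    return line
    return None


# Placeholder report built in memory. Pass the path of your .zip file instead.
sample = io.BytesIO()
with zipfile.ZipFile(sample, "w") as archive:
    archive.writestr("skills.txt", f"other line\n{PREFIX} placeholder\n")

found = limits_line(sample)
print(found)
```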

> [accordion] Cost and context window for larger skills
>
> * **Cost**: each save starts a new scan, and one scan of a 1 MB skill or plugin can use several hundred thousand input tokens. Claude Desktop 20.12914.0 or later scans a longer plugin in parts, with at least one request for each part.
> * **Context window**: a 1 MB skill or plugin can be longer than 200K tokens, so its scan relies on the model's 1M-token context window. If your provider or your gateway rejects requests of that length, the scan fails and the skill or plugin shows **Not reviewed**. **Retry** fails in the same way. Before Claude Desktop 20.10192.0, the user then can't go back to the earlier version of a skill that they edited.
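
A rough estimate shows why a 1 MB skill can exceed 200K tokens. This sketch uses about 2.5 bytes per token, because 1M tokens is roughly 2.5M Unicode characters on the current tokenizer. It counts one byte per character, uses decimal units, and ignores the scan's own instructions. The real ratio depends on the model and on the text. The helper `estimated_tokens` is hypothetical.

```python
WINDOW = 200_000  # For example, a provider that rejects requests over 200K tokens.


def estimated_tokens(size_bytes: int, bytes_per_token: float) -> int:
    """Hypothetical helper: divide size by a bytes-per-token ratio."""
    return int(size_bytes / bytes_per_token)


ratio = 2.5  # Roughly 2.5M characters in 1M tokens.
for size in (400_000, 1_000_000):
    tokens = estimated_tokens(size, ratio)
    verdict = "over" if tokens > WINDOW else "within"
    print(f"{size} bytes at {ratio} bytes/token: {tokens} tokens, {verdict} 200K")
```

At this ratio, 400 KB is about 160K tokens, and 1 MB is about 400K tokens.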

> [accordion] Keep the smaller size limits
>
> You can keep the 100 KB and 400 KB limits for skills and have plugins scanned in parts under 400 KB, for example because your provider rejects requests over 200K tokens. To do so, set `supports1m` to `false` on each Claude Opus 5.5 and Claude Sonnet 5.5 entry in [`inferenceModels`](/docs/third-party/claude-desktop/configuration#inferencemodels). Claude Desktop 19.56994.0 or later also allows larger skills on Claude Opus 5.6 and Claude Sonnet 5.6, so set it on those entries too before computers update to that version. Users' sessions and the model picker behave as if the entry didn't set `supports1m`.
>
> If you use [model discovery](/docs/third-party/claude-desktop/models#model-list-and-default-model), first list every model that you offer in `inferenceModels`. With a gateway, you can instead have the gateway return `supports_1m: false` for Claude Opus 5.5, Claude Sonnet 5.5, Claude Opus 5.6, and Claude Sonnet 5.6 in its [model list](/docs/third-party/claude-desktop/gateway#models).
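
If you generate your configuration, a minimal sketch of the `supports1m` change could look like this. Each entry is an object whose `name` key holds the model ID, and the sketch looks for text such as `opus-5-5` in that ID. The helper `keep_smaller_limits` and the `corp-` ID are hypothetical.

```python
import json

# These fragments identify the four models in an ID.
LARGER = ("opus-5-5", "sonnet-5-5", "opus-5-6", "sonnet-5-6")


def keep_smaller_limits(models: list) -> list:
    """Hypothetical helper: copy entries and set supports1m where needed."""
    updated = []
    for original in models:
        entry = dict(original)
        # The "name" key holds the model ID.
        if any(fragment in entry["name"] for fragment in LARGER):
            entry["supports1m"] = False
        updated.append(entry)
    return updated


models = keep_smaller_limits([
    {"name": "claude-opus-5-5"},
    {"name": "claude-sonnet-5-6"},
    {"name": "corp-small-model"},  # hypothetical, left unchanged
])
print(json.dumps({"inferenceModels": models}, indent=2))
```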

### Changes to skill files after a scan

When a skill or plugin gets a **Pass** or **Caution** result, Claude Desktop changes some characters in its text files. For example, it converts Windows line endings to Unix line endings, replaces curly quotes and no-break spaces, and removes most invisible and control characters. The app doesn't tell the user or the administrator about the changes, and it doesn't keep a copy of the original files.

* **Why files change**: the model that runs a scan doesn't see some characters, but a program that runs the file acts on every character. Claude Desktop removes or replaces these characters before it sends the text to the model, and then saves the same text.
* **What stays the same**: file names and the [files that a scan skips](#what-skill-scanning-doesn%E2%80%99t-cover) don't change. A skill or plugin saved before you turned on scanning doesn't change until the user saves it again.

The changes can break a skill or plugin, such as one with a Windows batch file, a signed or hashed file, or a reference to a file name that contains a curly quote. You can't exempt a skill or plugin from these changes, and turning scanning off doesn't restore the original files. While scanning is off, a user can upload their own copy of the skill or plugin again, and Claude Desktop saves it unchanged.
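
This minimal sketch shows why a hashed file breaks: the conversion of line endings alone changes the bytes, so a hash that was recorded earlier no longer matches. The batch file content and the helper `matches` are hypothetical, and SHA-256 is an assumed choice of hash.

```python
import hashlib


def matches(data: bytes, expected: str) -> bool:
    """Hypothetical helper: compare data with a recorded SHA-256 digest."""
    return hashlib.sha256(data).hexdigest() == expected


# Hypothetical Windows batch file and the digest recorded before the upload.
original = b"@echo off\r\necho done\r\n"
recorded = hashlib.sha256(original).hexdigest()

# The same file after Windows line endings become Unix line endings.
saved = original.replace(b"\r\n", b"\n")

print(matches(original, recorded))  # True
print(matches(saved, recorded))  # False
```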

To give users a skill that depends on these characters, [deliver it in a plugin](#provide-connectors-and-plugins) from your marketplace or your organization plugins directory. Claude Desktop doesn't scan these plugins or change their files, so review the skill's files yourself first.

### Files that the scan can't open

In Claude Desktop 20.3155.0 or later, the app saves a skill that contains compiled programs, Office files (Word, Excel, or PowerPoint), databases, or archives such as `.tar.gz`. In Claude Desktop 20.10192.0 or later, this also applies to an uploaded plugin. The scan can't open these files, so the model that runs the scan sees at most their names. The contents of these files go unchecked, and Claude can run a program among them in a session.

If the rest of the skill or plugin passes, the kind of file decides the result:

* **Programs, compiled libraries, archives, and Office files that can hold macros, such as `.docm`**: the skill or plugin gets the result **Caution**. In the scan record, the summary then begins with "The scan couldn’t open every file."
* **Other Office files (such as `.docx`), databases, and media files (such as `.webp`)**: in Claude Desktop 20.10192.0 or later, the skill or plugin gets the result **Pass** only if the file begins the way files of its type begin. Before that version, the skill gets the result **Caution**.

Before Claude Desktop 20.3155.0, the app doesn't save a skill that contains any of these files.
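
These rules can be sketched as a lookup for one such file in a skill that otherwise passes. The extension sets are small samples, the helper names are hypothetical, and the file signatures are the sketch's own samples. For a mismatch, the sketch returns `Not Pass` and doesn't guess the exact result.

```python
CAUTION = {".exe", ".gz", ".docm"}  # Sample: program, archive, macro-capable file.


def header_matches(suffix: str, data: bytes) -> bool:
    """Hypothetical helper: check that a file begins as a file of its type does."""
    if suffix == ".docx":
        return data.startswith(b"PK\x03\x04")  # A .docx file is a ZIP container.
    if suffix == ".webp":
        return data[:4] == b"RIFF" and data[8:12] == b"WEBP"
    if suffix == ".sqlite":
        return data.startswith(b"SQLite format 3\x00")
    raise ValueError(f"no sample rule for {suffix}")


def skill_result(suffix: str, data: bytes, version: tuple) -> str:
    """Hypothetical helper: result for a skill whose other files pass."""
    if version < (20, 3155, 0):
        return "Not saved"
    if suffix in CAUTION or version < (20, 10192, 0):
        return "Caution"
    return "Pass" if header_matches(suffix, data) else "Not Pass"


print(skill_result(".docx", b"PK\x03\x04", (20, 10192, 0)))  # Pass
print(skill_result(".docx", b"#!/bin/sh", (20, 10192, 0)))  # Not Pass
print(skill_result(".docm", b"PK\x03\x04", (20, 10192, 0)))  # Caution
```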

### What skill scanning doesn't cover

The app doesn't scan these:

* Plugins from marketplaces and from your organization plugins directory, or the skills inside them. You can [stop users from adding their own marketplaces](#controlling-user-extensions). Before Claude Desktop 20.10192.0, the app doesn't scan uploaded plugins either.
* Skills and plugins that users saved before you turned on scanning. The app scans such a skill or plugin the next time the user saves it, but not when the user goes back to an earlier version with **Roll back**.
* Changes that someone makes directly to the files of a skill or plugin on disk.
* Files that the scan skips because of their file names, for example PNG and JPEG images, PDFs, and dependency lock files such as `package-lock.json`. In a skill, the scan doesn't look at what is in these files, so it doesn't read a script that is saved as `logo.png`. In a plugin, the scan reads an image or a PDF only if the file holds plain text.
* What is in the [files that the scan can't open](#files-that-the-scan-can%E2%80%99t-open), such as compiled programs and Office files.
* Skills that aren't saved in the app at all, for example [Claude Code skills](https://code.claude.com/docs/en/skills) in `.claude/skills` folders on the device. A [Code session](/docs/third-party/claude-desktop/code) in Claude Desktop loads those skills too.
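
If you review a skill yourself, you can look for files that a scan would skip by name but that hold something else, such as a script saved as `logo.png`. This minimal sketch compares the first bytes of each image or PDF with the usual signature for its extension. The helper `mislabeled_files` and the sample files are hypothetical, and the check isn't part of Claude Desktop.

```python
import tempfile
from pathlib import Path

# Usual leading bytes for each format.
SIGNATURES = {
    ".png": b"\x89PNG\r\n\x1a\n",
    ".jpg": b"\xff\xd8\xff",
    ".jpeg": b"\xff\xd8\xff",
    ".pdf": b"%PDF-",
}


def mislabeled_files(root: Path) -> list:
    """Hypothetical helper: files whose first bytes don't fit the extension."""
    found = []
    for path in sorted(root.rglob("*")):
        signature = SIGNATURES.get(path.suffix.lower())
        if signature is None or not path.is_file():
            continue
        with path.open("rb") as handle:
            if handle.read(len(signature)) != signature:
                found.append(path.relative_to(root).as_posix())
    return found


# Hypothetical skill folder with one disguised script and one PNG header.
with tempfile.TemporaryDirectory() as tmp:
    skill = Path(tmp)
    (skill / "logo.png").write_bytes(b"#!/bin/sh\necho hello\n")
    (skill / "icon.png").write_bytes(SIGNATURES[".png"] + b"\x00")
    suspects = mislabeled_files(skill)

print(suspects)  # ['logo.png']
```

A matching signature shows only how the file begins, so other content can still follow it.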

A **Pass** result means that the scan found no sign that the skill or plugin is malicious. It isn't a guarantee that the skill or plugin is safe. A program can also interpret a file differently than the model did during the scan.