# Features
Source: https://claude.com/docs/third-party/claude-desktop/feature-matrix

Feature comparison between Claude Enterprise and Claude Desktop on third-party (3P)

Claude Desktop on third-party (3P) is a deployment mode of Claude Desktop that routes all model inference through [a provider you configure](/docs/third-party/claude-desktop/overview). Pricing is based on token consumption and billed by your cloud provider, with no seat licensing.
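
The following minimal sketch shows how token-based pricing differs from seat licensing: cost follows usage, so a user who sends nothing adds nothing. It assumes a provider that charges separate per-million rates for input and output tokens. The rates, user names, token counts, and `token_cost` helper are hypothetical, so check your provider's price list for real values.

```python
from decimal import Decimal

TOKENS_PER_MILLION = Decimal(1_000_000)

# Hypothetical rates per million tokens, not real provider prices.
INPUT_RATE = Decimal("2.00")
OUTPUT_RATE = Decimal("10.00")


def token_cost(input_tokens: int, output_tokens: int) -> Decimal:
    """Hypothetical helper: cost of the given usage, with no per-seat fee."""
    weighted = input_tokens * INPUT_RATE + output_tokens * OUTPUT_RATE
    return weighted / TOKENS_PER_MILLION


# Hypothetical usage per user: (input tokens, output tokens).
usage = {
    "active_user": (2_000_000, 500_000),
    "idle_user": (0, 0),
}

total = sum(token_cost(i, o) for i, o in usage.values())
print(f"{total:.2f}")  # 9.00
```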

## Key differences from Claude Enterprise

The Claude Enterprise features in this table are enduring differences between Claude Enterprise and Claude Desktop on 3P. Anthropic doesn't have the technical ability to bring these features to Claude Desktop on 3P based on its local and third-party [architecture](/docs/third-party/claude-desktop/overview#architecture).

| Feature | Claude Enterprise | Claude Desktop on 3P |
| - | :-: | :-: |
| [Connect to your cloud provider for inference](/docs/third-party/claude-desktop/configuration#connection) | No | **Yes** |
| [Data residency in multiple regions](/docs/third-party/claude-desktop/overview#data-residency-and-international-deployment) | No | **Yes** |
| [Conversation history stored on device](/docs/third-party/claude-desktop/data-storage#where-data-lives) | No | **Yes** |
| Mobile and claude.ai web-based access | **Yes** | No |
| Sessions in Anthropic's cloud | **Yes** | No |
| Sharing between users | **Yes** | No |
| Voice mode | **Yes** | No |
| [Claude Tag](/docs/claude-tag/overview) | **Yes** | No |
| Claude Security | **Yes** | Only as a [plugin](https://code.claude.com/docs/en/claude-security) in the Code tab |

## Features in Claude Desktop on 3P

Some features have limits or need setup, described in [Good to know about Claude Desktop on 3P](#good-to-know-about-claude-desktop-on-3p).

You administer Claude Desktop on 3P from the web-based [admin console](/docs/third-party/claude-desktop/admin-console). You can also configure it through [MDM](/docs/third-party/claude-desktop/mdm) or a [bootstrap server](/docs/third-party/claude-desktop/bootstrap).
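
As a minimal sketch of keeping settings consistent across configuration channels, the following script serializes one set of values in two formats. The key `skipApprovalsEnabled` comes from this page. It is a boolean key. On Linux, the key goes alongside your other settings in `/etc/claude-desktop/managed-settings.json`. On macOS, the key goes in the `com.anthropic.claudefordesktop` payload of your configuration profile. See the MDM and bootstrap server pages for the full payload each channel expects.

```python
import json
import plistlib

# A mapping of setting names to boolean values.
settings = {
    "skipApprovalsEnabled": False,
}

# JSON with the key to add to /etc/claude-desktop/managed-settings.json on Linux.
as_json = json.dumps(settings, indent=2)

# An XML property list, with the key to add to the com.anthropic.claudefordesktop payload on macOS.
# Each boolean is written as the string "true" or "false".
as_plist = plistlib.dumps(
    {name: "true" if value else "false" for name, value in settings.items()}
).decode("utf-8")

print(as_json)
print(as_plist)
```

Generating both outputs from one mapping keeps the values from drifting apart.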

> [card] Everyday work
>
> * [Chat](/docs/third-party/claude-desktop/chat)
> * [Claude tab](/docs/third-party/claude-desktop/unified-claude)
> * Projects
> * Artifacts
> * [Design and Slides](/docs/third-party/claude-desktop/design-and-slides)
> * [Memory](/docs/third-party/claude-desktop/data-storage#memory)
> * [Scheduled tasks](/docs/third-party/claude-desktop/scheduled-tasks)
> * [Code execution for analysis](/docs/third-party/claude-desktop/chat#advanced-file-analysis)
> * [File access, upload, and export](/docs/third-party/claude-desktop/local-access)
> * Global languages
> * [Auto mode in the Claude tab](/docs/third-party/claude-desktop/configuration#automodeenabled)

> [card] Web and browser
>
> * [Built-in browser](/docs/third-party/claude-desktop/browser#built-in-browser)
> * [Web search](/docs/third-party/claude-desktop/web-tools#web-search)
> * [Research](/docs/third-party/claude-desktop/unified-claude#research)
> * [Claude in Chrome](/docs/third-party/claude-desktop/browser#claude-in-chrome)

> [card] Connectors and extensions
>
> * [Microsoft 365](/docs/third-party/claude-desktop/connectors-m365) and [GitHub](/docs/third-party/claude-desktop/connectors-github) connectors
> * [Local MCP](/docs/third-party/claude-desktop/extensions#user-extensions)
> * [Remote MCP](/docs/third-party/claude-desktop/managed-mcp-servers)
> * [Skills, plugins, and hooks](/docs/third-party/claude-desktop/extensions)
> * [Plugin marketplaces](/docs/third-party/claude-desktop/plugin-marketplaces)

> [card] Code
>
> * [Code](/docs/third-party/claude-desktop/code)
> * [Auto mode in Code](/docs/third-party/claude-desktop/configuration#automodeenabled)
> * [Fast mode in Code](/docs/third-party/claude-desktop/models#offer-fast-mode-in-code)
> * [SSH remote Code sessions](/docs/third-party/claude-desktop/ssh-remote-sessions)
> * [iOS Simulator](/docs/third-party/claude-desktop/code#ios-simulator)

> [card] Administration
>
> * [Admin console](/docs/third-party/claude-desktop/admin-console)
> * [Endpoint or gateway configuration](/docs/third-party/claude-desktop/configuration#connection)
> * [Skills, hooks, and plugins distribution](/docs/third-party/claude-desktop/extensions#provide-connectors-and-plugins)
> * [Skill scanning](/docs/third-party/claude-desktop/extensions#skill-scanning)
> * [Status line](/docs/third-party/claude-desktop/status-line)
> * [Organization announcement](/docs/third-party/claude-desktop/configuration#organizationannouncement)
> * [MCP server allowlist](/docs/third-party/claude-desktop/extensions#controlling-user-extensions)
> * [Feature toggles](/docs/third-party/claude-desktop/configuration#capabilities)
> * [Ready-made projects for users](/docs/third-party/claude-desktop/unified-claude#give-users-ready-made-projects)
> * [Incognito chats for users](/docs/third-party/claude-desktop/unified-claude#let-users-start-incognito-chats)
> * [Auto-updates](/docs/third-party/claude-desktop/updates)
> * [Per-user usage caps](/docs/third-party/claude-desktop/configuration#inferencemaxtokensperwindow)
> * [User management via UI](/docs/third-party/claude-desktop/admin-console#connect-your-identity-provider)
> * [RBAC](/docs/third-party/claude-desktop/admin-console#per-group-permission-policies)

> [card] Monitoring and retention
>
> * [OpenTelemetry export](/docs/third-party/claude-desktop/telemetry-export)
> * [Turning off telemetry](/docs/third-party/claude-desktop/telemetry#telemetry-categories)
> * [Data retention policies](/docs/third-party/claude-desktop/data-storage#automatic-deletion-of-idle-sessions)

## Good to know about Claude Desktop on 3P

> [accordion] Notes on setup, limits, monitoring, and data handling
>
> | Topic | What to know |
> | - | - |
> | Sessions and scheduled tasks | Sessions are local, except [Code sessions over SSH](/docs/third-party/claude-desktop/ssh-remote-sessions). The device must be awake to run long processes and scheduled tasks. If a [scheduled task](/docs/third-party/claude-desktop/scheduled-tasks) is missed because the device is asleep, it runs when the device wakes up. |
> | Memory | [Memory](/docs/third-party/claude-desktop/data-storage#memory) in Claude Desktop on 3P is stored on the device, not on Anthropic infrastructure. Nightly summary generation is not available in Chat on 3P. In Claude Desktop 19.56994.0 or later, Claude can [search the user's earlier chats and tasks](/docs/third-party/claude-desktop/data-storage#access-between-tasks) on the device. What Claude reads becomes part of the conversation, which goes to your inference provider. See [Data handling by provider](/docs/third-party/claude-desktop/overview#data-handling-by-provider). |
> | Web search | Amazon Bedrock deployments, and gateways that do not forward Anthropic server tools, need a [web search provider](/docs/third-party/claude-desktop/web-tools#web-search-options) configured before web search is available. |
> | Claude in Chrome | Claude in Chrome works with Claude Desktop on 3P only in organizations managed from the [Enterprise Admin Console](/docs/third-party/claude-desktop/admin-console). |
> | Auto mode in the Claude tab | A task in the Claude tab offers the **Auto** mode when an administrator sets [`autoModeEnabled`](/docs/third-party/claude-desktop/configuration#automodeenabled) to `true`. **Auto** also needs a [model that supports it](https://code.claude.com/docs/en/permission-modes#eliminate-prompts-with-auto-mode). With the setting on, a new task starts in the mode that the user last picked on the device, or in **Manual** if the user hasn't picked one. Scheduled tasks have [their own permission mode](/docs/third-party/claude-desktop/scheduled-tasks#permission-mode-of-a-scheduled-task-in-the-claude-tab). |
> | Skip all approvals in the Claude tab | In Claude Desktop 20.3155.0 or later, a task in the Claude tab offers the **Skip all approvals** mode when an administrator sets [`skipApprovalsEnabled`](/docs/third-party/claude-desktop/configuration#tasks-that-skip-all-approvals) to `true`. |
> | User management via UI and RBAC | With the [Enterprise Admin Console](/docs/third-party/claude-desktop/admin-console), administrators add users and groups, connect single sign-on and SCIM, assign administrator roles, and set per-group permission policies from **Organization settings** on claude.ai. Deployments configured through MDM or a bootstrap server manage access through those channels. |
> | Monitoring | You can reproduce many capabilities of the Compliance API and Analytics API with [OpenTelemetry export](/docs/third-party/claude-desktop/telemetry-export) to your own collector. In organizations managed from the [Enterprise Admin Console](/docs/third-party/claude-desktop/admin-console), you can turn on the Compliance API and [read administrator activity](/docs/third-party/claude-desktop/admin-console-analytics#audit-administrator-changes) from its Activity Feed. |
> | Telemetry | Claude Desktop on 3P sends [crash reports and product analytics](/docs/third-party/claude-desktop/telemetry#telemetry-categories) to Anthropic by default. This telemetry contains no prompt or response content, and you can fully disable it via managed configuration. |
> | Data handling | [Data handling](/docs/third-party/claude-desktop/overview#data-handling-by-provider) at the inference endpoint depends on the provider you configure. |
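
The notes on **Auto** and **Skip all approvals** combine an administrator setting, model support, and an app version. The following minimal sketch restates those conditions for a task in the Claude tab; it is not the app's implementation. The setting names and the 20.3155.0 version come from this page. The function names are hypothetical.

```python
from typing import Optional

SKIP_APPROVALS_MIN_VERSION = (20, 3155, 0)


def parse_version(version: str) -> tuple:
    """Hypothetical helper: turn '20.3155.0' into (20, 3155, 0)."""
    return tuple(int(part) for part in version.split("."))


def offered_modes(settings: dict, model_supports_auto: bool, version: str) -> list:
    """Hypothetical helper: list the modes a Claude tab task offers."""
    modes = ["Manual"]
    # Each mode is offered when an administrator sets its setting to true.
    if settings.get("autoModeEnabled") is True and model_supports_auto:
        modes.append("Auto")
    new_enough = parse_version(version) >= SKIP_APPROVALS_MIN_VERSION
    if settings.get("skipApprovalsEnabled") is True and new_enough:
        modes.append("Skip all approvals")
    return modes


def starting_mode(last_picked: Optional[str]) -> str:
    """Hypothetical helper: use the last pick, or Manual if there is none."""
    return last_picked if last_picked is not None else "Manual"


config = {"autoModeEnabled": True, "skipApprovalsEnabled": True}
available = offered_modes(config, model_supports_auto=True, version="19.56994.0")
print(available)  # ['Manual', 'Auto']
print(starting_mode(None))  # Manual
```

Versions are compared as integer tuples because string comparison would rank a version such as `20.10000.0` below `20.3155.0`.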
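
The rule for a scheduled task that is missed while the device sleeps can be sketched as follows; this illustrates the rule and is not the app's scheduler. The `actual_run_time` helper and the timestamps are hypothetical. The sketch assumes non-overlapping sleep periods and covers a single occurrence of a task.

```python
from datetime import datetime


def actual_run_time(scheduled: datetime, sleep_periods: list) -> datetime:
    """Hypothetical helper: when one scheduled occurrence actually runs."""
    # Assumption: sleep periods are (fell_asleep, woke_up) pairs that don't overlap.
    for fell_asleep, woke_up in sleep_periods:
        if fell_asleep <= scheduled < woke_up:
            return woke_up  # Missed while asleep: runs when the device wakes up.
    return scheduled  # Device is awake: runs on time.


# Hypothetical sleep period from 23:00 to 08:30 the next morning.
asleep = [(datetime(2025, 1, 6, 23, 0), datetime(2025, 1, 7, 8, 30))]

print(actual_run_time(datetime(2025, 1, 7, 6, 0), asleep))  # 2025-01-07 08:30:00
print(actual_run_time(datetime(2025, 1, 7, 9, 0), asleep))  # 2025-01-07 09:00:00
```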