# Firewall rules
Source: https://claude.com/docs/third-party/claude-desktop/firewall

On your perimeter firewall, allow the hosts that Claude Desktop on 3P needs, listed here by inference provider, setting, and optional feature.

Devices that run Claude Desktop on third-party (3P) need to reach a set of hosts that depends on your inference provider, your settings, and the features you turn on.

> [!NOTE]
>
> For what the app sends to Anthropic and how to turn it off, see [Telemetry and connections to Anthropic](/docs/third-party/claude-desktop/telemetry).

## Build your allowlist

**1. Export the list for your settings**

Open the [in-app configuration window](/docs/third-party/claude-desktop/in-app-configuration#open-the-configuration-window) and go to the **Egress** section. It computes the allowlist from your current settings and can export the list as a text file for your firewall team. Where the exported list and the tables on this page differ, follow the exported list for the app version that produced it, and also add the hosts in the next step.

**2. Add hosts to the exported list**

Add these hosts where they apply to your devices:

* **Optional features**: check [Hosts for optional features](#hosts-for-optional-features), and add the [hosts that the **Egress** list can leave out](#hosts-that-the-egress-list-can-leave-out)
* **In-app AWS sign-in**: see [Allow network egress](/docs/third-party/claude-desktop/bedrock#allow-network-egress)
* **An AWS profile that uses IAM Identity Center**: see your provider's tab under [Inference provider hosts](#inference-provider-hosts)
* **A credential helper**: add the hosts that the script calls
* **Enterprise Admin Console**: add the [console's required hosts](/docs/third-party/claude-desktop/admin-console#required-hosts)
* **Security updates for the virtual machine that runs shell commands in tasks**: see [Updates inside the virtual machine](#updates-inside-the-virtual-machine)
* **Windows devices**: see [Certificate checks on Windows](#certificate-checks-on-windows)
* **Earlier versions of Claude Desktop**: see the [Sentry hosts](#essential-telemetry-hosts) and the [earlier update hosts and ports](#updates-inside-the-virtual-machine)
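
Combining the exported list with these extra hosts is a set union. This is a minimal sketch that takes the entries of the exported list as a Python list. The function name and the sample entries are hypothetical.

```python
def merge_allowlist(exported_hosts: list[str], extra_hosts: list[str]) -> list[str]:
    """Return one sorted list of entries with duplicates removed."""
    exported = {host.lower() for host in exported_hosts}
    return sorted(exported | {host.lower() for host in extra_hosts})


# Hypothetical entries from the exported list.
EXPORTED = ["downloads.claude.ai", "claude.ai", "downloads.claude.ai"]

# Extra hosts for Windows devices, reached over HTTP on port 80.
WINDOWS_EXTRA = [
    "ocsp.digicert.com:80",
    "crl3.digicert.com:80",
    "crl4.digicert.com:80",
]

print("\n".join(merge_allowlist(EXPORTED, WINDOWS_EXTRA)))
```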

**3. Allow the hosts on your perimeter firewall**

Allowlist HTTPS traffic by hostname (SNI). Path-level rules aren't required.

* **Hosts that this page spells out**, such as `downloads.claude.ai`: traffic is HTTPS on port 443, unless the entry says otherwise, as for [plugin updates over SSH](#ports-for-plugin-updates)
* **URLs that you configure**, such as `inferenceGatewayBaseUrl` or `otlpEndpoint`: the URL can name another port, and `otlpEndpoint` can use plain `http://`. The exported list shows such an entry as `host:port`.
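
To see which host and port a configured URL needs, drop the path and apply the scheme's default port when the URL names none. This is a rough sketch, assuming that any entry not on port 443 is written as `host:port`. The function name and the `example.com` URLs are hypothetical.

```python
from urllib.parse import urlsplit

DEFAULT_PORTS = {"https": 443, "http": 80}


def firewall_entry(url: str) -> str:
    """Reduce a configured URL to the host, or host:port, to allow."""
    parts = urlsplit(url)
    if parts.scheme not in DEFAULT_PORTS or not parts.hostname:
        raise ValueError(f"expected an http(s) URL with a host: {url!r}")
    port = parts.port or DEFAULT_PORTS[parts.scheme]
    # Assumption: only port 443 is left implicit.
    return parts.hostname if port == 443 else f"{parts.hostname}:{port}"


# Hypothetical values for inferenceGatewayBaseUrl and otlpEndpoint.
print(firewall_entry("https://gateway.example.com/v1"))       # gateway.example.com
print(firewall_entry("https://gateway.example.com:8443/v1"))  # gateway.example.com:8443
print(firewall_entry("http://otel.example.com:4318"))         # otel.example.com:4318
```

Plain `http://` traffic has no TLS handshake and therefore no SNI, so an SNI rule can't match it.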

If devices connect through a proxy, see [Network proxy](/docs/third-party/claude-desktop/network-proxy) for the default behavior, the traffic that bypasses the proxy, and [TLS-intercepting proxies](/docs/third-party/claude-desktop/network-proxy#tls-intercepting-proxies).

## Perimeter firewall versus agent egress allowlist

Claude Desktop on 3P has two independent network boundaries:

* **Perimeter firewall**: your corporate network controls what the device can reach. Allow [the app's hosts](#build-your-allowlist) on this firewall.
* **Agent egress allowlist**: the [`allowedEgressHosts`](/docs/third-party/claude-desktop/configuration#allowedegresshosts) key controls what the agent's web-fetch and shell tools can reach. A host that the key allows still isn't reachable if your perimeter firewall blocks it.

The agent egress allowlist doesn't limit all traffic from a device, and the diagram shows only the main cases. For where the key applies, see [Web Fetch](/docs/third-party/claude-desktop/web-tools#web-fetch) and [How the egress allowlist applies in Code sessions](/docs/third-party/claude-desktop/web-tools#how-the-egress-allowlist-applies-in-code-sessions).

![Diagram of two network boundaries. On the user's device, Web Fetch in the Claude tab and sandboxed shell commands pass the agent egress allowlist, and then go to your perimeter firewall. Some other traffic, such as inference, hooks that run a command, unsandboxed shell commands, and Web Fetch in Code sessions, isn't blocked by the allowlist and goes to your perimeter firewall. The firewall lets traffic through to the hosts that you allow.](https://mintcdn.com/claude-ai/a6BdppoXz6Wm4vdx/images/third-party/diagrams/network-boundaries.svg?fit=max&auto=format&n=a6BdppoXz6Wm4vdx&q=85&s=371f7798b66e743249146ce16e43fe62)
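
The main cases in the diagram can be sketched as two checks in sequence. This is a simplified model, not the app's logic: it covers only the traffic types that the diagram names. The enum, the functions, and the `example.com` hosts are hypothetical.

```python
from enum import Enum, auto


class Traffic(Enum):
    """Hypothetical labels for the traffic types in the diagram."""
    WEB_FETCH_CLAUDE_TAB = auto()
    SANDBOXED_SHELL = auto()
    INFERENCE = auto()
    COMMAND_HOOK = auto()
    UNSANDBOXED_SHELL = auto()
    WEB_FETCH_CODE_SESSION = auto()


# Only these types pass through the agent egress allowlist in the diagram.
AGENT_LIMITED = {Traffic.WEB_FETCH_CLAUDE_TAB, Traffic.SANDBOXED_SHELL}


def egress_allows(host: str, allowed_egress_hosts: set[str]) -> bool:
    """Return True if an allowlist entry matches the host."""
    return host in allowed_egress_hosts


def reachable(host: str, traffic: Traffic,
              allowed_egress_hosts: set[str], firewall_hosts: set[str]) -> bool:
    """Return True if both boundaries let this traffic reach the host."""
    if traffic in AGENT_LIMITED and not egress_allows(host, allowed_egress_hosts):
        return False
    # All traffic still has to pass the perimeter firewall.
    return host in firewall_hosts


egress = {"docs.example.com"}
firewall = {"gateway.example.com"}
# Allowed for the agent, but blocked at the perimeter.
print(reachable("docs.example.com", Traffic.SANDBOXED_SHELL, egress, firewall))  # False
# Inference needs only the perimeter rule.
print(reachable("gateway.example.com", Traffic.INFERENCE, egress, firewall))     # True
```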

## Always required hosts

Allow this host on devices that use the standard installer, whatever your settings are:

| Host | Purpose |
| - | - |
| `downloads.claude.ai` | VM workspace bundle and Claude CLI binary, fetched in the background or at session start |
| `downloads.claude.ai` | Claude Code model catalog (signed picker metadata), polled every 5–15 minutes |

Without this host reachable, chats, tasks, and Code sessions can't start on a device that hasn't yet downloaded the VM workspace bundle and the Claude CLI binary. App updates often change one or both of these components, and the app then downloads the new versions from the same host. Devices installed with the [offline installer variant](/docs/third-party/claude-desktop/offline-installation), which includes both components in the installer package, aren't affected.

The [model catalog](/docs/third-party/claude-desktop/telemetry#model-catalog) isn't needed to run the app. Devices installed with the offline installer request it too.
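
One way to test a hostname (SNI) rule from a device is to complete a TLS handshake that sends the hostname. This is a minimal sketch, assuming a direct connection with no proxy and a certificate chain that Python's default trust store accepts. The function name and the timeout are hypothetical.

```python
import socket
import ssl


def tls_reachable(host: str, port: int = 443, timeout: float = 5.0) -> bool:
    """Return True if a verified TLS handshake with the host succeeds."""
    context = ssl.create_default_context()
    try:
        # Assumption: the device connects directly, not through a proxy.
        with socket.create_connection((host, port), timeout=timeout) as raw:
            # server_hostname sets the SNI value and the name to verify.
            with context.wrap_socket(raw, server_hostname=host):
                return True
    except OSError:
        # Covers DNS failures, refused or timed-out connections, and TLS errors.
        return False
```

Call `tls_reachable("downloads.claude.ai")` on a device behind the firewall. A `False` result can also mean a DNS or certificate problem, not only a blocked host.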

## Inference provider hosts

Allow the hosts for your configured provider. Conversation content goes to the host whose purpose is model inference.

> [tab] Google Cloud's Agent Platform
>
> | Host | Purpose |
> | - | - |
> | `<region>-aiplatform.googleapis.com` | Model inference for single regions. The `global` region uses `aiplatform.googleapis.com`, and the `eu` / `us` multi-regions use `aiplatform.eu.rep.googleapis.com` / `aiplatform.us.rep.googleapis.com`. Replaced by the host of `inferenceVertexBaseUrl` if set. |
> | `oauth2.googleapis.com` | Google auth token exchange |
> | `sts.googleapis.com` | Google auth token exchange |
> | `accounts.google.com` | Google auth token exchange |
> | `iamcredentials.googleapis.com` | Google auth token exchange |

> [tab] Google Cloud (Anthropic managed)
>
> | Host | Purpose |
> | - | - |
> | `claude.googleapis.com` | Model inference and the model list |
> | `oauth2.googleapis.com`, `sts.googleapis.com`, `accounts.google.com`, `iamcredentials.googleapis.com` | Google auth token exchange, including from a helper script that runs `gcloud` |

> [tab] Amazon Bedrock
>
> | Host | Purpose |
> | - | - |
> | `bedrock-runtime.<region>.amazonaws.com` | Model inference. Replaced by the host of `inferenceBedrockBaseUrl` if set. |
> | `bedrock.<region>.amazonaws.com` | Control plane (model discovery). In Claude Desktop 19.28495.1 or later, your own gateway's host in `inferenceBedrockBaseUrl` replaces it, unless devices use an Amazon Bedrock API key. |
> | `sts.amazonaws.com`, `sts.<region>.amazonaws.com` | STS token exchange (profile auth only) |
> | `portal.sso.<sso-region>.amazonaws.com`, `oidc.<sso-region>.amazonaws.com` | IAM Identity Center sign-in and token refresh, for [in-app AWS sign-in](/docs/third-party/claude-desktop/bedrock#in-app-aws-sign-in) and for named profiles that use IAM Identity Center. `<sso-region>` is `inferenceBedrockSsoRegion` (or the profile's `sso_region`) and can differ from the inference region. |
>
> For AWS GovCloud regions (`us-gov-*`), the app automatically uses the FIPS endpoints instead: `bedrock-runtime-fips.<region>.amazonaws.com` and `bedrock-fips.<region>.amazonaws.com`.

> [tab] Amazon Bedrock Mantle
>
> | Host | Purpose |
> | - | - |
> | `bedrock-mantle.<region>.api.aws` | Model inference. Replaced by the host of `inferenceBedrockBaseUrl` if set. |

> [tab] Claude Platform on AWS
>
> | Host | Purpose |
> | - | - |
> | `aws-external-anthropic.<region>.api.aws` | Model inference and the model list |
> | `sts.amazonaws.com`, `sts.<region>.amazonaws.com` | Temporary AWS credentials (AWS sign-in and AWS profiles only) |
> | `oidc.<sso-region>.amazonaws.com`, `portal.sso.<sso-region>.amazonaws.com` | IAM Identity Center sign-in (AWS sign-in and AWS profiles only). `<sso-region>` is the region where IAM Identity Center is turned on, which can differ from the workspace's region. |
>
> For IAM Identity Center sign-in, the browser also needs to reach your AWS access portal (such as `*.awsapps.com`) and your external identity provider, if IAM Identity Center uses one.

> [tab] Microsoft Foundry
>
> | Host | Purpose |
> | - | - |
> | `<resource>.services.ai.azure.com` | Model inference. Replaced by the host of `inferenceFoundryBaseUrl` if set. |
> | `login.microsoftonline.com` | Entra ID auth (interactive sign-in only) |

> [tab] Gateway
>
> | Host | Purpose |
> | - | - |
> | Host of `inferenceGatewayBaseUrl` | Model inference |

> [tab] Claude API
>
> | Host | Purpose |
> | - | - |
> | `api.anthropic.com` | Model inference; token exchange, renewal, and revocation for browser sign-in |
> | `platform.claude.com` | Browser sign-in page. Contacted only when no static key or credential helper is configured. Browser sign-in also needs the hosts listed for **Sign in with Claude Console** under [Hosts that the **Egress** list can leave out](#hosts-that-the-egress-list-can-leave-out). |

After a local Code session loses its connection to the model inference host, Claude Desktop sends that host `HEAD` requests with no API key, token, or conversation content. When the host answers, Claude Desktop sends **Try again** in the session, up to three times.
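
The model inference host depends on the region and on any base URL that you set. This sketch applies the table rules for Google Cloud's Agent Platform and Amazon Bedrock. The function names and the `example.com` URL are hypothetical, and it assumes that a base URL also takes precedence over the FIPS endpoint in GovCloud regions.

```python
from urllib.parse import urlsplit


def agent_platform_host(region: str, base_url: str = "") -> str:
    """Inference host; base_url stands for inferenceVertexBaseUrl."""
    if base_url:
        return urlsplit(base_url).hostname
    if region == "global":
        return "aiplatform.googleapis.com"
    if region in ("eu", "us"):  # Multi-regions
        return f"aiplatform.{region}.rep.googleapis.com"
    return f"{region}-aiplatform.googleapis.com"


def bedrock_runtime_host(region: str, base_url: str = "") -> str:
    """Inference host; base_url stands for inferenceBedrockBaseUrl."""
    # Assumption: the base URL wins even in GovCloud regions.
    if base_url:
        return urlsplit(base_url).hostname
    suffix = "-fips" if region.startswith("us-gov-") else ""
    return f"bedrock-runtime{suffix}.{region}.amazonaws.com"


print(agent_platform_host("eu"))              # aiplatform.eu.rep.googleapis.com
print(bedrock_runtime_host("us-gov-west-1"))  # bedrock-runtime-fips.us-gov-west-1.amazonaws.com
print(bedrock_runtime_host("us-east-1", "https://llm.example.com"))  # llm.example.com
```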

## Hosts for updates, telemetry, and services

To turn one of these connections off, see [Turn off connections to Anthropic](/docs/third-party/claude-desktop/telemetry#turn-off-connections-to-anthropic).

### Auto-update hosts

Allow these hosts while `disableAutoUpdates` is `false`:

| Host | Purpose |
| - | - |
| `claude.ai` | Update feed |
| `api.anthropic.com` | Update feed (`releases.claude.com` when `updateViaUpdatesHost` is `true`) |
| `api.anthropic.com` | Update feed (Linux) |
| `downloads.claude.ai` | Update binaries |

With [`updateViaUpdatesHost`](/docs/third-party/claude-desktop/configuration#updateviaupdateshost) set to `true`, the app reads the update feed from `releases.claude.com` instead of `api.anthropic.com`, so updates no longer need `api.anthropic.com`. Update binaries still come from `downloads.claude.ai`.
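
The two update settings combine roughly as in this sketch, which covers macOS and Windows. It assumes that `claude.ai` stays on the list when `updateViaUpdatesHost` is `true`. The function name is hypothetical.

```python
def auto_update_hosts(disable_auto_updates: bool = False,
                      update_via_updates_host: bool = False) -> list[str]:
    """Return the hosts that auto-update needs for these two settings."""
    if disable_auto_updates:
        return []
    feed = "releases.claude.com" if update_via_updates_host else "api.anthropic.com"
    # Assumption: claude.ai is needed with either feed host.
    return sorted({"claude.ai", feed, "downloads.claude.ai"})


print(auto_update_hosts(update_via_updates_host=True))
# ['claude.ai', 'downloads.claude.ai', 'releases.claude.com']
```

An empty result covers auto-update only. Devices that use the standard installer need `downloads.claude.ai` whatever your settings are.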

### Essential telemetry hosts

Allow these hosts while `disableEssentialTelemetry` is `false`:

| Host | Purpose |
| - | - |
| `claude.ai` | Crash and error reporting |
| `claude.ai` | Performance timing |
| `browser-intake-datadoghq.com` | Performance timing |
| `browser-intake-us3-datadoghq.com` | Performance timing |
| `browser-intake-us5-datadoghq.com` | Performance timing |
| `browser-intake-ap1-datadoghq.com` | Performance timing |
| `browser-intake-ap2-datadoghq.com` | Performance timing |
| `browser-intake-datadoghq.eu` | Performance timing |
| `browser-intake-ddog-gov.com` | Performance timing |

Claude Desktop versions before 18.19841.0 send the app's crash and error reports to Sentry, at `sentry.io`, `*.sentry.io`, and `*.ingest.us.sentry.io`, so keep those hosts allowed until every device has updated. Versions 18.19841.0 and later send the reports to `claude.ai`, so blocking the Sentry hosts doesn't stop the reports from these versions. To stop the reports, set [`disableEssentialTelemetry`](/docs/third-party/claude-desktop/configuration#disableessentialtelemetry) to `true`.
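
To decide when the Sentry hosts can come off the allowlist, compare the versions on your devices with 18.19841.0. This is a minimal sketch, assuming that versions are dot-separated integers. The function names and the older sample version are hypothetical.

```python
SENTRY_HOSTS = ["sentry.io", "*.sentry.io", "*.ingest.us.sentry.io"]
FIRST_VERSION_WITHOUT_SENTRY = (18, 19841, 0)


def parse_version(version: str) -> tuple[int, ...]:
    # Assumption: every part is an integer, as in "18.19841.0".
    return tuple(int(part) for part in version.split("."))


def sentry_hosts_needed(fleet_versions: list[str]) -> list[str]:
    """Return the Sentry hosts while any device runs an earlier version."""
    if any(parse_version(v) < FIRST_VERSION_WITHOUT_SENTRY for v in fleet_versions):
        return SENTRY_HOSTS
    return []


# "18.9000.0" is a hypothetical earlier version.
print(sentry_hosts_needed(["18.9000.0", "20.3155.0"]))
print(sentry_hosts_needed(["18.19841.0", "20.3155.0"]))  # []
```

Compare the parts as numbers. As text, `18.9000.0` sorts after `18.19841.0`, which would hide the older device.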

### Non-essential telemetry hosts

Allow these hosts while `disableNonessentialTelemetry` is `false`:

| Host | Purpose |
| - | - |
| `claude.ai` | Analytics events |
| `api.anthropic.com` | Claude Code usage telemetry; Anthropic's list of plugins, which Claude Code checks for plugin updates; and, on Gateway and Claude API only, Anthropic's list of MCP servers, which Claude Code reads when it starts |
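
Several settings share `claude.ai` and `api.anthropic.com`, so turning off one connection doesn't always free the host. This sketch lists which of three settings still need a host. It leaves out the Datadog hosts and `updateViaUpdatesHost`, assumes that an unset key counts as `false`, and uses a hypothetical function name.

```python
# Hosts from the update and telemetry tables (Datadog hosts omitted).
HOSTS_BY_SETTING = {
    "disableAutoUpdates": {"claude.ai", "api.anthropic.com", "downloads.claude.ai"},
    "disableEssentialTelemetry": {"claude.ai"},
    "disableNonessentialTelemetry": {"claude.ai", "api.anthropic.com"},
}


def settings_that_need(host: str, config: dict[str, bool]) -> list[str]:
    """Return the settings that are still false and that need the host."""
    return sorted(
        setting
        for setting, hosts in HOSTS_BY_SETTING.items()
        # Assumption: a missing key counts as false.
        if host in hosts and not config.get(setting, False)
    )


print(settings_that_need("claude.ai", {"disableNonessentialTelemetry": True}))
# ['disableAutoUpdates', 'disableEssentialTelemetry']
```

Before you remove a host, also check the other tables on this page. For example, the Claude API provider uses `api.anthropic.com` for model inference.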

### Non-essential service hosts

Allow these hosts while `disableNonessentialServices` is `false`:

| Host | Purpose |
| - | - |
| `www.google.com` | Connector and site icons |
| `*.gstatic.com` | Connector and site icons |
| `www.claudeusercontent.com` | Artifact preview iframe |
| `cdnjs.cloudflare.com` | Artifact preview asset CDNs |
| `fonts.googleapis.com` | Artifact preview asset CDNs |
| `cdn.jsdelivr.net` | Artifact preview asset CDNs |
| `*.claudemcpcontent.com` | MCP App widget iframe |
| `assets.claude.ai` | Fonts loaded by MCP App widget iframes |
| `redirector.gvt1.com` | Spellcheck dictionary download (Linux) |
| `*.gvt1.com` | Redirect targets of the spellcheck dictionary download (Linux) |

Each [MCP Apps](/docs/connectors/building/mcp-apps/getting-started) widget loads in a sandboxed iframe on its own generated subdomain of `claudemcpcontent.com`, so allowlist the wildcard.
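
This sketch shows one common reading of a wildcard entry: `*.` matches any subdomain but not the bare domain. That behavior is an assumption, so confirm how your firewall treats wildcards. The function name and the sample subdomain are hypothetical.

```python
def matches(entry: str, host: str) -> bool:
    """Return True if an allowlist entry covers the host."""
    entry, host = entry.lower(), host.lower()
    if entry.startswith("*."):
        # Assumption: any subdomain depth matches, the bare domain doesn't.
        # Keeping the leading dot stops lookalike domains from matching.
        return host.endswith(entry[1:])
    return host == entry


WILDCARD = "*.claudemcpcontent.com"
print(matches(WILDCARD, "abc123.claudemcpcontent.com"))  # True (hypothetical subdomain)
print(matches(WILDCARD, "claudemcpcontent.com"))         # False
print(matches(WILDCARD, "notclaudemcpcontent.com"))      # False
```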

## Hosts for optional features

Allow these hosts, and the [hosts that the **Egress** list can leave out](#hosts-that-the-egress-list-can-leave-out), for the features that you use.

| Required when | Host |
| - | - |
| [OpenTelemetry export](/docs/third-party/claude-desktop/telemetry-export) is configured | Host of `otlpEndpoint` |
| Python-based desktop extensions are enabled | `github.com`, `objects.githubusercontent.com`, `release-assets.githubusercontent.com`, `pypi.org`, `files.pythonhosted.org`, and, unless `disableAutoUpdates` is `true`, `downloads.claude.ai` |
| Managed MCP servers are configured | Hosts of each entry in `managedMcpServers` (server URL, plus `oauth.authorizationServer` and `login.microsoftonline.com` if configured, and `gmail.googleapis.com` for Google's Gmail server) |
| The [remote Microsoft 365 connector](/docs/third-party/claude-desktop/connectors-m365-remote) is configured | See [Allow the required network hosts](/docs/third-party/claude-desktop/connectors-m365-remote#allow-the-required-network-hosts) |
| [Built-in web search](/docs/third-party/claude-desktop/web-tools#built-in-web-search) is configured | Search provider host of a built-in `websearch` server (`api.search.brave.com`, `api.tavily.com`, `api.exa.ai`, or the host of your `customUrl`). [Image search with Brave](/docs/third-party/claude-desktop/web-tools#image-search-with-brave) also needs `imgs.search.brave.com`. |
| Sandbox web access is configured | Hosts in `allowedEgressHosts`. For `$packageManagers`, the in-app **Egress** section lists each host. With [public web pages open to Web Fetch](/docs/third-party/claude-desktop/web-tools#open-public-pages-or-package-sites), also allow the websites that Claude should open. |
| [Code](/docs/third-party/claude-desktop/code) sessions can use Web Fetch and [`skipWebFetchPreflight`](/docs/third-party/claude-desktop/configuration#skipwebfetchpreflight) is not `true` | `api.anthropic.com`, for Claude Code's Web Fetch [domain check](/docs/third-party/claude-desktop/web-tools#web-fetch) |
| The [built-in browser](/docs/third-party/claude-desktop/browser) is turned on (`builtinBrowserEnabled` set to `true`) | `releases.claude.com`, for its [site safety check](/docs/third-party/claude-desktop/browser#site-safety-check) |
| [Drawings](/docs/third-party/claude-desktop/telemetry#drawings-and-charts-in-conversations) load libraries, maps, and fonts (Claude Desktop 20.3155.0 or later, where `allowedEgressHosts` allows these sites) | `cdnjs.cloudflare.com`, `cdn.jsdelivr.net`, `unpkg.com`, `esm.sh`, `fonts.googleapis.com`, and `fonts.gstatic.com` |
| Users play [videos on slides](/docs/third-party/claude-desktop/design-and-slides#videos-on-slides) (Claude Desktop 20.3155.0 or later, with `artifactsEnabled` set to `true`) | `www.youtube-nocookie.com`, `player.vimeo.com`, `www.loom.com`, and `drive.google.com`, and the hosts that each of these sites serves its videos from. The sites choose those hosts, and Anthropic has no list of them. |
| [SSH remote sessions](/docs/third-party/claude-desktop/ssh-remote-sessions) are enabled (`sshHostAllowlist` set) | `downloads.claude.ai`. See [Network access](/docs/third-party/claude-desktop/ssh-hosts#network-access) for what devices and hosts download, and for the offline installer. |
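
Some rows in this table depend on more than one setting. This sketch covers five of the rows. It assumes that the settings are available as a flat dictionary, and the function name, the two keyword flags, and the `example.com` URL are hypothetical.

```python
from urllib.parse import urlsplit

PYTHON_EXTENSION_HOSTS = {
    "github.com",
    "objects.githubusercontent.com",
    "release-assets.githubusercontent.com",
    "pypi.org",
    "files.pythonhosted.org",
}


def optional_feature_hosts(config: dict, *, python_extensions: bool = False,
                           code_web_fetch: bool = False) -> list[str]:
    """Return hosts for five of the optional features."""
    # Assumption: config is a flat dict. The keyword flags are hypothetical.
    hosts: set[str] = set()
    if config.get("otlpEndpoint"):
        hosts.add(urlsplit(config["otlpEndpoint"]).hostname)
    if python_extensions:
        hosts |= PYTHON_EXTENSION_HOSTS
        if config.get("disableAutoUpdates") is not True:
            hosts.add("downloads.claude.ai")
    if code_web_fetch and config.get("skipWebFetchPreflight") is not True:
        hosts.add("api.anthropic.com")    # Web Fetch domain check
    if config.get("builtinBrowserEnabled") is True:
        hosts.add("releases.claude.com")  # Site safety check
    if config.get("sshHostAllowlist"):
        hosts.add("downloads.claude.ai")
    return sorted(hosts)


settings = {"otlpEndpoint": "https://otel.example.com", "builtinBrowserEnabled": True}
print(optional_feature_hosts(settings, code_web_fetch=True))
# ['api.anthropic.com', 'otel.example.com', 'releases.claude.com']
```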

### Hosts that the Egress list can leave out

Allow the hosts for these features even when the in-app **Egress** list doesn't show them.

| Required when | Host |
| - | - |
| The local Microsoft 365 connector is configured | `login.microsoftonline.com`, `graph.microsoft.com`, your tenant's SharePoint and OneDrive hosts, and `*.svc.ms`. For the GCC High and DoD hosts, see the network hosts step of [Set up the local connector](/docs/third-party/claude-desktop/connectors-m365-local#set-up-the-local-connector). |
| You want [automatic plugin updates](/docs/third-party/claude-desktop/extensions#automatic-plugin-updates-in-local-code-sessions) in local Code sessions to work | Host of each plugin marketplace that has auto-update on, and the hosts that its plugins come from, such as `github.com`. In Claude Desktop 20.3155.0 or later, or 19.39161.0 or later with the Enterprise Admin Console, an SSH host also needs to reach these hosts for the plugins that are installed on it. See [Ports for plugin updates](#ports-for-plugin-updates). |
| Users sign in with **Sign in with Claude Console** (the [Claude API](/docs/third-party/claude-desktop/claude-api) with no static key or credential helper), which opens the Claude Console sign-in and approval pages in the user's default browser | `platform.claude.com`, `hcaptcha.com`, `*.hcaptcha.com`, `challenges.cloudflare.com`, and, if users sign in to Claude Console with single sign-on, `api.workos.com`, `auth.workos.com`, and `sso.claude.com` |
| [Import from claude.ai](/docs/third-party/claude-desktop/import) is enabled (`claudeAiImport` with `enabled` set to `true`) | `claude.ai`, `assets-proxy.anthropic.com`, `captcha.claudeusercontent.com`, `hcaptcha.com`, `*.hcaptcha.com`, `challenges.cloudflare.com`, `api.anthropic.com`, `storage.googleapis.com`, and, if users sign in to claude.ai with single sign-on, `api.workos.com`, `auth.workos.com`, and `sso.claude.com` |

Import uses its hosts only while a user signs in to claude.ai and fetches an export in the import wizard. Importing a downloaded export file needs none of them. `storage.googleapis.com` serves the export download, and `assets-proxy.anthropic.com` serves the scripts of the claude.ai sign-in and approval pages.

The claude.ai and Claude Console sign-in and approval pages run a browser check from `hcaptcha.com` and `*.hcaptcha.com`. On claude.ai, the check also needs `captcha.claudeusercontent.com`. If a host that the check needs is blocked, signing in or approving can fail with a message that the browser couldn't be verified. Cloudflare can also check the browser, from `challenges.cloudflare.com`, before a page loads.
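
The two sign-in flows share the browser check and single sign-on hosts, so their lists can be built from common parts. This is a minimal sketch of those two table rows. The function name and the `console` and `import` labels are hypothetical.

```python
BROWSER_CHECK = {"hcaptcha.com", "*.hcaptcha.com", "challenges.cloudflare.com"}
SINGLE_SIGN_ON = {"api.workos.com", "auth.workos.com", "sso.claude.com"}

# Hypothetical labels for the two flows, with the hosts specific to each.
FLOW_HOSTS = {
    "console": {"platform.claude.com"},
    "import": {
        "claude.ai",
        "assets-proxy.anthropic.com",
        "captcha.claudeusercontent.com",
        "api.anthropic.com",
        "storage.googleapis.com",
    },
}


def sign_in_hosts(flow: str, uses_sso: bool) -> list[str]:
    """Return the hosts for one flow, with SSO hosts when they apply."""
    hosts = FLOW_HOSTS[flow] | BROWSER_CHECK
    if uses_sso:
        hosts |= SINGLE_SIGN_ON
    return sorted(hosts)


print(sign_in_hosts("console", uses_sso=False))
```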

### Ports for plugin updates

For automatic plugin updates, Claude Code reaches a Git host on a port that depends on the marketplace's or the plugin's address:

* **An address that starts with `https://`**: HTTPS
* **An address that starts with `git@`**: SSH, port 22
* **A plugin that a marketplace lists only by a GitHub `owner/repo` name**: the plugin updates only over SSH, so it needs port 22 to `github.com` and a device with SSH set up for GitHub
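
These three cases map an address to a host and port, as in this sketch. It assumes port 443 for an `https://` address that names no port and the `git@host:path` form for SSH addresses. The function name and the sample addresses are hypothetical.

```python
import re
from urllib.parse import urlsplit


def plugin_update_endpoint(address: str) -> tuple[str, int]:
    """Return the (host, port) to allow for a marketplace or plugin address."""
    if address.startswith("https://"):
        parts = urlsplit(address)
        # Assumption: port 443 unless the URL names another port.
        return parts.hostname, parts.port or 443
    if address.startswith("git@"):
        # Assumption: the address has the form git@host:path.
        return address.removeprefix("git@").split(":", 1)[0], 22
    if re.fullmatch(r"[\w.-]+/[\w.-]+", address):
        # A plugin listed only as owner/repo updates over SSH from GitHub.
        return "github.com", 22
    raise ValueError(f"unrecognized address: {address!r}")


print(plugin_update_endpoint("https://git.example.com/team/plugins.git"))  # ('git.example.com', 443)
print(plugin_update_endpoint("git@git.example.com:team/plugins.git"))      # ('git.example.com', 22)
print(plugin_update_endpoint("example-owner/example-repo"))                # ('github.com', 22)
```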

If a host is blocked, sessions still start and a plugin that Claude Code can't fetch stays at its installed version.

## Certificate checks on Windows

Windows asks DigiCert whether the certificates that signed Claude Desktop are revoked, for example when you install the `.msix` package. The app's Windows service also has Windows run this check, even while the app is closed. Where you can, allow `ocsp.digicert.com`, `crl3.digicert.com`, and `crl4.digicert.com` over HTTP, port 80.

If you block these hosts, the app installs and runs without the revocation check, and shell commands in tasks can take longer to start. Set the blocking rule to reject connections immediately. If your firewall drops the connections without an answer, an install can take several minutes.
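
To check whether a blocking rule rejects or drops connections, open a TCP connection from a device and look at how it fails. This is a rough diagnostic, assuming a direct connection and a rule that acts on the TCP connection itself. The function names, the result labels, and the timeout are hypothetical.

```python
import socket


def classify_failure(error: OSError) -> str:
    """Name the likely cause of a failed TCP connection."""
    if isinstance(error, socket.gaierror):
        return "dns-failure"
    if isinstance(error, (socket.timeout, TimeoutError)):
        # No answer before the timeout, which suggests a drop rule.
        return "dropped"
    # Assumption: any other error, such as a refusal, means a reject rule.
    return "rejected"


def probe(host: str, port: int = 80, timeout: float = 5.0) -> str:
    """Try one TCP connection and report the outcome."""
    try:
        with socket.create_connection((host, port), timeout=timeout):
            return "open"
    except OSError as error:
        return classify_failure(error)
```

Call `probe("ocsp.digicert.com")` on a Windows device. A `dropped` result points to the case in which an install can take several minutes.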

## Updates inside the virtual machine

The virtual machine that runs shell commands in tasks checks these hosts for security updates to its own operating system about once a day while it's running.

| Host | Port | Used for |
| - | - | - |
| `archive.ubuntu.com`, `security.ubuntu.com` | HTTPS, port 443 | Ubuntu updates on x64 devices |
| `ports.ubuntu.com` | HTTPS, port 443 | Ubuntu updates on Arm devices, including Macs with Apple silicon |

These requests connect directly from the device. They don't use your [proxy](/docs/third-party/claude-desktop/network-proxy#what-is-and-is-not-routed), and `allowedEgressHosts` doesn't limit them. If your firewall blocks the hosts, tasks keep working, and the virtual machine's operating system gets updates only when a Claude Desktop update brings a new version of the virtual machine.

Earlier versions differ:

* **Before Claude Desktop 19.9903.0**: the virtual machine reaches the three Ubuntu hosts over HTTP, port 80
* **Before Claude Desktop 19.28495.1**: the virtual machine also checks `deb.nodesource.com` over HTTPS, port 443, for the Node.js package list
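
The table and the version notes combine as in this sketch. It assumes that versions are dot-separated integers and that earlier versions split the Ubuntu hosts by architecture in the same way. The function name, the `x64` and `arm` labels, and the sample version `19.9000.0` are hypothetical.

```python
UBUNTU_HOSTS = {
    "x64": ["archive.ubuntu.com", "security.ubuntu.com"],
    "arm": ["ports.ubuntu.com"],  # Includes Macs with Apple silicon
}


def vm_update_endpoints(version: str, arch: str) -> list[tuple[str, int]]:
    """Return the (host, port) pairs that the virtual machine checks."""
    # Assumption: numeric parts, so 19.9903.0 sorts before 19.28495.1.
    parsed = tuple(int(part) for part in version.split("."))
    ubuntu_port = 80 if parsed < (19, 9903, 0) else 443
    # Assumption: earlier versions use the same split by architecture.
    endpoints = [(host, ubuntu_port) for host in UBUNTU_HOSTS[arch]]
    if parsed < (19, 28495, 1):
        endpoints.append(("deb.nodesource.com", 443))  # Node.js package list
    return endpoints


print(vm_update_endpoints("19.9000.0", "arm"))
# [('ports.ubuntu.com', 80), ('deb.nodesource.com', 443)]
print(vm_update_endpoints("20.3155.0", "arm"))
# [('ports.ubuntu.com', 443)]
```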