# Deploy Claude Desktop on 3P with Microsoft Foundry
Source: https://claude.com/docs/third-party/claude-desktop/foundry

Set up Microsoft Foundry, choose an authentication approach for your organization, and configure Claude Desktop on 3P to use Claude models on Microsoft Foundry.

This page is for IT administrators who deploy Claude Desktop on 3P with Microsoft Foundry. If you only need the list of configuration keys, skip to [Configuration keys](#configuration-keys).

> [!NOTE]
>
> Microsoft Foundry offers Claude models in two hosting options, Hosted on Azure and Hosted on Anthropic, and you choose one when you configure the model deployment in Microsoft Foundry. Under both options, Anthropic operates the Claude models and handles conversation data as an independent processor for Microsoft. Your use of Claude through Microsoft Foundry is subject to Anthropic's data use terms.
>
> * Deployments hosted on Azure run inference in an Anthropic-operated service on Azure infrastructure, not in your Azure tenant. Anthropic processes prompts and completions on that infrastructure and stores retained content there. Retained content includes content that Anthropic's safety systems flag for Anthropic to review. Operational data that contains no prompts or completions, such as safety classifier scores, identifiers, and usage and billing data, is stored on Anthropic's systems outside Azure.
> * Deployments hosted on Anthropic send prompts and completions to Anthropic's own infrastructure for inference.
>
> See [hosting options for Claude in Microsoft Foundry](https://platform.claude.com/docs/en/build-with-claude/claude-in-microsoft-foundry#hosting-options) for details.

## Choose an authentication approach

| Scenario | Use | Per-user identity | Notes |
| - | - | - | - |
| Proof of concept, single team | [API key](#api-key) (`inferenceFoundryApiKey`) | No (shared key) | A long-lived secret distributed in the managed profile. Simplest to start. |
| Broad rollout with per-user identity | [In-app Entra ID sign-in](#in-app-entra-id-sign-in) (`inferenceFoundryTenantId`, `inferenceFoundryClientId`, `inferenceFoundryAuthFlow`) | Yes | Users sign in with their Entra ID account inside the app, through a device code, the system browser, or the OS identity broker. |
| Your organization already has tooling that obtains a Microsoft Foundry credential | [Credential helper](/docs/third-party/claude-desktop/configuration#inferencecredentialhelper) (`inferenceCredentialHelper`) | Depends on what the helper obtains | An executable that prints the credential to stdout at runtime. |
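
A credential helper only has to print the credential to stdout. The following is a minimal sketch of that pattern, assuming that the Azure CLI is installed and signed in on the device and that your resource accepts the token it returns. The names `TOKEN_COMMAND` and `print_credential` are hypothetical. Check the credential helper reference for the exact output format that the app expects.

```python
import subprocess
import sys

# Assumption: the Azure CLI supplies the credential. Replace this command
# with whatever tooling your organization already uses.
TOKEN_COMMAND = [
    "az", "account", "get-access-token",
    "--resource", "https://cognitiveservices.azure.com",
    "--query", "accessToken",
    "--output", "tsv",
]


def print_credential(command: list[str]) -> int:
    """Hypothetical helper: print only the credential, return an exit code."""
    try:
        result = subprocess.run(command, capture_output=True, text=True)
    except OSError as error:  # for example, the executable is not installed
        print(error, file=sys.stderr)
        return 1
    credential = result.stdout.strip()
    if result.returncode != 0 or not credential:
        # Diagnostics go to stderr so that stdout holds only the credential.
        print(result.stderr.strip() or "no credential returned", file=sys.stderr)
        return 1
    print(credential)
    return 0
```

To turn the sketch into a helper, end the script with `sys.exit(print_credential(TOKEN_COMMAND))` and make it executable on the target platform.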

## Set up Azure

Complete these steps once per Azure subscription. You need permission to create resources and, for in-app sign-in, to register an application in Microsoft Entra ID.

**1. Create a Microsoft Foundry resource**

In the Azure portal, create a Microsoft Foundry resource in your subscription. Record the **resource name**; the app constructs the endpoint as `<resource-name>.services.ai.azure.com`. If the app should reach Microsoft Foundry through a gateway or proxy you operate instead, see [Route requests through a gateway](#route-requests-through-a-gateway). The resource name is still required in that case.
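
As a rough sketch of how the resource name and an optional gateway URL determine where requests go, assuming the default `/anthropic` path described in [Route requests through a gateway](#route-requests-through-a-gateway). The function name is hypothetical and is not the app's own code.

```python
from typing import Optional


def foundry_base_url(resource: str, gateway_base_url: Optional[str] = None) -> str:
    """Hypothetical helper: return the base URL that requests would use."""
    if not resource:
        # The resource name is required even when a gateway is configured.
        raise ValueError("the resource name is required")
    if gateway_base_url:
        return gateway_base_url  # the gateway URL replaces the default endpoint
    return f"https://{resource}.services.ai.azure.com/anthropic"


print(foundry_base_url("your-foundry-resource"))
# https://your-foundry-resource.services.ai.azure.com/anthropic
```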

**2. Deploy the Claude models**

In the Microsoft Foundry portal for your resource, deploy the Claude models you intend to serve. Record each **deployment name**; you will list these in `inferenceModels`.

**3. Obtain an API key (API-key approach only)**

If you chose the API-key approach, turn on the **New Foundry** toggle in the Microsoft Foundry portal and go to **Build > Models**. Open your Claude deployment and copy the **Key** from the **Details** tab. You will place the key in the managed configuration in [Configure the app](#configure-the-app).

**4. Register an Entra ID application (in-app sign-in only)**

If you chose in-app Entra ID sign-in, register an application in the [Microsoft Entra admin center](https://entra.microsoft.com) under **Identity > Applications > App registrations > New registration**. On the registration:

* Under **API permissions**, select **Add a permission**, find **Azure Cognitive Services** in the API picker, and add the **Delegated** permission **user_impersonation** so that your Microsoft Foundry resource accepts the issued token. The app requests this permission as the scope `https://cognitiveservices.azure.com/.default`, and all three sign-in flows need it. After adding the permission, select **Grant admin consent**; in tenants that disable user consent, sign-in fails with error code `AADSTS65001` until consent is granted.
* Under **Authentication**, complete the setup for the sign-in flow you plan to use (see [In-app Entra ID sign-in](#in-app-entra-id-sign-in) for how the flows differ):
  * For the device-code flow (the default), enable **Allow public client flows**. Entra ID rejects device-code sign-in without it.
  * For the browser flow (`inferenceFoundryAuthFlow` set to `browser`), select **Add a platform > Mobile and desktop applications** and add the redirect URI `http://127.0.0.1/callback`. Use the literal address `127.0.0.1`, not `localhost`: Entra ID matches the scheme, host, and path exactly and ignores only the port. The browser flow completes sign-in without **Allow public client flows**. Conditional Access policies that block the device-code authentication flow do not apply to the browser flow.
  * For the broker flow (`inferenceFoundryAuthFlow` set to `broker`), enable **Allow public client flows** and add the platform's broker redirect URI under **Mobile and desktop applications**. See [Register the Entra ID application](/docs/third-party/claude-desktop/entra-broker#register-the-entra-id-application) on the OS identity broker page for the redirect URI values and why the public-client setting is required.
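
The per-flow requirements above can be sketched as a preflight checklist. This is an illustration only: the function and parameter names are hypothetical, you supply the registration's settings by hand, and the platform-specific broker redirect URIs are not checked.

```python
from urllib.parse import urlsplit

BROWSER_REDIRECT = "http://127.0.0.1/callback"


def same_redirect(registered: str, requested: str) -> bool:
    """Compare scheme, host, and path; ignore the port."""
    a, b = urlsplit(registered), urlsplit(requested)
    return (a.scheme, a.hostname, a.path) == (b.scheme, b.hostname, b.path)


def registration_gaps(
    flow: str,
    has_user_impersonation: bool,
    allow_public_client: bool,
    desktop_redirects: list[str],
) -> list[str]:
    """Hypothetical checklist; broker redirect URIs are not checked."""
    gaps = []
    if not has_user_impersonation:  # all three flows need this permission
        gaps.append("add the delegated user_impersonation permission")
    if flow in ("device-code", "broker") and not allow_public_client:
        gaps.append("enable Allow public client flows")
    if flow == "browser" and not any(
        same_redirect(uri, BROWSER_REDIRECT) for uri in desktop_redirects
    ):
        gaps.append(f"register {BROWSER_REDIRECT}")
    return gaps


# localhost is a different host from 127.0.0.1, so this registration has a gap.
print(registration_gaps("browser", True, False, ["http://localhost/callback"]))
# ['register http://127.0.0.1/callback']
```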

Record the **Directory (tenant) ID** and **Application (client) ID**.

Grant the users or groups who will sign in a role on the Microsoft Foundry resource that permits inference (for example, **Cognitive Services User**).

## Prepare devices

### API key

No per-device preparation is required. Place the resource's API key in the managed configuration as `inferenceFoundryApiKey`.
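
As a sketch of the keys involved, with placeholder values and assuming a flat key-value layout in which `inferenceModels` is a plain list of deployment names. The exported `.mobileconfig` or `.reg` file may encode these values differently, so use the in-app export for real deployments.

```python
import json

# Placeholder values; the flat layout and list encoding are assumptions.
api_key_config = {
    "inferenceProvider": "foundry",
    "inferenceFoundryResource": "your-foundry-resource",
    "inferenceFoundryApiKey": "your-resource-key",  # long-lived shared secret
    "inferenceModels": ["your-deployment-name"],  # hypothetical deployment name
}

print(json.dumps(api_key_config, indent=2))
```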

### In-app Entra ID sign-in

Distribute `inferenceFoundryTenantId` and `inferenceFoundryClientId` in the managed configuration. To use the browser or broker flow instead of the default device-code flow, also set `inferenceFoundryAuthFlow` to `browser` or `broker`.
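
The following minimal sketch collects the sign-in keys for each flow. The `entra_keys` function is hypothetical, the IDs are placeholders, and the flat key-value layout is an assumption.

```python
from typing import Optional


def entra_keys(tenant_id: str, client_id: str, auth_flow: Optional[str] = None) -> dict:
    """Hypothetical builder for the in-app sign-in keys."""
    keys = {
        "inferenceCredentialKind": "interactive",
        "inferenceFoundryTenantId": tenant_id,
        "inferenceFoundryClientId": client_id,
    }
    if auth_flow is not None:
        if auth_flow not in ("device-code", "browser", "broker"):
            raise ValueError(f"unknown sign-in flow: {auth_flow}")
        keys["inferenceFoundryAuthFlow"] = auth_flow
    # Leaving the flow unset selects the default device-code flow.
    return keys


browser_keys = entra_keys(
    "00000000-0000-0000-0000-000000000000",  # placeholder tenant ID
    "11111111-1111-1111-1111-111111111111",  # placeholder client ID
    auth_flow="browser",
)
```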

The device-code and browser flows need no per-device preparation. The broker flow signs in through the operating system's native Microsoft identity broker, so each device must meet the platform requirements on the [OS identity broker](/docs/third-party/claude-desktop/entra-broker#prepare-devices) page.

When the tenant and client IDs are set and `inferenceCredentialKind` is `interactive`, the app shows a **Sign in with Microsoft** page at first launch. Clicking the button starts a sign-in against `login.microsoftonline.com`; what the user sees depends on `inferenceFoundryAuthFlow`:

* **Device code** (the key is unset or `device-code`): the app displays a short verification code and opens the Microsoft sign-in page in the default browser, where the user enters the code and approves access.
* **Browser** (the key is `browser`): the app opens the Microsoft sign-in page in the default browser, where the user signs in and approves access. The browser shows a confirmation page and the user switches back to the app; there is no code to enter.
* **Broker** (the key is `broker`): the app opens the operating system's native Microsoft account picker, where the user selects or signs in to a work account. The dialog closes and the app closes the sign-in page; nothing opens in the browser. Because the broker issues the token, sign-in satisfies Conditional Access policies that require a compliant or managed device or token protection, which the other two flows cannot satisfy on their own. See [Sign in through the OS identity broker](/docs/third-party/claude-desktop/entra-broker) for what the broker is and when to choose it.

For where the app stores the credential, see [Entra ID token storage and renewal](#entra-id-token-storage-and-renewal).

> [!NOTE]
>
> If you manage this configuration from the Enterprise Admin Console and developers sign in to your organization from Claude Code in the terminal, Claude Code 2.1.345 and later also signs developers in with Entra ID. The exception is when `inferenceFoundryAuthFlow` is `broker` and you haven't [allowed browser sign-in](/docs/third-party/claude-desktop/entra-broker#allow-browser-sign-in-where-your-gateway-uses-the-entra-broker). Where Claude Code signs developers in, their own Azure credentials and Microsoft Foundry keys don't sign model requests. See [Prepare in-app sign-in to your cloud provider](/docs/third-party/claude-desktop/admin-console-claude-code#prepare-in-app-sign-in-to-your-cloud-provider) before developers update.

You can set `inferenceFoundryTenantId`, `inferenceFoundryClientId`, and `inferenceFoundryAuthFlow` through the [Enterprise Admin Console](/docs/third-party/claude-desktop/admin-console#choose-how-users-authenticate-to-your-provider), an MDM profile, or a [bootstrap server](/docs/third-party/claude-desktop/bootstrap). `inferenceFoundryResource`, `inferenceFoundryTenantId`, and `inferenceFoundryClientId` are among the [keys that require user consent](/docs/third-party/claude-desktop/bootstrap#keys-that-require-user-consent). When a bootstrap server delivers them, users may see a one-time approval dialog, depending on how `bootstrapUrl` reached the device.
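
To estimate whether a bootstrap response triggers the approval dialog, you could apply the default rule as in this sketch. It covers only the Foundry keys that this page labels **Consent required**, it does not model the `trustBootstrapDelivery` override, and the function and parameter names are hypothetical.

```python
# Only the Foundry keys that this page labels "Consent required".
CONSENT_KEYS = frozenset({
    "inferenceFoundryResource",
    "inferenceFoundryBaseUrl",
    "inferenceFoundryTenantId",
    "inferenceFoundryClientId",
})


def keys_needing_consent(delivered: dict, url_set_by_machine_mdm: bool) -> list[str]:
    """Hypothetical check; ignores the trustBootstrapDelivery override."""
    if url_set_by_machine_mdm:
        # Machine-scoped device management set the bootstrap server's address.
        return []
    return sorted(CONSENT_KEYS.intersection(delivered))


response = {"inferenceFoundryTenantId": "t", "inferenceFoundryAuthFlow": "browser"}
print(keys_needing_consent(response, url_set_by_machine_mdm=False))
# ['inferenceFoundryTenantId']
```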

#### Allow network egress

The sign-in flow reaches `login.microsoftonline.com` in addition to your Microsoft Foundry endpoint. Both hosts are included automatically in the **Egress** section of the in-app configuration window when `inferenceFoundryResource` and `inferenceFoundryTenantId` are set. When you [route requests through a gateway](#route-requests-through-a-gateway), the gateway's host replaces the resource host in the **Egress** section.
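
For firewall planning, the rule can be sketched as follows. The `egress_hosts` function is hypothetical and covers only the hosts named in this section, so treat the app's **Egress** section as the list to allow.

```python
from urllib.parse import urlsplit


def egress_hosts(config: dict) -> list[str]:
    """Hypothetical helper: list the inference and sign-in hosts only."""
    base_url = config.get("inferenceFoundryBaseUrl")
    if base_url:
        hosts = [urlsplit(base_url).hostname]  # the gateway replaces the resource host
    else:
        hosts = [f"{config['inferenceFoundryResource']}.services.ai.azure.com"]
    if config.get("inferenceFoundryTenantId"):
        hosts.append("login.microsoftonline.com")  # Entra ID sign-in
    return hosts


print(egress_hosts({
    "inferenceFoundryResource": "your-foundry-resource",
    "inferenceFoundryTenantId": "00000000-0000-0000-0000-000000000000",
    "inferenceFoundryBaseUrl": "https://llm-gateway.example.com/foundry",
}))
# ['llm-gateway.example.com', 'login.microsoftonline.com']
```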

## Configure the app

1. On an evaluation device, open the [in-app configuration window](/docs/third-party/claude-desktop/in-app-configuration#open-the-configuration-window) (**Developer > Configure Third-Party Inference…**).
2. In the **Connection** section, set **Inference provider** to **Foundry**.
3. In the **Foundry credentials** card, fill in the [connection fields](#connection-fields).
4. Under **Models**, add at least one **Model list** entry using the Microsoft Foundry deployment name.
5. Click **Export** to produce a `.mobileconfig` (macOS) or `.reg` (Windows) file, and [deploy the file with MDM](/docs/third-party/claude-desktop/mdm).

### Connection fields

Enter the values for the authentication approach that you chose:

| Field | API key | In-app Entra ID sign-in |
| - | - | - |
| Credential kind | **Static API key** | **Interactive sign-in** |
| Azure AI Foundry resource name | `your-foundry-resource` | `your-foundry-resource` |
| Azure AI Foundry API key | your resource key | *field hidden* |
| Entra ID tenant ID | *field hidden* | `00000000-0000-0000-0000-000000000000` |
| Entra ID client ID | *field hidden* | `11111111-1111-1111-1111-111111111111` |
| Entra ID sign-in flow | *field hidden* | `browser` or `broker`, or leave empty for the default device-code flow |
| Azure AI Foundry base URL | *optional*, see [Route requests through a gateway](#route-requests-through-a-gateway) | *optional* |

For a [credential helper](/docs/third-party/claude-desktop/configuration#inferencecredentialhelper), set **Credential kind** to **Helper script**.

### Configuration keys

Set `inferenceProvider` to `foundry`, supply the resource name, and provide exactly one credential source.

See [Entry labels](/docs/third-party/claude-desktop/configuration#entry-labels) for what each label means.

#### `inferenceFoundryResource`

string

Consent required (A value that a bootstrap server delivers applies only after the user approves it, unless machine-scoped device management set that server's address. The `trustBootstrapDelivery` key overrides that default. A value set in an MDM profile, the local configuration file, or the Enterprise Admin Console needs no approval.)

Since 1.2581.0

**Azure AI Foundry resource name.** Azure AI Foundry resource name used to construct the endpoint URL.

***

#### `inferenceFoundryBaseUrl`

string

Consent required

Origin-pinned (A URL that a bootstrap server delivers must share the origin of `bootstrapUrl`, or Claude Desktop drops it. The limit is lifted when `bootstrapOidc` is set, and it does not apply to a value set in an MDM profile, the local configuration file, or the Enterprise Admin Console.)

Since 2.110.0

**Azure AI Foundry base URL.** Full base URL for a gateway or proxy in front of Foundry, path included (replaces `https://RESOURCE.services.ai.azure.com/anthropic`).

> **More detail**
>
> Point it only at a gateway or proxy that you run. Requests carry the credential that the app would send to Foundry: the user's Entra ID token, the API key or the helper script's output.
>
> Use the value that you would give Claude Code as `ANTHROPIC_FOUNDRY_BASE_URL`. `inferenceFoundryResource` is still required and should name the resource behind the gateway.
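
The origin-pinned rule for a bootstrap-delivered base URL can be sketched as follows, assuming that "origin" means the usual scheme, host, and port triple. The function names and example URLs are hypothetical.

```python
from urllib.parse import urlsplit

DEFAULT_PORTS = {"http": 80, "https": 443}


def origin(url: str) -> tuple:
    """Assumption: origin is (scheme, host, port), with default ports filled in."""
    parts = urlsplit(url)
    return parts.scheme, parts.hostname, parts.port or DEFAULT_PORTS.get(parts.scheme)


def base_url_kept(base_url: str, bootstrap_url: str, bootstrap_oidc_set: bool) -> bool:
    """Hypothetical check for a value that a bootstrap server delivers."""
    # Setting bootstrapOidc lifts the same-origin limit.
    return bootstrap_oidc_set or origin(base_url) == origin(bootstrap_url)


# Different hosts and no bootstrapOidc, so the value would be dropped.
print(base_url_kept(
    "https://llm-gateway.example.com/foundry",
    "https://config.example.com/bootstrap",
    bootstrap_oidc_set=False,
))
# False
```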

***

#### `inferenceFoundryApiKey`

string

Since 1.2581.0

**Azure AI Foundry API key.** API key for Azure AI Foundry inference.

***

#### `inferenceFoundryTenantId`

string

Consent required

Since 1.9255.0

**Entra ID tenant ID.** Directory (tenant) ID of the Entra ID app registration that has the Cognitive Services scope.

***

#### `inferenceFoundryClientId`

string

Consent required

Since 1.9255.0

**Entra ID client ID.** Application (client) ID of the Entra ID app registration. Device-code and broker sign-in require the app registration to allow public client flows.

***

#### `inferenceFoundryAuthFlow`

enum

Since 1.19367.0

**Entra ID sign-in flow.** How Entra sign-in runs: device code (default), system browser, or the OS identity broker.

One of: `device-code`, `browser`, `broker`

> **More detail**
>
> * **`device-code`:** shows a code to enter at microsoft.com/devicelogin. The app registration must have **Allow public client flows** enabled.
> * **`browser`:** register `http://127.0.0.1/callback` under **Mobile and desktop applications**. It works with **Allow public client flows** disabled. Conditional Access policies that block device-code sign-in do not affect it.
> * **`broker`:** uses Web Account Manager on Windows or Company Portal on macOS, and does not work on Linux. It can satisfy Conditional Access device and token-protection policies. Enable **Allow public client flows** and add the redirect URIs from [Register the Entra ID application](https://claude.com/docs/third-party/claude-desktop/entra-broker#register-the-entra-id-application).

***

You must also set `inferenceModels` to a list of Microsoft Foundry deployment names. See the [Configuration reference](/docs/third-party/claude-desktop/configuration#inferencemodels).
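
Before you distribute a profile, a small script can catch the common mistakes against these rules. This is a minimal sketch, not the app's own validation: `config_problems` is hypothetical, and it assumes that the configuration is already loaded as a flat dictionary.

```python
AUTH_FLOWS = {"device-code", "browser", "broker"}


def config_problems(config: dict) -> list[str]:
    """Hypothetical lint for a flat Foundry configuration."""
    problems = []
    if config.get("inferenceProvider") != "foundry":
        problems.append("inferenceProvider must be foundry")
    if not config.get("inferenceFoundryResource"):
        problems.append("inferenceFoundryResource is required")
    if not config.get("inferenceModels"):
        problems.append("inferenceModels needs at least one deployment name")

    has_tenant = bool(config.get("inferenceFoundryTenantId"))
    has_client = bool(config.get("inferenceFoundryClientId"))
    if has_tenant != has_client:
        problems.append("set the tenant ID and client ID together")

    # The Entra ID pair counts as one credential source.
    sources = [
        bool(config.get("inferenceFoundryApiKey")),
        has_tenant or has_client,
        bool(config.get("inferenceCredentialHelper")),
    ]
    if sum(sources) != 1:
        problems.append("provide exactly one credential source")

    flow = config.get("inferenceFoundryAuthFlow")
    if flow and flow not in AUTH_FLOWS:
        problems.append(f"unknown sign-in flow: {flow}")
    return problems
```

An empty list means only that these checks passed; it does not show that the credential works.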

### Keep Auto mode working after the built-in safety check ends

In [**Auto mode**](/docs/third-party/claude-desktop/configuration#automodeenabled), a safety check reviews Claude's actions and blocks the ones it judges risky. Sessions ask your model provider for the review. Each request that asks for the review describes the session to the provider, with details such as folder paths and a user name.

Claude Code, which runs Claude Desktop's sessions, has a built-in safety check that reviews actions when your provider doesn't. The built-in safety check ends on February 16, 2027, at 10 AM Pacific Time (18:00 UTC), for all organizations. In announcements about this change, "client-side checks" means the built-in safety check, and "server-side checks" means the provider's review.

After the built-in safety check ends, sessions that get the provider's review work as before. An action that needs a review and doesn't get one [waits for a user's approval or doesn't run](/docs/third-party/claude-desktop/gateway-auto-mode#what-users-see-after-the-built-in-safety-check-ends). To keep Auto mode working, do the following before the check ends:

1. **Confirm that your provider reviews actions.** For each model that your users can select, follow [Test Auto mode checks on one device](/docs/third-party/claude-desktop/gateway-auto-mode#test-auto-mode-checks-on-one-device), starting at the step **Start a Code session in Auto mode**. Skip any instruction about the **Server-side Auto mode checks** setting, which has no effect with this provider. The test passes when the diagnostic report shows a `verdict` line and doesn't show a `no_verdict` line.

   Where the [results table](/docs/third-party/claude-desktop/gateway-auto-mode#auto-mode-check-results-in-the-diagnostic-report) tells you to check a gateway, check the proxy that you set with a base URL key, if you use one.

2. **Update Claude Desktop to 19.9903.1 or later on every device.** After the check ends, turns in Auto mode can fail on earlier versions. If you install Claude Code on SSH hosts yourself, [update those hosts first](/docs/third-party/claude-desktop/ssh-remote-sessions#install-new-versions-before-devices-update).
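
If you check versions from a device inventory, compare them numerically: as strings, `19.39161.1` sorts before `19.9903.1` and `2.110.0` sorts after it, and both orderings are wrong. A minimal sketch, assuming dotted numeric version strings and a hypothetical inventory that maps device names to versions:

```python
MINIMUM_VERSION = "19.9903.1"


def parse_version(version: str) -> tuple[int, ...]:
    """Assumption: versions are dot-separated integers."""
    return tuple(int(part) for part in version.split("."))


def devices_to_update(inventory: dict[str, str]) -> list[str]:
    """Return the devices that run a version below the minimum."""
    minimum = parse_version(MINIMUM_VERSION)
    return sorted(name for name, v in inventory.items() if parse_version(v) < minimum)


# Hypothetical inventory.
inventory = {"laptop-a": "19.39161.1", "laptop-b": "2.110.0", "laptop-c": "19.9903.1"}
print(devices_to_update(inventory))
# ['laptop-b']
```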

If, by the time the built-in safety check ends, your provider doesn't review actions for a model that your users need, turn off **Allow Auto mode** ([`autoModeEnabled`](/docs/third-party/claude-desktop/configuration#automodeenabled)). This removes Auto mode from the Claude tab and the Code tab once each user [quits and reopens Claude Desktop](/docs/third-party/claude-desktop/configuration-format#when-a-configuration-change-on-a-device-takes-effect).

After the built-in safety check ends, sessions ask your provider for the review even if the `CLAUDE_CODE_AUTO_MODE_SERVER` variable is `0`. If you rely on that variable to stop Code sessions from sending session details to your provider, turn off **Allow Auto mode** before the check ends.

### Review of shell commands in Manual mode

In Claude Desktop 19.39161.1 or later, a session in the Claude tab in **Manual** mode asks your inference provider to review Claude's shell commands and the sub-agents that Claude starts, even where [`autoModeEnabled`](/docs/third-party/claude-desktop/configuration#automodeenabled) is `false`. This includes scheduled task runs and chats where [advanced file analysis](/docs/third-party/claude-desktop/chat#advanced-file-analysis) is on. No Claude Desktop setting turns this review off.

* **What the provider receives**: each request from such a session describes the session, with details such as folder paths and a user name.
* **If the review flags a command**: the command doesn't run, and Claude doesn't ask the user.
* **If a command gets no verdict**: your [`builtinToolPolicy`](/docs/third-party/claude-desktop/configuration#builtintoolpolicy) decides. By default, the command runs, but Claude can refuse it if the request's content prevented the review, for example because the request was too long. With `Bash` set to `"ask"`, Claude asks the user first.
* **If you send requests through your own proxy**: have the proxy pass each request through unchanged. If the proxy refuses requests that ask for the review, turns in the Claude tab can fail.
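
The flagged and no-verdict cases above can be summarized as a small decision sketch. The function, its parameters, and the result strings are hypothetical, and it assumes that an `"ask"` policy is consulted before the default behavior.

```python
from typing import Optional


def manual_mode_outcome(
    flagged: bool,
    bash_policy: Optional[str] = None,
    content_prevented_review: bool = False,
) -> str:
    """Hypothetical summary; flagged=False here means the command got no verdict."""
    if flagged:
        return "does not run"  # Claude doesn't ask the user
    if bash_policy == "ask":  # builtinToolPolicy sets Bash to "ask"
        return "asks the user"
    if content_prevented_review:  # for example, the request was too long
        return "runs unless Claude refuses"
    return "runs"


print(manual_mode_outcome(flagged=False, bash_policy="ask"))
# asks the user
```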

## Route requests through a gateway

To send Microsoft Foundry traffic through a gateway or proxy you operate, such as Azure API Management in front of the resource, set `inferenceFoundryBaseUrl` (**Azure AI Foundry base URL**) to the gateway's base URL including any path, for example `https://llm-gateway.example.com/foundry`. `inferenceFoundryResource` is still required.

* **Effect**: the gateway's base URL replaces the default `https://<resource-name>.services.ai.azure.com/anthropic` endpoint in the Claude and Code tabs.
* **Value**: `inferenceFoundryBaseUrl` takes the same value as Claude Code's `ANTHROPIC_FOUNDRY_BASE_URL`, so you can use one value for both settings. The value must use `https`, except that a value from an MDM profile or the local configuration file may use `http` for a proxy that listens on the device's own loopback address. A bootstrap server response cannot deliver a loopback value.
* **Delivery**: you can set `inferenceFoundryBaseUrl` in an MDM profile, in the local configuration file, or from a [bootstrap server](/docs/third-party/claude-desktop/bootstrap). From a bootstrap server, `inferenceFoundryBaseUrl` is one of the [keys that require user consent](/docs/third-party/claude-desktop/bootstrap#keys-that-require-user-consent).
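
The scheme and loopback rules can be sketched as a check on a candidate value. The function names and the source labels `mdm`, `local`, and `bootstrap` are hypothetical.

```python
import ipaddress
from urllib.parse import urlsplit


def is_loopback(host: str) -> bool:
    try:
        return ipaddress.ip_address(host).is_loopback
    except ValueError:  # a DNS name, not an IP address
        return False


def base_url_allowed(url: str, source: str) -> bool:
    """Hypothetical check; source is "mdm", "local", or "bootstrap"."""
    parts = urlsplit(url)
    if not parts.hostname:
        return False
    loopback = is_loopback(parts.hostname)
    if source == "bootstrap":
        return parts.scheme == "https" and not loopback
    if parts.scheme == "https":
        return True
    # Plain http is allowed only for a proxy on the device's own loopback address.
    return parts.scheme == "http" and loopback and source in ("mdm", "local")


print(base_url_allowed("http://127.0.0.1:8080/foundry", "mdm"))        # True
print(base_url_allowed("http://127.0.0.1:8080/foundry", "bootstrap"))  # False
```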

The app sends the gateway the same credential it would send Microsoft Foundry: the API key, the credential helper's output, or, with in-app sign-in, each user's Entra ID token issued for the Azure Cognitive Services audience. A gateway that validates tokens must therefore accept that audience. If you want users to sign in against your own API's app registration instead, for example to map app roles to gateway policy, use the [gateway provider](/docs/third-party/claude-desktop/gateway) with its [Entra ID sign-in](/docs/third-party/claude-desktop/gateway-sso) rather than the Microsoft Foundry provider.
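
When a gateway rejects tokens, it can help to read the `aud` claim of a token it received. This sketch assumes that the token is a JWT, and the `EXPECTED_AUDIENCE` value is an assumption derived from the requested scope, so confirm it against a real token. It does not verify the signature and is meant for debugging only.

```python
import base64
import json

# Assumption: derived from the scope https://cognitiveservices.azure.com/.default
EXPECTED_AUDIENCE = "https://cognitiveservices.azure.com"


def token_audiences(token: str) -> list[str]:
    """Read the aud claim WITHOUT verifying the signature (debugging only)."""
    payload = token.split(".")[1]
    padded = payload + "=" * (-len(payload) % 4)  # restore base64 padding
    aud = json.loads(base64.urlsafe_b64decode(padded))["aud"]
    return aud if isinstance(aud, list) else [aud]  # aud may be a string or a list


def has_expected_audience(token: str) -> bool:
    # Ignore a trailing slash when comparing.
    return any(a.rstrip("/") == EXPECTED_AUDIENCE for a in token_audiences(token))
```

The gateway itself still needs full token validation, including the signature, issuer, and expiry.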

The Claude add-in for Microsoft 365 does not apply `inferenceFoundryBaseUrl` yet and keeps calling the resource endpoint directly. If the add-in must also go through your gateway, see [Route Foundry direct through your own gateway](/docs/office-agents/third-party-platforms#route-foundry-direct-through-your-own-gateway) in the add-in's setup guide.

## Entra ID token storage and renewal

After a user completes [in-app Entra ID sign-in](#in-app-entra-id-sign-in), the app closes the sign-in page and keeps the user signed in:

* **Device-code and browser flows**: the app stores the refresh token encrypted with the operating system's secure storage (Keychain on macOS, DPAPI on Windows). Both flows store the same token against the same app registration, so switching between them later does not itself prompt users to sign in again.
* **Broker flow**: the operating system's broker holds the credential, and the app stores only a reference to the signed-in account.

If the app can no longer renew the credential silently, it shows a **Sign in again** prompt; clicking it reopens the configured sign-in flow. For the device-code and browser flows, this happens when the stored refresh token expires or is revoked. For the broker flow, it happens when the broker's own silent renewal fails.

## Troubleshoot

To check each key's value and whether the provider settings are valid, see [Verifying the deployment](/docs/third-party/claude-desktop/installation#verifying-the-deployment). To find out why the app doesn't enter 3P mode, see [Troubleshoot installation and setup](/docs/third-party/claude-desktop/installation-troubleshooting#the-app-shows-the-claude-ai-sign-in-screen). Application log locations are listed in [User identity and local data](/docs/third-party/claude-desktop/data-storage#where-data-lives).

### Entra ID sign-in fails

Find the error in this list. To change the app registration, open it under **App registrations** in the [Microsoft Entra admin center](https://entra.microsoft.com).

* **A failure at the token step**: confirm the **Azure Cognitive Services** permission is granted and consented on the app registration. For the device-code flow, also confirm **Allow public client flows** is enabled.
* **`AADSTS650057`**: the **user_impersonation** permission is missing from the app registration. Add it under **API permissions**.
* **`AADSTS65001`**: neither an administrator nor the user has consented to the **user_impersonation** permission. Select **Grant admin consent** on the **API permissions** page, or have the user accept the consent prompt if your tenant allows user consent.
* **`AADSTS50011` in the browser, with the browser flow**: the redirect URI is missing from the app registration or does not match. Add `http://127.0.0.1/callback` under **Authentication > Mobile and desktop applications**, using the literal address `127.0.0.1`, not `localhost`.
* **`AADSTS7000218` in the application logs, after the browser shows the confirmation page**: the redirect URI is registered under the **Web** platform. Move it under **Mobile and desktop applications**.
* **A failure with the broker flow**: for `AADSTS50011`, `AADSTS900971`, `AADSTS7000218`, or a message that the OS identity broker is unavailable, see [Troubleshoot](/docs/third-party/claude-desktop/entra-broker#troubleshoot) on the OS identity broker page. To unblock a device that cannot meet the broker requirements, set `inferenceFoundryAuthFlow` to `browser` for that device instead.
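
To triage many reports, you could extract the error codes from copied error text and map them to the fixes above. A minimal sketch with hypothetical names; it assumes only that each code appears in the text as `AADSTS` followed by digits.

```python
import re

FIXES = {
    "AADSTS650057": "add the user_impersonation permission",
    "AADSTS65001": "grant admin consent, or have the user consent",
    "AADSTS50011": "register http://127.0.0.1/callback (browser flow)",
    "AADSTS7000218": "move the redirect URI to Mobile and desktop applications",
}
BROKER_CODES = {"AADSTS50011", "AADSTS900971", "AADSTS7000218"}


def suggest_fixes(text: str, flow: str) -> dict[str, str]:
    """Hypothetical helper: map each AADSTS code in text to a next step."""
    suggestions = {}
    # Match the full digit run so that a code is never confused with a prefix.
    for code in re.findall(r"AADSTS\d+", text):
        if flow == "broker" and code in BROKER_CODES:
            suggestions[code] = "see the OS identity broker troubleshooting page"
        else:
            suggestions[code] = FIXES.get(code, "not covered on this page")
    return suggestions
```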

Each sign-in attempt has a time limit: five minutes for the device-code and broker flows and ten minutes for the browser flow. If the user does not finish within the limit, the attempt fails and the user can click **Sign in with Microsoft** to start again.