# Deploy Claude Desktop on 3P with an LLM gateway
Source: https://claude.com/docs/third-party/claude-desktop/gateway

Configure Claude Desktop on 3P to use Claude models on a self-hosted gateway that implements the Anthropic Messages API

Claude Desktop on third-party (3P) can use an LLM gateway that you host, such as LiteLLM, Portkey, or an in-house proxy, as its inference provider. Sessions in the Claude and Code tabs send their model requests to your gateway, which forwards them to the provider that serves the Claude models. With [single sign-on](/docs/third-party/claude-desktop/gateway-sso), users sign in at your identity provider, and you configure your gateway to check the signature, audience, and issuer of the token that the app sends.

![Diagram of the request path through an LLM gateway. Claude Desktop sends model requests with a credential to the gateway that you host. The gateway forwards the requests to the model provider, and the responses come back through the gateway. With single sign-on only, the user signs in at your identity provider, which issues the token that the app sends, and the gateway checks the token's signature, audience, and issuer.](https://mintcdn.com/claude-ai/Qee3oBM33zKlZUxY/images/third-party/diagrams/gateway-request-path.svg?fit=max\&auto=format\&n=Qee3oBM33zKlZUxY\&q=85\&s=f457dc89fce5b0d46e7804bd94031574)

## Connect Claude Desktop to your gateway

Build and test the configuration on one device, then export it for your fleet.

**1. Prepare your gateway**

The gateway must implement the Anthropic [Messages API](https://docs.claude.com/en/api/messages):

* **`POST /v1/messages`** is required, with [streaming](https://docs.claude.com/en/api/streaming) and [tool use](https://docs.claude.com/en/docs/tool-use)
* **`GET /v1/models`** is optional. If the gateway implements it, Claude Desktop discovers the available models. If not, [list the models yourself](#models).
* **`GET /api/oauth/usage`** is optional. If the gateway implements it, users [see their own limits](/docs/third-party/claude-desktop/gateway-spend-limits#show-users-their-limits), and a notice when they're near one. It isn't used with a static API key.

Then check your gateway against the [gateway requirements](/docs/third-party/claude-desktop/gateway-requirements).
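
As a quick check of the required endpoint, you can send one streaming request that defines a tool and list the event names that come back. This is a minimal sketch, assuming a gateway that accepts a bearer key. The `stream_event_names` function and the `echo` tool are hypothetical, and this isn't necessarily the request that the app sends.

```python
import json
import urllib.request


def stream_event_names(base_url: str, api_key: str, model: str) -> list[str]:
    """Send one streaming Messages API request and return the SSE event names."""
    body = {
        "model": model,
        "max_tokens": 64,
        "stream": True,
        # Hypothetical tool, included to see whether the gateway accepts tool definitions.
        "tools": [{
            "name": "echo",
            "description": "Echo the text back.",
            "input_schema": {"type": "object", "properties": {"text": {"type": "string"}}},
        }],
        "messages": [{"role": "user", "content": "Say hello."}],
    }
    request = urllib.request.Request(
        base_url.rstrip("/") + "/v1/messages",
        data=json.dumps(body).encode(),  # Supplying data makes this a POST.
        headers={
            "Authorization": f"Bearer {api_key}",  # Assumption: bearer auth scheme.
            "anthropic-version": "2026-10-21",
            "content-type": "application/json",
        },
    )
    with urllib.request.urlopen(request, timeout=60) as response:
        lines = (raw.decode().strip() for raw in response)
        # Keep only the "event:" lines of the server-sent event stream.
        return [line[len("event:"):].strip() for line in lines if line.startswith("event:")]
```

Call it with your gateway's address, a key, and a model ID that the gateway accepts. A complete stream starts with `message_start` and ends with `message_stop`. An empty list suggests that the gateway returned a non-streaming response.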

**2. Choose how users authenticate**

Pick the credential that the app sends to your gateway:

* **Static API key**: for a proof of concept, or where your gateway already issues per-team keys. Generate the key in your gateway. Devices need no preparation. The key is a long-lived secret that you distribute in the managed profile, as `inferenceGatewayApiKey`.
* **Single sign-on**: for per-user attribution and your identity provider's enforcement, such as MFA and conditional access. Each user signs in with their own work account. Follow [Set up single sign-on for an LLM gateway](/docs/third-party/claude-desktop/gateway-sso) in place of the **Configure the app** step.
* **Credential helper**: where you already have tooling that obtains a gateway credential. The [helper](/docs/third-party/claude-desktop/credential-helper) (`inferenceCredentialHelper`) is an executable that prints the credential to stdout at runtime.
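
Before you deploy a helper, you can check that it writes a credential to stdout. The `read_credential` function and the stand-in helper are hypothetical, so confirm the exact output format in the credential helper guide.

```python
import subprocess
import sys


def read_credential(command: list[str]) -> str:
    """Run a helper and return the credential that it prints to stdout."""
    # check=True raises CalledProcessError if the helper exits with a nonzero status.
    result = subprocess.run(command, capture_output=True, text=True, timeout=30, check=True)
    credential = result.stdout.strip()
    if not credential:
        raise ValueError("expected output on stdout")
    return credential


# Hypothetical stand-in helper: log messages go to stderr, the credential goes to stdout.
stand_in = [
    sys.executable,
    "-c",
    "import sys; print('refreshing', file=sys.stderr); print('example-token')",
]

# Print the length rather than the secret itself.
print(len(read_credential(stand_in)))  # prints 13
```

To check your own helper, pass its absolute path as the only item in `command`.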

If your gateway requires mutual TLS, also [set up a client certificate](#set-up-a-client-certificate) before you test the connection.

**3. Configure the app**

Open the [in-app configuration window](/docs/third-party/claude-desktop/in-app-configuration#open-the-configuration-window) (**Developer > Configure Third-Party Inference…**). In the **Connection** section, set **Inference provider** to **Gateway**, then fill in the **Gateway credentials** card:

* **Credential kind**: select **Static API key**, or **Helper script** for a [credential helper](/docs/third-party/claude-desktop/configuration#inferencecredentialhelper)
* **Gateway base URL**: enter your gateway's address, such as `https://llm-gateway.example.corp`. Leave out `/v1` at the end, because the app adds `/v1/messages`.
* **Gateway API key**: with **Static API key**, enter your gateway key, or a placeholder if your gateway has none
* **Helper script**: with that credential kind, enter the absolute path to your helper
* **Gateway auth scheme**: select **Bearer** (default) or **x-api-key**
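
The base URL and auth scheme fields combine into a request roughly as sketched here. The `request_parts` function is hypothetical and assumes that the app appends the path to the base URL as entered. It shows why the base URL must not end in `/v1`.

```python
def request_parts(base_url: str, api_key: str, scheme: str = "bearer") -> tuple[str, dict]:
    """Hypothetical model of the URL and credential header for a model request."""
    url = base_url + "/v1/messages"  # Assumption: plain concatenation.
    if scheme == "bearer":
        headers = {"Authorization": f"Bearer {api_key}"}
    elif scheme == "x-api-key":
        headers = {"x-api-key": api_key}
    else:
        raise ValueError(f"unknown auth scheme: {scheme}")
    return url, headers


print(request_parts("https://llm-gateway.example.corp", "example-key")[0])
# https://llm-gateway.example.corp/v1/messages

# A trailing /v1 doubles the path segment.
print(request_parts("https://llm-gateway.example.corp/v1", "example-key")[0])
# https://llm-gateway.example.corp/v1/v1/messages
```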

**4. Test the connection**

Click **Test connection** to send a test request to your gateway. To try real sessions on this device, click **Apply Changes** and **Save & Restart**, then send a message in the Claude tab and in the Code tab. If either fails, see [Troubleshoot an LLM gateway](/docs/third-party/claude-desktop/gateway-troubleshooting).

Also [test Auto mode checks](/docs/third-party/claude-desktop/gateway-auto-mode#test-auto-mode-checks-on-one-device).

**5. Export and deploy the configuration**

[Open the configuration window](/docs/third-party/claude-desktop/in-app-configuration#open-the-configuration-window) again, and click **Export** to produce a `.mobileconfig` (macOS) or `.reg` (Windows) file for your MDM. See [Deploy with MDM](/docs/third-party/claude-desktop/mdm).

## Set up a client certificate

If your gateway requires a TLS client certificate (mutual TLS, or mTLS), each device needs a certificate in two places. The app uses the operating system's certificate store for its own requests, such as **Test connection**. Sessions run on Claude Code, which reads the certificate and its private key from files.

For Code sessions over SSH or in Windows Subsystem for Linux (WSL), also [give Claude Code a certificate](https://code.claude.com/docs/en/network-config#mtls-authentication) on the SSH host or in the WSL distribution. If you use managed settings, follow [Add a key to Claude Code managed settings](/docs/third-party/claude-desktop/code-managed-settings), because new managed settings can replace Claude Desktop's policy, including the sandbox.

On each device:

1. Install the certificate and its private key in the operating system's certificate store, such as the keychain on macOS.

2. Save the certificate and its private key as PEM files, and limit read access to the users who run Claude Desktop on the device. If you can't export the key from the store, issue a separate certificate as files. Commands in a Code session may be able to read the files, so give each device its own certificate.

3. Add the absolute paths of both files to `env` in [Claude Code managed settings](/docs/third-party/claude-desktop/code#interaction-with-claude-code%E2%80%99s-own-managed-settings). The paths apply to every user of the device. For example, on macOS:

   ```json /Library/Application Support/ClaudeCode/managed-settings.json
   {
     "env": {
       "CLAUDE_CODE_CLIENT_CERT": "/path/to/client-cert.pem",
       "CLAUDE_CODE_CLIENT_KEY": "/path/to/client-key.pem"
     },
     "parentSettingsBehavior": "merge"
   }
   ```

   If these are the device's first managed settings, include `parentSettingsBehavior`. Without it, they can replace Claude Desktop's policy, including the sandbox. In existing settings, leave that key as it is. Follow [Add a key to Claude Code managed settings](/docs/third-party/claude-desktop/code-managed-settings).

   If the private key is encrypted, also set `CLAUDE_CODE_CLIENT_KEY_PASSPHRASE`. The settings hold the passphrase in plain text that the device's users can read.

4. Configure the app for [an API key or a helper](#configure-the-app) or for [single sign-on](/docs/third-party/claude-desktop/gateway-sso#set-up-single-sign-on), then click **Apply Changes** and **Save & Restart**. The app presents the certificate only after you apply the gateway's address. If the app is already configured, quit and reopen it.

5. To check the certificate in the store, click **Test connection** in the [configuration window](/docs/third-party/claude-desktop/in-app-configuration#open-the-configuration-window). To check the files, send a message in the Claude tab and in the Code tab, and confirm that Claude replies.
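
If you script step 3 across devices, the rule for `parentSettingsBehavior` can be sketched as follows. The `add_client_cert` function is hypothetical and assumes that you load and save the managed settings file yourself. It doesn't replace the managed settings guide.

```python
import copy
import json
import os
from typing import Optional


def add_client_cert(settings: Optional[dict], cert_path: str, key_path: str) -> dict:
    """Hypothetical helper. Pass None when the device has no managed settings yet."""
    if not (os.path.isabs(cert_path) and os.path.isabs(key_path)):
        raise ValueError("certificate and key paths must be absolute")
    if settings is None:
        # First managed settings: include the key so they don't replace the app's policy.
        updated = {"parentSettingsBehavior": "merge"}
    else:
        # Existing settings: copy them and leave parentSettingsBehavior as it is.
        updated = copy.deepcopy(settings)
    env = updated.setdefault("env", {})
    env["CLAUDE_CODE_CLIENT_CERT"] = cert_path
    env["CLAUDE_CODE_CLIENT_KEY"] = key_path
    return updated


new_settings = add_client_cert(None, "/path/to/client-cert.pem", "/path/to/client-key.pem")
print(json.dumps(new_settings, indent=2))
```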

## Models

The model picker gets its models in one of these ways:

* **Discovered from your gateway**: when `inferenceModels` is unset, the app fills the picker from your gateway's `GET /v1/models` response. It shows only models whose IDs are recognizably Claude.
* **Listed by you**: set [`inferenceModels`](/docs/third-party/claude-desktop/configuration#models) to replace discovery with an explicit list. Use the model IDs that your gateway expects, for example `bedrock/us.anthropic.claude-opus-5` for a LiteLLM-style routing prefix.

### Gateways without a model list

If your gateway doesn't implement `GET /v1/models`, give every `inferenceModels` entry the full model ID your gateway accepts. The app then skips the `/v1/models` call, unless `modelDiscoveryEnabled` is `true`.

A bare tier alias such as `sonnet` can't be resolved without discovery, so a list that contains one keeps discovery on. If discovery stays on and your gateway answers the call with an error, the app falls back to the `inferenceModels` list immediately. A gateway that accepts the call and hangs delays the model list at launch by up to 30 seconds in Claude Desktop 19.56994.0 or later, and by up to 10 seconds in earlier versions.
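
The rules for when the app calls `/v1/models` can be sketched as a small decision function. The function is hypothetical, and it assumes that each entry is reduced to its model ID. The set of tier aliases holds only `sonnet`, as an example.

```python
from typing import Optional

# One example of a bare tier alias.
TIER_ALIASES = {"sonnet"}


def calls_model_list(
    inference_models: Optional[list[str]], model_discovery_enabled: Optional[bool] = None
) -> bool:
    """Hypothetical model of whether the app requests GET /v1/models."""
    if inference_models is None:
        return True  # No explicit list, so the picker comes from discovery.
    if model_discovery_enabled:
        return True  # modelDiscoveryEnabled is true, which keeps the call on.
    # A single bare alias keeps discovery on for the whole list.
    return any(model in TIER_ALIASES for model in inference_models)


print(calls_model_list(["bedrock/us.anthropic.claude-opus-5"]))  # False
print(calls_model_list(["bedrock/us.anthropic.claude-opus-5", "sonnet"]))  # True
```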

### Routing aliases

If your gateway serves Claude models under routing aliases, list each alias in `inferenceModels` and set `behavesAs` on its entry to the ID of the Claude model it routes to, such as `claude-sonnet-5`. This mapping requires Claude Desktop 4.29.0 or later. The result depends on the alias:

* **An alias without a model version**: users get the mapped model's **Effort** control, and sessions assume that model's [context window](/docs/third-party/claude-desktop/gateway-context-window)
* **An alias that contains a model version**: see [Map an unrecognized model ID to a Claude model](/docs/third-party/claude-desktop/models#map-an-unrecognized-model-id-to-a-claude-model)
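
A minimal sketch of an entry for an alias without a model version follows. The alias `team-default` is hypothetical, and `name` as the field that holds the model ID is an assumption. Check the `inferenceModels` reference for the exact entry fields.

```python
import json

config = {
    "inferenceModels": [
        {
            # Assumption: "name" holds the ID. "team-default" is a hypothetical alias.
            "name": "team-default",
            # The Claude model that the gateway routes this alias to.
            "behavesAs": "claude-sonnet-5",
        },
    ],
}

print(json.dumps(config, indent=2))
```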

### Optional fields in the model list

The app reads these optional fields on each model object in your gateway's `/v1/models` response:

* **`anthropic_family_tier`**: marks the Claude tier that the model serves, such as `sonnet` or `opus`. The app and its sessions use the marked model when they need that tier, such as for a sub-agent that asks for `sonnet`, even if the user picked another model.
* **`is_family_default: true`**: marks the model to use when several models map to the same tier
* **`display_name`**: sets the picker label when the app can't derive one from the model ID
* **`description`**: adds a one-line description beneath the label
* **`supports_1m: true`, or a `max_input_tokens` value of 1,000,000 or more**: marks a discovered model as supporting the 1M-token context window, as `supports1m` does on an `inferenceModels` entry

These fields have no effect when the app [skips the `/v1/models` call](#gateways-without-a-model-list) because every `inferenceModels` entry is a full model ID. In that case, use the fields of the [`inferenceModels`](/docs/third-party/claude-desktop/configuration#inferencemodels) entries, such as `anthropicFamilyTier` and `supports1m`.
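
As an illustration, this sketch pairs a `/v1/models` response that uses the optional fields with one reading of how they combine. The `data` wrapper follows the Anthropic model list format. The `eu/` model ID, the field values, and both functions are examples.

```python
from typing import Optional

# Illustrative response. The values are examples, not facts about these models.
models_response = {
    "data": [
        {
            "id": "eu/claude-sonnet-5",  # Hypothetical routing ID.
            "anthropic_family_tier": "sonnet",
            "display_name": "Sonnet (EU)",
        },
        {
            "id": "claude-sonnet-5",
            "anthropic_family_tier": "sonnet",
            "is_family_default": True,
            "description": "Default for everyday work",
        },
        {
            "id": "bedrock/us.anthropic.claude-opus-5",
            "anthropic_family_tier": "opus",
            "max_input_tokens": 1_000_000,
        },
    ],
}


def model_for_tier(models: list[dict], tier: str) -> Optional[str]:
    """Use the family default when several models map to the same tier."""
    matches = [m for m in models if m.get("anthropic_family_tier") == tier]
    defaults = [m for m in matches if m.get("is_family_default") is True]
    chosen = defaults if len(matches) > 1 else matches
    return chosen[0]["id"] if chosen else None


def has_1m_context(model: dict) -> bool:
    """Either field marks support for the 1M-token context window."""
    return model.get("supports_1m") is True or model.get("max_input_tokens", 0) >= 1_000_000


print(model_for_tier(models_response["data"], "sonnet"))  # claude-sonnet-5
```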

## Auto mode checks

In [**Auto mode**](/docs/third-party/claude-desktop/configuration#automodeenabled), a safety check reviews Claude's actions and blocks the ones it judges risky.

If you manage the gateway, follow the steps in [Keep Auto mode working after the built-in safety check ends](/docs/third-party/claude-desktop/gateway-auto-mode#keep-auto-mode-working-after-the-built-in-safety-check-ends).

> [!NOTE]
>
> If one of these messages in Claude Desktop sent you here:
>
> * **Auto mode switched to its built-in safety check for this session**: you can keep working. Where Code shows these words on a card, the turn waits until you select **Continue**.
> * A message that gives an end date for Auto mode's built-in safety check: you can keep working. Your administrator needs to [prepare your organization's gateway and devices](/docs/third-party/claude-desktop/gateway-auto-mode#keep-auto-mode-working-after-the-built-in-safety-check-ends) before the check ends.
> * **Auto mode can't check actions in this session**: Claude Code's built-in safety check [has ended](/docs/third-party/claude-desktop/gateway-auto-mode#what-users-see-after-the-built-in-safety-check-ends), so Code asks you to approve the actions that the check used to review. No safety check has reviewed these actions, so read each one before you select **Allow once**. **Deny** ends the turn. In a task, in a scheduled task, and where Auto mode block rules are set, Claude Desktop refuses these actions instead of asking.
>
> Share this section with whoever manages Claude Desktop or the gateway for you.

By default, sessions ask the model provider behind your gateway for the review. Each request that asks for the review describes the session to your gateway and your provider, with [details such as folder paths and a user name](/docs/third-party/claude-desktop/gateway-auto-mode#gateway-requirements-for-auto-mode-checks). For which sessions ask and how to stop the requests, see [Turn off server-side Auto mode checks](/docs/third-party/claude-desktop/gateway-auto-mode#turn-off-server-side-auto-mode-checks) and [Review of shell commands in Manual mode](/docs/third-party/claude-desktop/gateway-auto-mode#review-of-shell-commands-in-manual-mode).

For more, see [Auto mode checks on an LLM gateway](/docs/third-party/claude-desktop/gateway-auto-mode):

* [Gateway requirements for Auto mode checks](/docs/third-party/claude-desktop/gateway-auto-mode#gateway-requirements-for-auto-mode-checks)
* [Test Auto mode checks on one device](/docs/third-party/claude-desktop/gateway-auto-mode#test-auto-mode-checks-on-one-device), and [read the results](/docs/third-party/claude-desktop/gateway-auto-mode#auto-mode-check-results-in-the-diagnostic-report)
* What users see [when no verdict arrives](/docs/third-party/claude-desktop/gateway-auto-mode#what-users-see-when-no-auto-mode-verdict-arrives) and [after the built-in safety check ends](/docs/third-party/claude-desktop/gateway-auto-mode#what-users-see-after-the-built-in-safety-check-ends)

## Related gateway tasks

Follow the guide for your task:

* Set up single sign-on [with Okta](/docs/third-party/claude-desktop/gateway-sso#use-okta-as-the-identity-provider), or [map users at the gateway](/docs/third-party/claude-desktop/gateway-sso#map-users-at-the-gateway)
* Control [refresh tokens and session lifetime](/docs/third-party/claude-desktop/gateway-sso#refresh-tokens-and-session-lifetime), or write the [single sign-on configuration keys](/docs/third-party/claude-desktop/gateway-sso#single-sign-on-configuration-keys) yourself, including the **Identity provider sign-in (OIDC)** credential kind
* Let sessions use the [full context window](/docs/third-party/claude-desktop/gateway-context-window), including [Code sessions on 1M models](/docs/third-party/claude-desktop/gateway-context-window#compaction-in-code-sessions-on-1m-models) and [model IDs that sessions don't recognize](/docs/third-party/claude-desktop/gateway-context-window#context-window-for-unrecognized-model-ids)
* Meet the requirements for [preserved thinking](/docs/third-party/claude-desktop/gateway-requirements#gateway-requirements-for-preserved-thinking)
* Turn [MCP tool search](/docs/third-party/claude-desktop/gateway-requirements#mcp-tool-search) on or off
* [Block requests at a spend limit](/docs/third-party/claude-desktop/gateway-spend-limits) with your own message, or [warn users first](/docs/third-party/claude-desktop/gateway-spend-limits#warn-users-before-the-spend-limit)
* [Refuse a message under your content policy](/docs/third-party/claude-desktop/gateway-requirements#refuse-a-message-under-your-content-policy) with your own message
* [Troubleshoot](/docs/third-party/claude-desktop/gateway-troubleshooting) gateway errors

## Configuration keys

To write the configuration yourself, set `inferenceProvider` to `gateway`, and supply the base URL and credentials with these keys.

To send additional HTTP headers on every inference request (tenant routing, org IDs, and similar), set [`inferenceCustomHeaders`](/docs/third-party/claude-desktop/configuration#inferencecustomheaders), which applies to all providers. To send a value that differs by chat, task, or Code session, such as a client's code, give a tag a [`header`](/docs/third-party/claude-desktop/usage-tags#see-cost-by-tag-at-your-gateway-or-provider).
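
A minimal sketch of a static API key configuration follows, printed as JSON. The key value and the header name are placeholders, and the object shape of `inferenceCustomHeaders` is an assumption. Your MDM profile may encode these values differently, so compare against a file from **Export**.

```python
import json

config = {
    "inferenceProvider": "gateway",
    # No trailing /v1: the app adds /v1/messages.
    "inferenceGatewayBaseUrl": "https://llm-gateway.example.corp",
    "inferenceGatewayApiKey": "replace-with-gateway-key",  # Placeholder.
    "inferenceGatewayAuthScheme": "bearer",  # Or "x-api-key".
    # Assumption: header names map to values. The header name is hypothetical.
    "inferenceCustomHeaders": {"X-Example-Tenant": "example-org"},
}

print(json.dumps(config, indent=2))
```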

[Entry labels](/docs/third-party/claude-desktop/configuration#entry-labels) explains what each label on a key's entry means.

#### `inferenceGatewayBaseUrl`

string

Consent required (A value that a bootstrap server delivers applies only after the user approves it, unless machine-scoped device management set that server's address. The trustBootstrapDelivery key overrides that default. A value set in an MDM profile, the local configuration file or the Enterprise Admin Console needs no approval.)

Origin-pinned (A URL that a bootstrap server delivers must share the origin of bootstrapUrl, or Claude Desktop drops it. The limit is lifted when bootstrapOidc is set, and it does not apply to a value set in an MDM profile, the local configuration file or the Enterprise Admin Console.)

Since 1.2581.0

**Gateway base URL.** Full URL of the inference gateway endpoint.

***

#### `inferenceGatewayApiKey`

string

Since 1.2581.0

**Gateway API key.** API key for the configured inference gateway.

***

#### `inferenceGatewayAuthScheme`

enum

Default: `bearer`

Since 1.3036.0

**Gateway auth scheme.** How the gateway credential is sent on the wire (`Authorization: Bearer` or `x-api-key` header).

One of: `bearer` (default), `x-api-key`

> [!WARNING]
>
> **Deprecated**
>
> * `inferenceGatewayAuthScheme: "sso"`: use `inferenceCredentialKind: "interactive"` instead. The original value will keep working, and no end date has been set.

***

#### `inferenceGatewayOidcAuthFlow`

enum

Since 1.25927.0

**Gateway sign-in flow.** How the IdP sign-in runs: system browser (default) or the OS Microsoft Entra broker.

One of: `browser`, `broker`

> [!WARNING]
>
> **Deprecated**
>
> * Use `inferenceIdpAuthFlow` together with `inferenceIdpOidc` once every desktop in the fleet is on a release that reads them. The original key will keep working, and no end date has been set.

> **More detail**
>
> * **`browser`:** register the redirect URI `http://127.0.0.1:<port>/callback` with your identity provider (for Entra, `http://127.0.0.1/callback`).
> * **`broker`:** uses Web Account Manager on Windows or Company Portal on macOS, and does not work on Linux. It can satisfy Conditional Access device and token-protection policies.
>
> `broker` needs Microsoft Entra ID, with the `issuer` in `inferenceGatewayOidc` set to `https://login.microsoftonline.com/{tenant-id}/v2.0`. Add the redirect URIs from [Register the Entra ID application](https://claude.com/docs/third-party/claude-desktop/entra-broker#register-the-entra-id-application).

***

#### `inferenceGatewayOidc`

object

Consent required (A value that a bootstrap server delivers applies only after the user approves it, unless machine-scoped device management set that server's address. The `trustBootstrapDelivery` key overrides that default. A value set in an MDM profile, the local configuration file, or the Enterprise Admin Console needs no approval.)

Since 1.6889.0

**Gateway SSO IdP (OIDC).** External IdP for gateway sign-in. The user’s token from this issuer is sent to the gateway as the Bearer credential.

> [!WARNING]
>
> **Deprecated**
>
> * Use `inferenceIdpOidc` with `inferenceCredentialKind: "external-idp"` once every desktop in the fleet is on a release that reads them. The original key will keep working, and no end date has been set.

> **More detail**
>
> Used with `inferenceCredentialKind` set to `interactive`. Leave it unset for a gateway that runs its own sign-in and serves `<baseUrl>/.well-known/oauth-authorization-server`.
>
> Your gateway must check the token's audience (`aud`). Otherwise it accepts any token from your tenant.
>
> Register the redirect URI given under `inferenceGatewayOidcAuthFlow`.

> **Child attributes (12)**
>
> **clientId** `string` *required*
>
> OAuth client ID of the desktop app registration at your identity provider (public client, PKCE).
>
> **issuer** `string`
>
> HTTPS issuer with OIDC discovery. Set this, or set the authorization and token URLs instead.
>
> > **More detail**
> >
> > Enter your identity provider's discovery URL without `/.well-known/openid-configuration`. End it with a slash if the `issuer` value in the discovery document ends with a slash.
>
> **authorizationUrl** `string`
>
> HTTPS authorization endpoint. Used with the token URL when no issuer is set.
>
> **tokenUrl** `string`
>
> HTTPS token endpoint. Used with the authorization URL when no issuer is set.
>
> **bearerTokenType** `enum` (default: id_token)
>
> Which token to send as the bearer. Use `access_token` for a gateway, proxy, or server that validates tokens as an OAuth resource server.
>
> One of: `id_token` (default), `access_token`
>
> > **More detail**
> >
> > An ID token's audience (`aud`) is `clientId`. An access token's audience must be your gateway, proxy, or server.
> >
> > With Entra ID the scopes decide the audience, so add its API scope to `scopes`, such as `api://<server-app-id>/.default`.
>
> **scopes** `string`
>
> Space-separated scopes. In access-token mode, add the API scope of your gateway, proxy, or server. The app then adds `offline_access` unless `appendOfflineAccess` is `false`.
>
> > **More detail**
> >
> > When unset, the browser sign-in requests `openid profile email offline_access`.
> >
> > In ID-token mode, `offline_access` is not added to scopes that you set. Include it yourself, or users sign in again each time the token expires.
>
> **appendOfflineAccess** `boolean` (default: true)
>
> In access-token mode, add `offline_access` to `scopes` so the identity provider returns a refresh token for silent refresh.
>
> > **More detail**
> >
> > Turn off only if your authorization server rejects `offline_access` as an unknown scope. Then add the server’s own refresh-token scope to `scopes`.
>
> **resource** `string`
>
> Access-token audience of the gateway or proxy: an https URL or an AD FS relying-party identifier. Leave unset for Entra ID.
>
> > **More detail**
> >
> > Use it only with `bearerTokenType` set to `access_token`, and only if your identity provider supports RFC 8707. After you change it, users must sign in again.
> >
> > For AD FS, enter one of the relying-party trust's identifiers. A value with no scheme is sent as `https://<value>`, so a plain name or GUID does not match. Add an `https://…` or `urn:…` identifier to the trust and enter that.
>
> **redirectPort** `integer`
>
> Fixed loopback port for the sign-in redirect. Leave unset to use a free port each time.
>
> > **More detail**
> >
> > Leave unset for Entra ID, which accepts any loopback port. Set it for an identity provider that requires an exact port match, such as Okta. Register `http://127.0.0.1:<port>/callback` there, or `http://localhost:<port>/callback` if `redirectHost` is `localhost`.
>
> **redirectHost** `enum`
>
> Use `localhost` only if your IdP’s registered redirect URI specifies it.
>
> One of: `127.0.0.1`, `localhost`
>
> **additionalRedirectReferrerHosts** `string`
>
> Space-separated hostnames also accepted as the referrer of the sign-in callback, besides the authorization URL’s host.
>
> > **More detail**
> >
> > If the app rejects the sign-in callback because of its referrer, the app log names the rejected host. Add that hostname here.
>
> **browserFallback** `boolean`
>
> With the broker sign-in flow, continue in the system browser if the OS broker is missing or reports a fault.
>
> > **More detail**
> >
> > Register the redirect URIs of both flows, and leave `resource` unset. After a fallback, the app stores any refresh token that the identity provider returns. A Conditional Access policy that checks the device can refuse the browser sign-in.
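
The move off the two deprecated gateway sign-in keys can be sketched as a rename. The `migrate_gateway_sso` function and the sample values are hypothetical. It assumes that the child attributes carry over unchanged, since both keys list the same 12.

```python
# Deprecated key -> replacement key.
RENAMES = {
    "inferenceGatewayOidc": "inferenceIdpOidc",
    "inferenceGatewayOidcAuthFlow": "inferenceIdpAuthFlow",
}


def migrate_gateway_sso(config: dict) -> dict:
    """Hypothetical helper that returns a migrated copy of a configuration."""
    # Assumption: values, including child attributes, carry over as they are.
    migrated = {RENAMES.get(key, key): value for key, value in config.items()}
    if "inferenceGatewayOidc" in config:
        # The replacement key is read with the external-idp credential kind.
        migrated["inferenceCredentialKind"] = "external-idp"
    return migrated


old_config = {
    "inferenceCredentialKind": "interactive",
    "inferenceGatewayOidcAuthFlow": "browser",
    # Placeholder client ID and issuer.
    "inferenceGatewayOidc": {"clientId": "example-client", "issuer": "https://idp.example.corp"},
}
print(migrate_gateway_sso(old_config))
```

Deploy the migrated keys only after every desktop in the fleet is on a release that reads them.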

***

#### `inferenceIdpAuthFlow`

enum

Since 2.7032.0

**Identity provider sign-in flow.** How the identity-provider sign-in runs: system browser (default) or the OS Microsoft Entra broker.

One of: `browser`, `broker`

> **More detail**
>
> * **`browser`:** register the redirect URI `http://127.0.0.1:<port>/callback` with your identity provider (for Entra, `http://127.0.0.1/callback`).
> * **`broker`:** uses Web Account Manager on Windows or Company Portal on macOS, and does not work on Linux. It can satisfy Conditional Access device and token-protection policies.
>
> `broker` needs Microsoft Entra ID, with the `issuer` in `inferenceIdpOidc` set to `https://login.microsoftonline.com/{tenant-id}/v2.0`. Add the redirect URIs from [Register the Entra ID application](https://claude.com/docs/third-party/claude-desktop/entra-broker#register-the-entra-id-application).
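
To catch a `broker` misconfiguration before you deploy, you could lint the two conditions that this key states. This is a sketch with a hypothetical `broker_problems` function and hypothetical platform names. It doesn't check the redirect URIs in your app registration.

```python
import re

# Matches https://login.microsoftonline.com/{tenant-id}/v2.0 for any tenant ID.
ENTRA_ISSUER = re.compile(r"https://login\.microsoftonline\.com/[^/]+/v2\.0")


def broker_problems(config: dict, platform: str) -> list[str]:
    """Hypothetical lint. Assumption: platform is "windows", "macos", or "linux"."""
    if config.get("inferenceIdpAuthFlow", "browser") != "broker":
        return []  # The browser flow is the default and has neither limit.
    problems = []
    if platform == "linux":
        problems.append("broker does not work on Linux")
    issuer = config.get("inferenceIdpOidc", {}).get("issuer", "")
    if not ENTRA_ISSUER.fullmatch(issuer):
        problems.append("broker needs a Microsoft Entra ID v2.0 issuer")
    return problems


config = {
    "inferenceIdpAuthFlow": "broker",
    "inferenceIdpOidc": {"issuer": "https://login.microsoftonline.com/{tenant-id}/v2.0"},
}
print(broker_problems(config, "linux"))  # ['broker does not work on Linux']
```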

***

#### `inferenceIdpOidc`

object

Consent required (A value that a bootstrap server delivers applies only after the user approves it, unless machine-scoped device management set that server's address. The `trustBootstrapDelivery` key overrides that default. A value set in an MDM profile, the local configuration file, or the Enterprise Admin Console needs no approval.)

Since 2.7032.0

**Identity provider (OIDC).** Your organization’s OpenID Connect identity provider. The user’s token is sent as the Bearer credential to your gateway, proxy, or server.

> **More detail**
>
> Used when `inferenceCredentialKind` is `external-idp`. Register the redirect URI given under `inferenceIdpAuthFlow` with your identity provider.
>
> Your gateway, proxy, or server must check the token's audience (`aud`). Otherwise it accepts any token from your tenant.
>
> On Bedrock, set `inferenceBedrockBaseUrl` to a proxy that checks the token, because Amazon Bedrock itself does not accept it. Also list your models in `inferenceModels`.
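
This sketch shows why the audience check matters: a token for another app in the same tenant has a valid issuer, and only `aud` tells it apart. It assumes that a JWT library has already verified the token's signature against your identity provider's keys. The `check_claims` function and the sample values are hypothetical.

```python
import time


def check_claims(claims: dict, issuer: str, audience: str) -> None:
    """Check claims from a token. Assumption: the signature is already verified."""
    if claims.get("iss") != issuer:
        raise PermissionError("unexpected issuer")
    # A JWT audience can be a single string or a list of strings.
    aud = claims.get("aud", [])
    audiences = [aud] if isinstance(aud, str) else aud
    if audience not in audiences:
        raise PermissionError("token was issued for another application")
    if claims.get("exp", 0) <= time.time():
        raise PermissionError("token has expired")


ISSUER = "https://idp.example.corp"  # Placeholder issuer.
other_app = {"iss": ISSUER, "aud": "another-client", "exp": time.time() + 600}
try:
    # For an ID token, the expected audience is clientId.
    check_claims(other_app, ISSUER, audience="example-client")
except PermissionError as error:
    print(error)  # token was issued for another application
```

Most JWT libraries and gateways can run these checks for you, so prefer their settings to custom code.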

> **Child attributes (12)**
>
> **clientId** `string` *required*
>
> OAuth client ID of the desktop app registration at your identity provider (public client, PKCE).
>
> **issuer** `string`
>
> HTTPS issuer with OIDC discovery. Set this, or set the authorization and token URLs instead.
>
> > **More detail**
> >
> > Enter your identity provider's discovery URL without `/.well-known/openid-configuration`. End it with a slash if the `issuer` value in the discovery document ends with a slash.
>
> **authorizationUrl** `string`
>
> HTTPS authorization endpoint. Used with the token URL when no issuer is set.
>
> **tokenUrl** `string`
>
> HTTPS token endpoint. Used with the authorization URL when no issuer is set.
>
> **bearerTokenType** `enum` (default: id_token)
>
> Which token to send as the bearer. Use `access_token` for a gateway, proxy, or server that validates tokens as an OAuth resource server.
>
> One of: `id_token` (default), `access_token`
>
> > **More detail**
> >
> > An ID token's audience (`aud`) is `clientId`. An access token's audience must be your gateway, proxy, or server.
> >
> > With Entra ID the scopes decide the audience, so add its API scope to `scopes`, such as `api://<server-app-id>/.default`.
>
> **scopes** `string`
>
> Space-separated scopes. In access-token mode, add the API scope of your gateway, proxy, or server. The app then adds `offline_access` unless `appendOfflineAccess` is `false`.
>
> > **More detail**
> >
> > When unset, the browser sign-in requests `openid profile email offline_access`.
> >
> > In ID-token mode, `offline_access` is not added to scopes that you set. Include it yourself, or users sign in again each time the token expires.
>
> **appendOfflineAccess** `boolean` (default: true)
>
> In access-token mode, add `offline_access` to `scopes` so the identity provider returns a refresh token for silent refresh.
>
> > **More detail**
> >
> > Turn off only if your authorization server rejects `offline_access` as an unknown scope. Then add the server’s own refresh-token scope to `scopes`.
>
> **resource** `string`
>
> Access-token audience of the gateway or proxy: an https URL or an AD FS relying-party identifier. Leave unset for Entra ID.
>
> > **More detail**
> >
> > Use it only with `bearerTokenType` set to `access_token`, and only if your identity provider supports RFC 8707. After you change it, users must sign in again.
> >
> > For AD FS, enter one of the relying-party trust's identifiers. A value with no scheme is sent as `https://<value>`, so a plain name or GUID does not match. Add an `https://…` or `urn:…` identifier to the trust and enter that.
>
> **redirectPort** `integer`
>
> Fixed loopback port for the sign-in redirect. Leave unset to use a free port each time.
>
> > **More detail**
> >
> > Leave unset for Entra ID, which accepts any loopback port. Set it for an identity provider that requires an exact port match, such as Okta. Register `http://127.0.0.1:<port>/callback` there, or `http://localhost:<port>/callback` if `redirectHost` is `localhost`.
>
> **redirectHost** `enum`
>
> Use `localhost` only if your IdP’s registered redirect URI specifies it.
>
> One of: `127.0.0.1`, `localhost`
>
> **additionalRedirectReferrerHosts** `string`
>
> Space-separated hostnames also accepted as the referrer of the sign-in callback, besides the authorization URL’s host.
>
> > **More detail**
> >
> > If the app rejects the sign-in callback because of its referrer, the app log names the rejected host. Add that hostname here.
>
> **browserFallback** `boolean`
>
> With the broker sign-in flow, continue in the system browser if the OS broker is missing or reports a fault.
>
> > **More detail**
> >
> > Register the redirect URIs of both flows, and leave `resource` unset. After a fallback, the app stores any refresh token that the identity provider returns. A Conditional Access policy that checks the device can refuse the browser sign-in.
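
One reading of how the scope and redirect attributes interact in the browser sign-in is sketched here. Both functions are hypothetical, and the client IDs, the second issuer, and the port number are placeholders.

```python
DEFAULT_SCOPES = "openid profile email offline_access"


def requested_scopes(oidc: dict) -> list[str]:
    """Hypothetical model of the scopes that the browser sign-in requests."""
    scopes = oidc.get("scopes", DEFAULT_SCOPES).split()
    access_mode = oidc.get("bearerTokenType", "id_token") == "access_token"
    # Only access-token mode adds offline_access to scopes that you set.
    if access_mode and oidc.get("appendOfflineAccess", True) and "offline_access" not in scopes:
        scopes.append("offline_access")
    return scopes


def redirect_uri(oidc: dict, free_port: int) -> str:
    """Use the fixed port if set. Assumption: the host defaults to 127.0.0.1."""
    host = oidc.get("redirectHost", "127.0.0.1")
    return f"http://{host}:{oidc.get('redirectPort', free_port)}/callback"


entra = {
    "clientId": "example-client",  # Placeholder.
    "issuer": "https://login.microsoftonline.com/{tenant-id}/v2.0",
    "bearerTokenType": "access_token",
    "scopes": "api://<server-app-id>/.default",
}
exact_port = {
    "clientId": "example-client",  # Placeholder.
    "issuer": "https://idp.example.corp",  # Placeholder.
    "scopes": "openid profile email",  # ID-token mode: offline_access is not added.
    "redirectPort": 53180,  # Placeholder port, registered at the identity provider.
}

print(requested_scopes(entra))  # ['api://<server-app-id>/.default', 'offline_access']
print(requested_scopes(exact_port))  # ['openid', 'profile', 'email']
print(redirect_uri(exact_port, free_port=50000))  # http://127.0.0.1:53180/callback
```

The second configuration requests no `offline_access`, so its users sign in again each time the token expires.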

***

#### `inferenceStreamIdleTimeoutSec`

integer

Range: 300–1,800

Since 1.44121.1

**Stream idle timeout.** Extra seconds to wait for model output on a streaming response that is sending only keep-alive pings. Gateway provider only. Default 300.

> **More detail**
>
> While pings arrive (SSE `ping` events or `:` comment lines), sessions wait at least about five minutes, then this many seconds more. With no pings, each attempt fails a minute or so after this many seconds of silence. An attempt with no response headers fails after 15 minutes at most. On the Code tab, 16 minutes of silence ends the session, so a value above 900 has no further effect on that tab.
>
> While this key is set, it takes priority over `CLAUDE_STREAM_IDLE_TIMEOUT_MS` in Claude Code's managed settings for sessions the app starts.
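
If you write your own proxy, it can send `:` comment lines while the provider is silent, so that sessions keep waiting. This is a minimal sketch, assuming that `upstream` yields one complete SSE event at a time, so a ping never splits an event. The function names and the 15-second interval are hypothetical.

```python
import asyncio
from collections.abc import AsyncIterator
from typing import Optional

PING = b": keep-alive\n\n"  # An SSE comment line, which carries no event data.


async def _next_event(upstream: AsyncIterator[bytes]) -> Optional[bytes]:
    """Return the next upstream event, or None when the stream ends."""
    try:
        return await upstream.__anext__()
    except StopAsyncIteration:
        return None


async def with_keepalive(
    upstream: AsyncIterator[bytes], interval: float = 15.0  # Hypothetical interval.
) -> AsyncIterator[bytes]:
    """Relay upstream events and send a ping after each silent interval."""
    while True:
        pending = asyncio.create_task(_next_event(upstream))
        try:
            # asyncio.wait leaves the task running when the timeout passes.
            while not (await asyncio.wait({pending}, timeout=interval))[0]:
                yield PING
        finally:
            pending.cancel()  # No effect if the task already finished.
        event = pending.result()
        if event is None:
            return
        yield event


async def slow_provider() -> AsyncIterator[bytes]:
    """Hypothetical provider that stays silent before its only event."""
    await asyncio.sleep(0.3)
    yield b'event: message_stop\ndata: {"type": "message_stop"}\n\n'


async def relay() -> list[bytes]:
    return [chunk async for chunk in with_keepalive(slow_provider(), interval=0.05)]


print(asyncio.run(relay()))
```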

***

#### `inferenceGatewayAutoModeServerChecks`

boolean

Since 4.16336.0

**Server-side Auto mode checks.** Sends session details so that your provider can check risky actions. Deprecated for Auto mode: turning it off will cover only shell commands outside Auto mode.

> **More detail**
>
> While this setting is off, shell commands in Manual mode in the Claude tab get no check. A built-in check reviews other risky actions until Anthropic ends it. After that, apps ignore the off setting for those actions. This setting is deprecated in favor of **Allow Auto mode**: turn that off to keep session details from your provider in Code.
>
> While this setting is on, Auto mode requests and Manual mode requests from the Claude tab carry an `anthropic-beta` value and `safeguards`, which holds session details such as rules, folder paths, and a user name. Once the built-in check ends, other modes can also send them for browser actions wherever Auto mode is allowed.
>
> Your gateway must forward the `anthropic-beta` value and `safeguards` unchanged, and return `safeguard_results` and tool-use IDs unchanged. Without the built-in check, a dropped result can block safe actions. If messages fail, turn off both this setting and **Allow Auto mode**, and have users restart.
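
One way to forward these values unchanged is to edit only what the gateway must change and pass everything else through. This sketch assumes that the provider accepts an `x-api-key` header. The function, the route, and the sample values are hypothetical.

```python
import json

# Headers that this gateway replaces or lets its HTTP client set again.
REPLACED_HEADERS = {"authorization", "x-api-key", "host", "content-length", "connection"}


def upstream_request(
    headers: dict, body: bytes, provider_key: str, routes: dict
) -> tuple[dict, bytes]:
    """Hypothetical forwarder that changes only the credential and the model ID."""
    # Drop a short list of headers instead of keeping one, so anthropic-beta survives.
    forwarded = {k: v for k, v in headers.items() if k.lower() not in REPLACED_HEADERS}
    forwarded["x-api-key"] = provider_key  # Assumption: the provider's auth scheme.
    payload = json.loads(body)
    payload["model"] = routes.get(payload["model"], payload["model"])
    # Fields that the gateway doesn't know stay in the payload.
    return forwarded, json.dumps(payload).encode()


out_headers, out_body = upstream_request(
    {"Authorization": "Bearer user-token", "anthropic-beta": "example-beta-value"},
    # example_field is a placeholder for a field that the gateway doesn't know.
    json.dumps({"model": "team-default", "example_field": {"example": True}}).encode(),
    provider_key="example-provider-key",
    routes={"team-default": "claude-sonnet-5"},  # Hypothetical alias.
)
print(out_headers, out_body)
```

Apply the same approach to responses, so that `safeguard_results` and tool-use IDs return to the app as the provider sent them.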

***