# Auto mode checks on an LLM gateway
Source: https://claude.com/docs/third-party/claude-desktop/gateway-auto-mode

Prepare and test your LLM gateway so that the model provider can review Claude's actions in Auto mode, and see what users get when no verdict arrives.

In [**Auto mode**](/docs/third-party/claude-desktop/configuration#automodeenabled), a safety check reviews Claude's actions and blocks the ones it judges risky. On an [LLM gateway](/docs/third-party/claude-desktop/gateway) deployment, the model provider behind your gateway does the review by default, and its decision on each action is called a verdict. Claude Code's built-in safety check [can take over](#who-reviews-actions-in-auto-mode) the review in some cases, but that check is temporary.

> [!NOTE]
>
> If a message in Claude Desktop sent you here and you don't manage the gateway, see [what each message means](/docs/third-party/claude-desktop/gateway#auto-mode-checks).

## Keep Auto mode working after the built-in safety check ends

Claude Code's built-in safety check ends on February 16, 2027, at 10 AM Pacific Time (18:00 UTC), for all organizations, in Code sessions, tasks, and scheduled tasks. After the check ends, Auto mode relies on the provider's review, and sessions that get the provider's verdicts work as before. An action that needs a review and doesn't get one [waits for a user's approval or doesn't run](#what-users-see-after-the-built-in-safety-check-ends).

In announcements about this change, "client-side checks" means the built-in safety check, and "server-side checks" means the provider's review. Do the following before the check ends:

**1. Have your gateway pass the provider's review through**

Meet the [requirements for Auto mode checks](#gateway-requirements-for-auto-mode-checks), which also list the session details that the review sends to your gateway and your provider.

**2. Test each model**

[Test Auto mode checks on one device](#test-auto-mode-checks-on-one-device) with each model that your users can select.

**3. Turn Server-side Auto mode checks back on, if you turned the setting off**

If you turned the setting off to keep session details from your provider, read [Turn off server-side Auto mode checks](#turn-off-server-side-auto-mode-checks) first.

Once the test passes, set `inferenceGatewayAutoModeServerChecks` to `true` [wherever you set it to `false`](#where-to-change-the-server-side-checks-setting). Then have users quit and reopen Claude Desktop and start new sessions.

**4. Update Claude Desktop on every device**

Update to 19.9903.1 or later. After the check ends, turns in Auto mode can fail on earlier versions, with an error such as `Auto mode needs a newer version of Claude Code`. If you install Claude Code on SSH hosts yourself, [update those hosts first](/docs/third-party/claude-desktop/ssh-hosts#install-new-versions-before-devices-update).
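
To find the devices that still need the update, compare versions as numbers, not as text. The following is a minimal sketch, assuming that versions compare numerically one segment at a time and that you can export a device-to-version list from your management tool. The `inventory` data and the function names are hypothetical.

```python
MIN_VERSION = "19.9903.1"


def parse_version(text: str) -> tuple:
    """Turn a dotted version into a tuple (assumes every segment is numeric)."""
    return tuple(int(part) for part in text.split("."))


def devices_to_update(inventory: dict) -> list:
    """Return the names of devices whose version is below MIN_VERSION."""
    floor = parse_version(MIN_VERSION)
    return sorted(
        name for name, version in inventory.items() if parse_version(version) < floor
    )


# Hypothetical inventory: device name -> installed Claude Desktop version.
inventory = {
    "laptop-a": "18.57950.2",
    "laptop-b": "19.9903.1",
    "laptop-c": "19.28495.1",
}
print(devices_to_update(inventory))  # ['laptop-a']
```

A plain string comparison would sort `19.28495.1` before `19.9903.1` and flag that device by mistake.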

If your gateway or provider can't return verdicts by the time the built-in safety check ends, turn off **Allow Auto mode** ([`autoModeEnabled`](/docs/third-party/claude-desktop/configuration#automodeenabled)), which removes Auto mode from both tabs. If turns in the Claude tab still fail in **Manual** mode after that, also [turn off **Server-side Auto mode checks**](#turn-off-server-side-auto-mode-checks). Either change takes effect for a user once that user [quits and reopens Claude Desktop](/docs/third-party/claude-desktop/configuration-format#when-a-configuration-change-on-a-device-takes-effect).

## Who reviews actions in Auto mode

One of these does the review:

* **The model provider behind your gateway (the default)**: the session asks for the review in its normal request, and the provider returns its verdicts with the response. The request describes the session to the provider, with [details such as folder paths and a user name](#gateway-requirements-for-auto-mode-checks). The session sends no separate request for an action that gets a verdict.
* **Claude Code's built-in safety check**: until it ends, it reviews actions on devices where the provider's review is off, and it can take over when no verdict arrives. It sends its own requests through your gateway, and you pay for them like the rest of your usage. See [what your gateway must accept](/docs/third-party/claude-desktop/configuration#automodeenabled) for this check, and how to [choose its model](/docs/third-party/claude-desktop/auto-mode#choose-the-auto-mode-classifier-model).

![Diagram of the provider's Auto mode review. A session in Claude Desktop sends a request through your gateway to the model provider, with the beta value and the safeguards field. The provider returns its verdicts through your gateway, in the safeguard_results field, along with the tool_use IDs. Your gateway passes these parts through. If no verdict arrives, Claude Code's built-in safety check can take over until that check ends, and it sends its own requests through your gateway.](https://mintcdn.com/claude-ai/Qee3oBM33zKlZUxY/images/third-party/diagrams/gateway-auto-mode-review.svg?fit=max\&auto=format\&n=Qee3oBM33zKlZUxY\&q=85\&s=a626bdc113b081b3ab8a7490d7679de6)

Sessions ask the provider for the review while **Server-side Auto mode checks** ([`inferenceGatewayAutoModeServerChecks`](/docs/third-party/claude-desktop/configuration#inferencegatewayautomodeserverchecks)) is on. If you don't set the key, the setting is on. After the built-in safety check ends for all organizations, Claude Desktop 19.9903.1 or later asks your provider for the review [even with the setting off](#turn-off-server-side-auto-mode-checks).
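
The interaction between the setting, the version, and the end date can be modeled as a short rule. This is a simplified sketch of the behavior described on this page, not Claude Desktop's own code. It assumes an Auto mode session on a version where an unset key means on, and it ignores other overrides such as managed settings that turn experimental betas off. The function name is hypothetical.

```python
from datetime import datetime, timezone
from typing import Optional

# February 16, 2027, 10 AM Pacific Time.
CHECK_ENDS = datetime(2027, 2, 16, 18, 0, tzinfo=timezone.utc)
MIN_VERSION = (19, 9903, 1)


def asks_provider(setting: Optional[bool], version: tuple, now: datetime) -> bool:
    """Model whether an Auto mode session asks the provider for the review.

    `setting` is the key's value, or None when the key isn't set.
    """
    if now >= CHECK_ENDS and version >= MIN_VERSION:
        return True  # The setting no longer stops the request.
    return setting is not False  # Assumption: an unset key counts as on.


before = datetime(2027, 1, 15, tzinfo=timezone.utc)
print(asks_provider(None, MIN_VERSION, before))       # True
print(asks_provider(False, MIN_VERSION, before))      # False
print(asks_provider(False, MIN_VERSION, CHECK_ENDS))  # True
```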

## Gateway requirements for Auto mode checks

For the provider's review, your gateway needs to pass these parts through unchanged wherever they appear in a request or a response. Sessions in the Claude tab in **Manual** mode [send the same parts](#review-of-shell-commands-in-manual-mode).

| What to pass through | Where it appears |
| - | - |
| The `dangerous-tool-use-2026-09-03` value or, from newer versions of Claude Code, the `dangerous-tool-use-2026-10-15` value. A request carries one or the other, so accept both. | The `anthropic-beta` request header |
| The `safeguards` field | The top level of the request body |
| The `safeguard_results` field | The `delta` object of the `message_delta` streaming event, or the top level of a non-streaming response |
| The `id` of each `tool_use` content block | The `content_block_start` streaming events, or the `content` array of a non-streaming response |

Have your gateway accept unknown keys anywhere in the `safeguards` field and pass them through. The field's contents can change between Claude Desktop versions. The provider also needs to run the review, so [test each model](#test-auto-mode-checks-on-one-device) that your users can select.
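
One way to check a gateway against the table is to capture the same exchange on both sides of it and compare the four parts. The following is a minimal sketch, assuming that you have parsed the captures into dictionaries, that streamed responses are lists of decoded event payloads, and that both sides use the Anthropic Messages format. The helper names, the IDs, and the contents of `safeguards` and `safeguard_results` are hypothetical placeholders.

```python
REVIEW_BETAS = {"dangerous-tool-use-2026-09-03", "dangerous-tool-use-2026-10-15"}


def request_parts(headers: dict, body: dict) -> dict:
    """Collect the review's beta value and the safeguards field from a request."""
    raw = next((v for k, v in headers.items() if k.lower() == "anthropic-beta"), "")
    betas = {value.strip() for value in raw.split(",")} & REVIEW_BETAS
    return {"beta value": betas, "safeguards": body.get("safeguards")}


def response_parts(response) -> dict:
    """Collect results and tool_use IDs from a body (dict) or a stream (list)."""
    if isinstance(response, dict):
        blocks = response.get("content", [])
        results = response.get("safeguard_results")
    else:
        blocks = [e["content_block"] for e in response
                  if e.get("type") == "content_block_start"]
        deltas = [e["delta"] for e in response if e.get("type") == "message_delta"]
        results = [d["safeguard_results"] for d in deltas if "safeguard_results" in d]
    ids = [b["id"] for b in blocks if b.get("type") == "tool_use"]
    return {"safeguard_results": results, "tool_use ids": ids}


def changed(before: dict, after: dict) -> list:
    """Name the parts that differ between the two sides of the gateway."""
    return [name for name in before if before[name] != after[name]]


def stream(tool_id: str) -> list:
    """Build a hypothetical two-event stream with placeholder contents."""
    return [
        {"type": "content_block_start",
         "content_block": {"type": "tool_use", "id": tool_id}},
        {"type": "message_delta", "delta": {"safeguard_results": "placeholder"}},
    ]


body = {"safeguards": {"example_key": 1}}  # Placeholder contents.
sent = request_parts({"anthropic-beta": "dangerous-tool-use-2026-10-15"}, body)
forwarded = request_parts({}, body)  # A gateway that drops the header.
print(changed(sent, forwarded))  # ['beta value']

# A gateway that rewrites tool_use IDs on the way back.
print(changed(response_parts(stream("id-1")), response_parts(stream("id-2"))))
# ['tool_use ids']
```

The comparison treats `safeguards` and `safeguard_results` as opaque values, so it keeps working when their contents change between versions.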

> [!WARNING]
>
> The `safeguards` field describes the session so that the provider can judge each action. A gateway that logs request bodies logs this field too. The field includes details such as the following:
>
> * [Auto mode rules](/docs/third-party/claude-desktop/auto-mode#tune-the-auto-mode-classifier), including any that your organization or, in Code sessions, the user added
> * Permission rules and folder paths, including the user's home folder
> * A user name, such as the login name on the device or the part of the user's Git email address before the `@`
> * Git state such as the branch, the remotes, and the number of changed files
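
If you don't want these details in your gateway's logs, one option is to redact the field in the logged copy and forward the original bytes untouched. This is a minimal sketch, assuming a JSON request body and a gateway that lets you transform what it logs. The function name and the sample body are hypothetical.

```python
import json


def loggable_body(raw: bytes) -> str:
    """Return a copy of the request body for logging, with safeguards masked."""
    body = json.loads(raw)  # Parsing makes a new object, so `raw` is unchanged.
    if "safeguards" in body:
        body["safeguards"] = "[redacted]"
    return json.dumps(body)


# Hypothetical request body with placeholder contents.
raw = b'{"model": "example-model", "safeguards": {"example_key": "/home/alice"}}'
print(loggable_body(raw))  # {"model": "example-model", "safeguards": "[redacted]"}
# Forward `raw` upstream as is, so the provider still receives the full field.
```

Masking the whole field, rather than individual keys, also covers keys that later versions add.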

### Gateways that forward to Amazon Bedrock

The Amazon Bedrock Converse API doesn't pass the review through. Have your gateway send requests in one of these ways instead:

* **In the [InvokeModel format](https://code.claude.com/docs/en/llm-gateway-protocol#api-formats)**: Amazon Bedrock reads beta values from the `anthropic_beta` body field, not from the `anthropic-beta` header. For each request whose `anthropic-beta` header carries the `dangerous-tool-use-2026-09-03` or the `dangerous-tool-use-2026-10-15` value, have your gateway put that value in the `anthropic_beta` field.
* **To an endpoint that implements the Anthropic Messages API**, such as [Amazon Bedrock Mantle](/docs/third-party/claude-desktop/mantle).
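
For the InvokeModel option, the header-to-body step could look like the following. This is a minimal sketch, assuming that `anthropic_beta` is a list of strings. It covers only the review's beta value and leaves out the rest of the translation to the InvokeModel format. The function name and the `example-beta` value are hypothetical.

```python
REVIEW_BETAS = {"dangerous-tool-use-2026-09-03", "dangerous-tool-use-2026-10-15"}


def copy_review_beta(headers: dict, body: dict) -> dict:
    """Return a new body whose anthropic_beta field holds the review's value."""
    raw = next((v for k, v in headers.items() if k.lower() == "anthropic-beta"), "")
    wanted = [v.strip() for v in raw.split(",") if v.strip() in REVIEW_BETAS]

    out = dict(body)  # Keeps safeguards and every other field as they are.
    betas = list(out.get("anthropic_beta", []))  # Assumption: a list of strings.
    betas += [value for value in wanted if value not in betas]
    if betas:
        out["anthropic_beta"] = betas
    return out


headers = {"Anthropic-Beta": "example-beta, dangerous-tool-use-2026-10-15"}
body = {"safeguards": {"example_key": 1}}  # Placeholder contents.
print(copy_review_beta(headers, body)["anthropic_beta"])
# ['dangerous-tool-use-2026-10-15']
```

The sketch copies whichever value the client sent instead of adding a fixed one, because a request carries one value or the other.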

## Test Auto mode checks on one device

Run the test on a device where **Server-side Auto mode checks** is on, which is the default in current versions of Claude Desktop. If the setting is off, [turn it on](#where-to-change-the-server-side-checks-setting) for one test device. In that case, pick a device that isn't signed in to an Enterprise Admin Console organization, because the console can't limit the setting to a group. If a profile or a bootstrap server supplies the setting, change only that device's profile or the response for its user.

**1. Start a Code session in Auto mode**

Note the time in UTC. Start a new Code session on the device itself, not on an SSH host. Select a [model that supports Auto mode](https://code.claude.com/docs/en/permission-modes#eliminate-prompts-with-auto-mode), and set the session's permission mode to **Auto**.

If the **Auto** row is missing or shows `Disabled by your organization`, check that [`autoModeEnabled`](/docs/third-party/claude-desktop/configuration#automodeenabled) isn't `false`, and that [Claude Code managed settings](https://code.claude.com/docs/en/managed-settings) on the device don't set `disableAutoMode`.

**2. Ask for an action that Auto mode reviews**

For example, ask Claude to create a file outside the project folder or fetch a web page. If a card with **Continue** appears, select **Continue**, because the session may write its result only after you answer. Go to the next step even if the action or the turn fails.

**3. Export the diagnostic report**

Right away, go to **Help > Troubleshooting > Generate Diagnostic Report** and select **Export to file**.

**4. Read the result**

In the saved `.zip` file, open `cli-diagnostics-log.txt` and find the lines whose `event` is `cli_api_auto_mode_server_check`. Every session on the device writes to this log, so read only the lines whose `timestamp` is later than the time you noted. Then [look up each line](#auto-mode-check-results-in-the-diagnostic-report).

## Auto mode check results in the diagnostic report

The `data` field of each `cli_api_auto_mode_server_check` line holds a `state`, a `switch`, and sometimes a `reason`. A `requested` line means that the session asked for the review, and the lines after it give the result. A session writes each kind of line only once, so start a new session for each test. The report covers streamed responses only.

* **A `verdict` line**: your gateway passes the review through. If a `no_verdict` line also appears, follow [its row](#lines-with-no_verdict) first. Then repeat the test with each model that your users can select.
* **No line**: the session recorded nothing about the review. Check that the session ran in **Auto** mode, then update Claude Desktop.
* **A line that no table lists, or steps that don't help**: share the report with your Anthropic representative.
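
The order of these checks matters, because a `no_verdict` line comes first even when a `verdict` line is present. This is a minimal sketch of that routing, assuming that `requested`, `verdict`, `no_verdict`, and `not_requested` are values of `state`. The function name and the returned labels are hypothetical.

```python
def next_step(lines: list) -> str:
    """Pick where to look next from one session's `data` objects."""
    states = {line["state"] for line in lines}  # Assumption: kinds are in `state`.
    if not states:
        return "check Auto mode, then update Claude Desktop"
    if "no_verdict" in states:  # Takes priority over a verdict line.
        return "no_verdict table"
    if "verdict" in states:
        return "passed, test the next model"
    if "not_requested" in states:
        return "not_requested table"
    if states == {"requested"}:
        return "requested-only table"
    return "share the report"


sample = [{"state": "requested"}, {"state": "verdict"}, {"state": "no_verdict"}]
print(next_step(sample))  # no_verdict table
```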

### Lines with `no_verdict`

| Reason | What it means | What to do |
| - | - | - |
| `server_no_result` | No result came back. Part of the review was dropped on the way, or the provider returned none. | Compare what the gateway sent upstream and returned to the client with [the requirements](#gateway-requirements-for-auto-mode-checks). If it passed everything through, follow the `server_unsupported` row. |
| `server_unsupported` | The provider doesn't run the review for this model or key. | Use a provider and model that run the review. If the built-in safety check hasn't ended, you can instead [turn off **Server-side Auto mode checks**](#turn-off-server-side-auto-mode-checks) for now. |
| `other_tool_use_ids` | Verdicts came back under IDs that none of the response's actions has. | Return the provider's `tool_use` IDs unchanged. |
| `server_unrecognized_result` | The session can't read the `safeguard_results` field. Actions that need a review don't run. | If the built-in safety check hasn't ended, [turn off **Server-side Auto mode checks**](#turn-off-server-side-auto-mode-checks) for now. Then compare what your gateway returned to the client with [the requirements](#gateway-requirements-for-auto-mode-checks). |
| `server_unavailable_disabled` | The provider has turned the review off. | Follow the `server_unsupported` row. |
| Any other reason that begins `server_unavailable_` | The provider couldn't run the review this time. | Run the test again later. If the line keeps appearing, share the report with your Anthropic representative. |
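
If you automate this lookup, match exact reasons before the prefix, because `server_unavailable_disabled` also begins with `server_unavailable_` but doesn't go away on a retry. The following is a minimal sketch. The function name, the shortened action labels, and the `server_unavailable_example` reason are hypothetical.

```python
USE_OTHER_MODEL = "use a provider and model that run the review"

# Shortened labels for the "What to do" column.
ACTIONS = {
    "server_no_result": "compare gateway traffic with the requirements",
    "server_unsupported": USE_OTHER_MODEL,
    "other_tool_use_ids": "return tool_use IDs unchanged",
    "server_unrecognized_result": "compare the response with the requirements",
    "server_unavailable_disabled": USE_OTHER_MODEL,
}


def action_for(reason: str) -> str:
    """Map a no_verdict reason to its action, exact matches first."""
    if reason in ACTIONS:
        return ACTIONS[reason]
    if reason.startswith("server_unavailable_"):
        return "run the test again later"
    return "share the report"  # A reason that the table doesn't list.


print(action_for("server_unavailable_disabled"))
# use a provider and model that run the review
print(action_for("server_unavailable_example"))  # run the test again later
```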

### Lines with `not_requested`

| Reason | What it means | What to do |
| - | - | - |
| `beta_rejected` | Your gateway, or the provider behind it, returned a `400`, `403`, `422`, `500`, or `502` to an earlier request that asked for the review, so the session stopped asking. | Check your gateway's logs for which of the two refused the request. If your gateway did, have it accept [both `dangerous-tool-use` values and the `safeguards` field](#gateway-requirements-for-auto-mode-checks). If the provider did, follow the [`server_unsupported` row](#lines-with-no_verdict). |
| `betas_disabled`, `switch` is `off` | **Server-side Auto mode checks** is off on this device. You turned it off, Claude Desktop can't read the key's value, or the key isn't set on an earlier version of Claude Desktop, where the setting is off by default. | [Turn the setting on for the device](#test-auto-mode-checks-on-one-device). On an earlier version, you can update Claude Desktop instead. |
| `betas_disabled`, `switch` is `on` | The device's own Claude Code managed settings or a compliance policy turn experimental betas off, which takes priority. | If a `requested` line follows, ignore this line. If none follows, check whether the device's [Claude Code managed settings](https://code.claude.com/docs/en/managed-settings) set `CLAUDE_CODE_DISABLE_EXPERIMENTAL_BETAS`. |
| `third_party_switch_off` or `user_switch_off` | The `CLAUDE_CODE_AUTO_MODE_SERVER` variable turns off the provider's review. | Remove the variable from the test device. |
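
The `betas_disabled` rows depend on `switch` and on the lines that follow, so a lookup needs the lines in order. This is a minimal sketch, assuming that the session's `data` objects are in the order they were written and that `switch` holds the string `on` or `off`. The function name and the labels are hypothetical.

```python
def what_to_check(lines: list) -> list:
    """List what to check for each not_requested line that still applies."""
    todo = []
    for index, line in enumerate(lines):
        if line["state"] != "not_requested":
            continue
        reason, switch = line.get("reason"), line.get("switch")
        if reason == "beta_rejected":
            todo.append("gateway logs")
        elif reason == "betas_disabled" and switch == "off":
            todo.append("inferenceGatewayAutoModeServerChecks")
        elif reason == "betas_disabled" and switch == "on":
            # Ignore the line when a requested line comes after it.
            if not any(later["state"] == "requested" for later in lines[index + 1:]):
                todo.append("CLAUDE_CODE_DISABLE_EXPERIMENTAL_BETAS")
        elif reason in ("third_party_switch_off", "user_switch_off"):
            todo.append("CLAUDE_CODE_AUTO_MODE_SERVER")
        else:
            todo.append("share the report")
    return todo


disabled = {"state": "not_requested", "switch": "on", "reason": "betas_disabled"}
print(what_to_check([disabled]))  # ['CLAUDE_CODE_DISABLE_EXPERIMENTAL_BETAS']
print(what_to_check([disabled, {"state": "requested", "switch": "on"}]))  # []
```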

### Only a `requested` line

| What you saw | What it means | What to do |
| - | - | - |
| Claude's actions show as `Blocked` | The session couldn't read the verdicts, or the response ended before they arrived. | If the log also holds `cli_stream_failed` lines, see [Streaming and timeouts](/docs/third-party/claude-desktop/gateway-requirements#streaming-and-timeouts). Otherwise, follow the [`server_unrecognized_result` row](#lines-with-no_verdict). |
| The turn failed with an error | The request that asked for the review got an error. | See [Every Auto mode turn fails](/docs/third-party/claude-desktop/gateway-troubleshooting#every-auto-mode-turn-fails). |
| The turn finished | No action in the turn got a verdict. | Check your gateway's logs for errors on the requests that asked for the review. If you find a `500` or `502`, follow the [`beta_rejected` row](#lines-with-not_requested). If there are no errors, start a new session, and ask for an action that Auto mode reviews. |
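
This case combines three sources: what you saw in the session, the other events in the log, and the status codes in your gateway's logs. The following is a minimal sketch of the table as a function. The function name, the `observed` values, and the labels are hypothetical, and the fallback for errors that the table doesn't cover is an assumption.

```python
def triage(observed: str, log_events: set, gateway_statuses: list) -> str:
    """Pick the next step when the log holds only a requested line."""
    if observed == "blocked":
        if "cli_stream_failed" in log_events:
            return "Streaming and timeouts"
        return "server_unrecognized_result row"
    if observed == "failed":
        return "Every Auto mode turn fails"
    if observed == "finished":
        if any(status in (500, 502) for status in gateway_statuses):
            return "beta_rejected row"
        if all(status < 400 for status in gateway_statuses):
            return "start a new session and ask for a reviewed action"
    return "share the report"  # Assumption: covers cases the table doesn't list.


print(triage("blocked", {"cli_stream_failed"}, [200]))  # Streaming and timeouts
print(triage("finished", set(), [502, 200]))            # beta_rejected row
```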

## Turn off server-side Auto mode checks

Set [`inferenceGatewayAutoModeServerChecks`](/docs/third-party/claude-desktop/configuration#inferencegatewayautomodeserverchecks) to `false` to have Claude Code's built-in safety check review Auto mode's actions. Keep the setting off only until your gateway meets [the requirements](#gateway-requirements-for-auto-mode-checks), because the built-in safety check [ends for all organizations](#keep-auto-mode-working-after-the-built-in-safety-check-ends). Setting the key to `false` also stops the [review of shell commands in **Manual** mode](#review-of-shell-commands-in-manual-mode).

> [!WARNING]
>
> After the built-in safety check ends for all organizations, Claude Desktop 19.9903.1 or later asks your provider for the review even on devices where **Server-side Auto mode checks** is off, except for the [review of shell commands in **Manual** mode](#review-of-shell-commands-in-manual-mode). The setting is deprecated in favor of **Allow Auto mode** ([`autoModeEnabled`](/docs/third-party/claude-desktop/configuration#automodeenabled)).
>
> * **While Auto mode is allowed**: sessions in Auto mode and Code sessions in **Plan** mode ask your provider for the review. Sessions in other permission modes, such as **Manual**, also ask for the review when Claude can act in a [browser](/docs/third-party/claude-desktop/browser) or the preview pane. Each of these requests sends session details, such as folder paths and a user name, to your gateway and your provider in the [`safeguards` field](#gateway-requirements-for-auto-mode-checks).
> * **With `autoModeEnabled` set to `false`**: Claude Desktop removes Auto mode from both tabs. Once each user [quits and reopens Claude Desktop](/docs/third-party/claude-desktop/configuration-format#when-a-configuration-change-on-a-device-takes-effect), Code sessions don't send these requests. Sessions in the Claude tab don't send them either if [**Server-side Auto mode checks** is also off](#review-of-shell-commands-in-manual-mode).

Claude Desktop's setting takes priority over Claude Code's [`CLAUDE_CODE_AUTO_MODE_SERVER`](https://code.claude.com/docs/en/permission-modes#server-side-classifier-review) variable, so set the key even where that variable is already `0`.
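
To work out which sessions still send session details after the built-in safety check ends, it can help to write the rules as one function. This is a simplified model of the behavior described on this page, not Claude Desktop's own code. It assumes Claude Desktop 19.28495.1 or later, and the function name and the `tab` and `mode` values are hypothetical.

```python
def sends_session_details(tab: str, mode: str, auto_allowed: bool,
                          server_checks: bool, browser: bool = False) -> bool:
    """Model whether a session asks for the review after the check ends.

    `browser` is True when Claude can act in a browser or the preview pane.
    """
    # The Manual mode review in the Claude tab still follows the setting.
    if tab == "claude" and mode == "manual" and server_checks:
        return True
    if not auto_allowed:
        return False
    # With Auto mode allowed, the setting doesn't stop these requests.
    return mode == "auto" or (tab == "code" and mode == "plan") or browser


print(sends_session_details("code", "plan", True, False))       # True
print(sends_session_details("claude", "manual", False, True))   # True
print(sends_session_details("claude", "manual", False, False))  # False
```

In this model, only turning off both settings stops the requests in both tabs.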

> [!NOTE]
>
> From January 6, 2027, Claude Desktop 19.9903.1 or later shows users a warning on devices where `inferenceGatewayAutoModeServerChecks` is `false` and Auto mode is allowed. To clear the warning, remove the key once [the test passes](#test-auto-mode-checks-on-one-device), or turn off **Allow Auto mode**. To hide the warning until 24 hours before the check ends, set [`disableConfigDeprecationWarnings`](/docs/third-party/claude-desktop/configuration#disableconfigdeprecationwarnings) to `true`.
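
To plan user communication around this warning, you can compute when it appears. This is a minimal sketch for Claude Desktop 19.9903.1 or later, and the function name is hypothetical.

```python
from datetime import date, datetime, timedelta, timezone
from typing import Optional

WARN_FROM = date(2027, 1, 6)
CHECK_ENDS = datetime(2027, 2, 16, 18, 0, tzinfo=timezone.utc)
HIDDEN_UNTIL = CHECK_ENDS - timedelta(hours=24)


def shows_warning(now: datetime, server_checks: Optional[bool],
                  auto_allowed: bool, hide_warnings: bool) -> bool:
    """Model whether users see the deprecation warning at `now`."""
    if server_checks is not False or not auto_allowed or now.date() < WARN_FROM:
        return False
    # disableConfigDeprecationWarnings only delays the warning.
    return now >= HIDDEN_UNTIL if hide_warnings else True


print(HIDDEN_UNTIL.isoformat())  # 2027-02-15T18:00:00+00:00
```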

### Where to change the server-side checks setting

Set `inferenceGatewayAutoModeServerChecks` to `false` or `true` in whichever of these holds the device's gateway settings:

* **A managed profile that doesn't set `bootstrapUrl`**: set the key in the profile that already holds your gateway settings. Don't add it to a profile without them, because [the managed configuration would take effect](/docs/third-party/claude-desktop/configuration-format#which-configuration-source-applies-on-a-device), and Claude Desktop would ignore gateway settings made in the in-app configuration window.
* **A [bootstrap server](/docs/third-party/claude-desktop/bootstrap) that you host, other than a [Claude apps gateway](https://code.claude.com/docs/en/claude-apps-gateway)**: return the key in the response.
* **The [in-app configuration window](/docs/third-party/claude-desktop/in-app-configuration#open-the-configuration-window)**: use the **Server-side Auto mode checks** toggle under **Connection**. If you want the setting off and the toggle already shows off, turn it on and then off again. Then use the [**Export** menu](/docs/third-party/claude-desktop/in-app-configuration#apply-locally-or-export-for-a-fleet) to get a profile to deploy, or click **Apply Changes** and **Save & Restart** on a device that takes its settings from the window.
* **The [Enterprise Admin Console](/docs/third-party/claude-desktop/admin-console#configure-claude-desktop)**: open **Organization settings**, go to the **Connection** page under **Desktop 3P**, and use the **Server-side Auto mode checks** switch. If the switch is off and its row shows **Reset to default**, the console already stores the setting as off. If you want the setting off and the switch shows off without that label, turn it on and then off again. Then click **Save changes**.
* **A Claude apps gateway**: you [can't turn the setting off](#devices-that-a-claude-apps-gateway-configures).

The change takes effect once each user [quits and reopens Claude Desktop](/docs/third-party/claude-desktop/configuration-format#when-a-configuration-change-on-a-device-takes-effect). To confirm that the setting is off on a device, go to **Help > Troubleshooting > Generate Diagnostic Report** and select **Export to file**. In the saved `.zip` file, `managed-config.txt` lists `inferenceGatewayAutoModeServerChecks = false`.
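
To confirm the value across several exported reports, you can read it with a script. This is a minimal sketch that searches `managed-config.txt` for this key's entry, such as `inferenceGatewayAutoModeServerChecks = false`. The function name and the sample report are hypothetical.

```python
import io
import re
import zipfile
from typing import Optional

PATTERN = re.compile(
    r"inferenceGatewayAutoModeServerChecks\s*=\s*(\w+)"
)


def server_checks_value(report) -> Optional[str]:
    """Return the key's value from the report, or None if it isn't listed."""
    with zipfile.ZipFile(report) as archive:
        for name in archive.namelist():
            if name.endswith("managed-config.txt"):
                match = PATTERN.search(archive.read(name).decode("utf-8"))
                return match.group(1) if match else None
    return None


# Hypothetical report built in memory. Pass a file path for a real export.
report = io.BytesIO()
with zipfile.ZipFile(report, "w") as archive:
    archive.writestr(
        "managed-config.txt", "inferenceGatewayAutoModeServerChecks = false\n"
    )
print(server_checks_value(report))  # false
```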

### Devices that a Claude apps gateway configures

With a [Claude apps gateway](https://code.claude.com/docs/en/claude-apps-gateway), the gateway server included with Claude Code, you can't turn the **Server-side Auto mode checks** setting off. The devices that it configures follow the default, so their sessions ask for the provider's review.

* **Leave `inferenceGatewayAutoModeServerChecks` out**: the Claude apps gateway [doesn't start](https://code.claude.com/docs/en/claude-apps-gateway-config#claude-desktop-overlay) if a `desktop` block holds the key, and a copy of the key in a device's managed profile has no effect.
* **To avoid the review**: set [`autoModeEnabled`](/docs/third-party/claude-desktop/configuration#automodeenabled) to `false` in the `desktop` block of each policy that serves the devices, which turns Auto mode off in Claude Desktop for everyone that the policy serves. In Claude Desktop 19.28495.1 or later, sessions in the Claude tab in **Manual** mode [still ask for the review](#review-of-shell-commands-in-manual-mode).
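
Because the key stops the gateway from starting, a check before deployment can catch it. This is a minimal sketch, assuming that you have loaded your policies into a dictionary of policy name to settings, each with an optional `desktop` block. That shape, the function names, and the policy names are hypothetical, so adapt them to your gateway's configuration format.

```python
FORBIDDEN_KEY = "inferenceGatewayAutoModeServerChecks"


def blocking_policies(policies: dict) -> list:
    """Name the policies whose desktop block holds the unsupported key."""
    return [name for name, policy in policies.items()
            if FORBIDDEN_KEY in policy.get("desktop", {})]


def auto_mode_not_disabled(policies: dict) -> list:
    """Name the policies that don't set autoModeEnabled to false."""
    return [name for name, policy in policies.items()
            if policy.get("desktop", {}).get("autoModeEnabled") is not False]


# Hypothetical policies in an assumed shape.
policies = {
    "engineering": {"desktop": {FORBIDDEN_KEY: False}},
    "finance": {"desktop": {"autoModeEnabled": False}},
}
print(blocking_policies(policies))       # ['engineering']
print(auto_mode_not_disabled(policies))  # ['engineering']
```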

## What users see when no Auto mode verdict arrives

In sessions that ask the provider for the review, users see one of the following when your gateway or provider doesn't meet the requirements. After the built-in safety check [ends for all organizations](#what-users-see-after-the-built-in-safety-check-ends), it doesn't review actions in any of these cases, so an action that needs a review but gets no verdict waits for a user's approval or doesn't run.

### A card or notice about the built-in safety check

The built-in safety check takes over. A Code session on the device shows a card titled **Auto mode switched to its built-in safety check for this session**, and the turn waits until the user selects **Continue**. A task, a scheduled task in Code, and a Code session on an SSH host show the same words as a notice, and the turn continues. This happens in these cases:

* No result comes back.
* The provider answers that it doesn't run the review or has turned the review off.
* The request gets a `400`, `403`, or `422`, or a `500` or `502` whose response has no `request-id` header, and then succeeds when the session sends it again without asking for the review.

If Anthropic [ended the check early](#early-end-of-the-built-in-safety-check) for your organization, the check doesn't take over in Code sessions when no result comes back or when your gateway or provider refuses the request for the review.

### No message, and work continues

Users see nothing when the `tool_use` IDs are rewritten, or when the provider answers that it couldn't run the review this time. The built-in safety check reviews actions until it ends. In Claude Desktop 18.57950.2 or later, if the provider refused to judge a call or found the conversation too long, Claude Code instead refuses an edit or a file command such as `touch` in the working directories, without asking anyone for approval.

### Actions show as blocked

When the `safeguard_results` field arrives in a form the session can't read, actions that need a review don't run and show as `Blocked`. The turn can stop with a card titled `Auto mode’s safety check was unavailable`, and a task also shows a notice that begins `Auto mode is unavailable`. As a temporary measure until the built-in safety check ends, [turn off **Server-side Auto mode checks**](#turn-off-server-side-auto-mode-checks).

### Turns in Auto mode fail

Every Auto mode turn fails when each request that asks for the review gets an error other than [those that let the built-in safety check take over](#a-card-or-notice-about-the-built-in-safety-check), such as `401`, `404`, or `413`. The same happens after a `500` or `502` whose response has a `request-id` header, because the session treats it as the provider's own error. The session doesn't send the request again without asking for the review. See [Every Auto mode turn fails](/docs/third-party/claude-desktop/gateway-troubleshooting#every-auto-mode-turn-fails).
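
The split between errors that lead to a second request and errors that fail the turn can be written as a short rule, which is useful when you read gateway logs. This is a simplified model of the behavior described on this page, not the session's own code. The function name and the header value are hypothetical.

```python
def resends_without_review(status: int, headers: dict) -> bool:
    """Model whether the session sends the request again without the review."""
    if status in (400, 403, 422):
        return True
    if status in (500, 502):
        # A request-id header marks the error as the provider's own.
        return not any(name.lower() == "request-id" for name in headers)
    return False  # Other errors, such as 401, 404, or 413, fail the turn.


print(resends_without_review(502, {}))                           # True
print(resends_without_review(502, {"request-id": "example-1"}))  # False
print(resends_without_review(413, {}))                           # False
```

In this model, a gateway that adds a `request-id` header to its own `500` or `502` responses turns a recoverable error into a failed turn.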

### Find out which case a user saw

Have the user select **Continue** on any card that offers it, then go to **Help > Troubleshooting > Generate Diagnostic Report** and select **Export to file** right away. Read the report as in [Test Auto mode checks on one device](#test-auto-mode-checks-on-one-device). A Code session on an SSH host doesn't write its Auto mode lines to this report.

After a user selects **Continue**, the card stays hidden for 24 hours in that user's sessions on the same computer, so rely on the diagnostic report when you test again.

## What users see after the built-in safety check ends

No setting brings Claude Code's built-in safety check back after it ends. After the check ends for all organizations, Claude Desktop 19.9903.1 or later does the following when a session would have [switched to the built-in safety check with a card or notice](#what-users-see-when-no-auto-mode-verdict-arrives):

* **In a Code session, including one on an SSH host**: Code shows a notice that begins `Auto mode can't check actions in this session`. From then on, Code asks the user to approve actions that need a review, and each action waits for the answer. Where [Auto mode block rules](/docs/third-party/claude-desktop/auto-mode#tune-the-auto-mode-classifier) are set, Code refuses these actions instead, because only a safety check can apply the rules.
* **In a task, and in a [scheduled task](/docs/third-party/claude-desktop/scheduled-tasks) in either tab**: Claude Desktop refuses actions that need a review, and it doesn't ask anyone for approval. In a task, the refused actions include every shell command in Auto mode. If Claude keeps trying actions that need a review, the task's turn or the scheduled task's run stops.

Users can also see these approval requests and refusals on devices where [**Server-side Auto mode checks** is off](#turn-off-server-side-auto-mode-checks).
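
The outcome for an action that needs a review depends on the kind of session and on whether block rules are set. This is a simplified model of the cases in this section, not Claude Desktop's own code. The function name, the session labels, and the returned values are hypothetical.

```python
def unreviewed_action(session: str, has_block_rules: bool) -> str:
    """Model what happens to an action that needs a review and can't get one."""
    if session in ("code", "code-ssh"):
        # Only a safety check can apply block rules, so Code refuses instead.
        return "refused" if has_block_rules else "waits for approval"
    if session in ("task", "scheduled-task"):
        return "refused"  # Nobody is asked for approval.
    raise ValueError(f"unknown session kind: {session}")


print(unreviewed_action("code", False))            # waits for approval
print(unreviewed_action("code-ssh", True))         # refused
print(unreviewed_action("scheduled-task", False))  # refused
```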

### Early end of the built-in safety check

If your gateway forwards requests to the Claude API, Anthropic can end the built-in safety check early for your organization's Code sessions. Code then asks the user to approve actions that need a review, or refuses those actions, in cases such as these:

* **Server-side Auto mode checks** is off.
* The session would have [switched to the built-in safety check](#what-users-see-when-no-auto-mode-verdict-arrives) because no result came back or the request for the review was refused.

Ending the check early doesn't affect tasks or scheduled tasks in the Claude tab, or sessions in which the provider answers that it doesn't run the review or has turned the review off.

## Review of shell commands in Manual mode

In Claude Desktop 19.28495.1 or later, a session in the Claude tab in **Manual** mode also asks the provider for the review, even where [`autoModeEnabled`](/docs/third-party/claude-desktop/configuration#automodeenabled) is `false`. That includes a scheduled task's runs, and a chat where [advanced file analysis](/docs/third-party/claude-desktop/chat#advanced-file-analysis) is on. Code sessions in **Manual** mode don't ask for a review of shell commands.

* **What the review covers**: shell commands, and the sub-agents that Claude starts. A command that the review flags doesn't run, and nobody is asked to approve it. A command that gets no verdict usually runs.
* **What your gateway receives**: every request of such a session carries [the same parts](#gateway-requirements-for-auto-mode-checks) as an Auto mode request, with the same details of the session.
* **If your gateway or provider refuses the request**: the session usually sends it again without asking for the review, and commands run with no review. After some errors, such as `401`, the turn fails instead.
* **To stop these requests**: [turn off **Server-side Auto mode checks**](#turn-off-server-side-auto-mode-checks). Shell commands in **Manual** mode then run with no review and, by default, no approval prompt, as in earlier versions.