# Context window and compaction on an LLM gateway
Source: https://claude.com/docs/third-party/claude-desktop/gateway-context-window

Let Claude Desktop sessions use a model's full context window through an LLM gateway, and control when long conversations compact

Sessions in the Claude and Code tabs keep a long conversation within the model's context window by compacting it. To compact, the session sends one request that asks the model to summarize the conversation so far, then continues from the summary.
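The following minimal sketch shows the shape of that exchange: one summary request goes out, and its result replaces the history. The `compact` function, the `send` callback, the prompt wording, and the message format are assumptions for illustration, not Claude Desktop's implementation.

```python
from typing import Callable

Message = dict[str, str]


def compact(history: list[Message], send: Callable[[list[Message]], str]) -> list[Message]:
    """Replace the conversation with a summary obtained from one request."""
    # Assumption: the prompt wording is hypothetical.
    request = history + [{"role": "user", "content": "Summarize the conversation so far."}]
    # `send` is a hypothetical callback that sends one request through the gateway.
    summary = send(request)
    # Assumption: the summary is carried forward as a single user message.
    return [{"role": "user", "content": summary}]
```

In this sketch, the summary request contains the whole history, so it's one of the largest requests that the gateway has to pass through.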

For compaction to work through your [LLM gateway](/docs/third-party/claude-desktop/gateway), the gateway needs to [stream responses](/docs/third-party/claude-desktop/gateway-requirements#streaming-and-timeouts), [return the provider's `usage` object](/docs/third-party/claude-desktop/gateway-requirements#usage-fields), and [forward errors unchanged](/docs/third-party/claude-desktop/gateway-requirements#error-forwarding).
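One way to check these three requirements is to capture the same response on both sides of the gateway and compare the captures. This sketch assumes that you can record both sides. The `Capture` fields and `compaction_problems` are hypothetical names, and the linked pages define the exact requirements.

```python
from dataclasses import dataclass
from typing import Optional


@dataclass
class Capture:
    """Hypothetical record of one response, taken on one side of the gateway."""
    status: int
    streamed: bool = False
    usage: Optional[dict] = None
    error_body: Optional[str] = None


def compaction_problems(provider: Capture, gateway: Capture) -> list[str]:
    """List the requirements that the gateway's response appears to miss."""
    if provider.status >= 400:
        # Assumption: "unchanged" means the same status code and the same body.
        same = (gateway.status, gateway.error_body) == (provider.status, provider.error_body)
        return [] if same else ["error not forwarded unchanged"]

    problems = []
    if not gateway.streamed:
        problems.append("response not streamed")
    if gateway.usage != provider.usage:
        problems.append("usage object missing or changed")
    return problems
```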

## The context window that a session assumes

Through a gateway, a session can't read the model's real context window from the provider. Instead, it assumes a window based on the model ID and the entry that the user selected in the model picker.

| Entry in the model picker | Model ID | Window that the session assumes |
| - | - | - |
| Standard entry | A model that the session recognizes as having a [native 1M context window](https://code.claude.com/docs/en/model-config#context-window-behind-a-gateway) | 1M tokens |
| Standard entry | Any other model ID without `behavesAs`, including an ID the session doesn't recognize | 200K tokens |
| **1M context window** entry, or the single entry from [`prefer1m`](/docs/third-party/claude-desktop/models#set-a-larger-context-window-for-a-model) or [`modelPrefer1mContext`](/docs/third-party/claude-desktop/configuration#modelprefer1mcontext) | Any model ID | 1M tokens |

For an `inferenceModels` entry that sets `behavesAs`, see [Map an unrecognized model ID to a Claude model](/docs/third-party/claude-desktop/models#map-an-unrecognized-model-id-to-a-claude-model). On Claude Desktop versions earlier than 2.19675.0, a session assumes 200K tokens on the standard entry for every model.
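The table and the version rule can be sketched as a single decision. This sketch covers only entries without `behavesAs`, and it assumes that 1M and 200K mean 1,000,000 and 200,000 tokens. The function and parameter names are hypothetical.

```python
WINDOW_1M = 1_000_000    # assumption: 1M means 1,000,000 tokens
WINDOW_200K = 200_000    # assumption: 200K means 200,000 tokens
NATIVE_1M_SINCE = (2, 19675, 0)


def assumed_window(one_m_entry: bool, native_1m: bool, version: tuple[int, int, int]) -> int:
    """Hypothetical helper: the window assumed for an entry without `behavesAs`."""
    if one_m_entry:
        # The 1M context window entry, or the single entry from
        # `prefer1m` or `modelPrefer1mContext`, applies to any model ID.
        return WINDOW_1M
    if version < NATIVE_1M_SINCE:
        # Earlier versions assume 200K on the standard entry for every model.
        return WINDOW_200K
    # Standard entry: 1M only for a model recognized as natively 1M.
    return WINDOW_1M if native_1m else WINDOW_200K


print(assumed_window(False, True, (2, 19675, 0)))   # prints 1000000
print(assumed_window(False, False, (2, 19675, 0)))  # prints 200000
```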

If the gateway or the provider accepts fewer tokens than the window that a session assumes, requests past that limit fail. The session then compacts and retries only if the provider's too-long error reaches it unchanged. To make sessions compact earlier, for example when your provider serves a natively 1M model with only a 200K window, see [Set the auto-compact window](https://code.claude.com/docs/en/model-config#set-the-auto-compact-window).
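The following sketch shows why a rewritten error blocks the compact-and-retry. Claude Code runs that recovery only for a too-long error whose wording it recognizes, such as `Prompt is too long`, Amazon Bedrock's `Input is too long for requested model.`, or a Claude apps gateway's `capability_rejected: prompt_too_long`. `RequestError`, `send_turn`, and the callbacks are hypothetical and don't describe how Claude Desktop matches the error.

```python
from typing import Callable


class RequestError(Exception):
    """Hypothetical error that carries the message the gateway returned."""


# Wordings that Claude Code handles as a too-long error, in lowercase.
TOO_LONG_MARKERS = (
    "prompt is too long",
    "input is too long for requested model",
    "capability_rejected: prompt_too_long",
)


def send_turn(history: list[str],
              send: Callable[[list[str]], str],
              compact: Callable[[list[str]], list[str]]) -> str:
    """Send a turn, then compact and retry on a recognized too-long error."""
    try:
        return send(history)
    except RequestError as err:
        if not any(marker in str(err).lower() for marker in TOO_LONG_MARKERS):
            # A gateway that replaced the provider's text lands here: no compaction.
            raise
        return send(compact(history))
```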

## Use the 1M context window

Follow these steps for each model that your provider serves with a 1M-token context window but for which a session assumes 200K tokens.

1. Declare the larger window:
   * **If you list the models in `inferenceModels`**: [set a larger context window](/docs/third-party/claude-desktop/models#set-a-larger-context-window-for-a-model) for the model
   * **If the app discovers the models from your gateway**: [mark the model](/docs/third-party/claude-desktop/gateway#optional-fields-in-the-model-list) as supporting 1M tokens in your gateway's model list, and set `modelPrefer1mContext`
2. If you use `supports1m` or mark the model in your gateway's model list, configure your gateway to accept the `context-1m-2025-08-07` value in the `anthropic-beta` request header.
3. Start a new session that uses the 1M window, and confirm in the gateway's logs that requests above 200K input tokens succeed. If you use `supports1m` or mark the model, also confirm that requests carry the header value.
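The log check in step 3 can be sketched as a small script. It assumes that you can export the test session's requests as records with `status`, `input_tokens`, and `anthropic_beta` fields. Those field names and the function names are hypothetical, so map them to your gateway's log format.

```python
BETA_1M = "context-1m-2025-08-07"


def has_1m_beta(header: str) -> bool:
    """Check a comma-separated `anthropic-beta` header for the 1M value."""
    return BETA_1M in (value.strip() for value in header.split(","))


def verify_1m(records: list[dict], expect_header: bool) -> bool:
    """Return True if every request above 200K input tokens passes the check."""
    # Assumption: `input_tokens`, `status`, and `anthropic_beta` are your log's fields.
    large = [r for r in records if r["input_tokens"] > 200_000]
    if not large:
        return False  # nothing above 200K yet, so the log proves nothing
    if any(r["status"] != 200 for r in large):
        return False
    if expect_header:
        return all(has_1m_beta(r.get("anthropic_beta", "")) for r in large)
    return True
```

Pass `expect_header=True` if you use `supports1m` or mark the model in your gateway's model list.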

If the gateway rejects the header value, check the error that the gateway returns:

* **A `400` whose message contains `context-1m-2025-08-07`**: the session sends the request again without the value and assumes a 200K-token window.
* **A `400` with only your gateway's own text, such as `upstream rejected the request`**: the session doesn't remove the value, and the user's first message fails.
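The two cases can be sketched as one branch on the error message. The `plan_after_400` function and its return shape are assumptions for illustration.

```python
from typing import Optional

BETA_1M = "context-1m-2025-08-07"


def plan_after_400(message: str, betas: list[str]) -> Optional[tuple[list[str], int]]:
    """Hypothetical helper: return (header values, window) for a retry, or None."""
    if BETA_1M in message:
        # Retry without the value, and assume a 200K-token window.
        return [b for b in betas if b != BETA_1M], 200_000
    # The message doesn't name the value, so there is no retry and the message fails.
    return None


print(plan_after_400("upstream rejected the request", [BETA_1M]))  # prints None
```

If your gateway has to reject the value, keeping `context-1m-2025-08-07` in the error message lets the session fall back to 200K tokens instead of failing.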

A [Claude apps gateway](https://code.claude.com/docs/en/claude-apps-gateway) doesn't accept `inferenceModels` in its policy's `desktop` block, so you can't set `behavesAs` or `prefer1m` on a model there. See [Extended context in Claude Desktop](https://code.claude.com/docs/en/claude-apps-gateway-config#extended-context-in-claude-desktop) instead.

## Compaction in Code sessions on 1M models

By default, a Code session compacts at an auto-compact window that Anthropic tunes per model. On a model ID that contains the name of a current model with a native 1M context window, such as `bedrock/us.anthropic.claude-opus-5`, a Code session compacts near 400K tokens. For the sessions that compact at a larger size, such as scheduled tasks, see [Sessions that run past 400K by default](https://code.claude.com/docs/en/model-config#sessions-that-run-past-400k-on-auto).

To let Code sessions use the full 1M tokens, add a `modelSettings` entry for each model version to [Claude Code managed settings](https://code.claude.com/docs/en/settings#settings-files) on each device. For the entry's format, see [Compaction near 400K on a 1M model](https://code.claude.com/docs/en/model-config#compaction-near-400k-on-a-1m-model).

New managed settings can replace Claude Desktop's policy, including the sandbox, so follow the steps in [Add a key to Claude Code managed settings](/docs/third-party/claude-desktop/code-managed-settings) when you add the entries.

On Claude Desktop versions earlier than 18.19841.1, a Code session on these models compacts near the [context window that the session assumes](#the-context-window-that-a-session-assumes).
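The default behavior in this section can be sketched as follows. The sketch ignores `modelSettings` entries and the sessions that compact at a larger size. The function name is hypothetical, and the name list holds only the example from this page, so it isn't the list that a session uses.

```python
from typing import Optional

# Assumption: an incomplete, illustrative list taken from the example model ID.
NATIVE_1M_NAMES = ("claude-opus-5",)
COMPACT_400K_SINCE = (18, 19841, 1)


def approx_compact_point(model_id: str, version: tuple[int, int, int],
                         assumed_window: int) -> Optional[int]:
    """Hypothetical helper: approximate token count at which a Code session compacts."""
    if not any(name in model_id for name in NATIVE_1M_NAMES):
        return None  # not a listed native 1M model, so outside this sketch
    if version < COMPACT_400K_SINCE:
        return assumed_window  # earlier versions compact near the assumed window
    return 400_000


model = "bedrock/us.anthropic.claude-opus-5"
print(approx_compact_point(model, (18, 19841, 1), 1_000_000))  # prints 400000
```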

## Context window for unrecognized model IDs

If a session doesn't recognize the model ID, such as a routing alias whose `inferenceModels` entry doesn't set `behavesAs`, the session compacts near 200K tokens, even when your provider accepts more. If the summary request fails, the turn stops with `Prompt is too long`, and the session doesn't send the request for Claude's reply to your gateway, even when your provider would accept it. See [`Your context window is full`](/docs/third-party/claude-desktop/gateway-troubleshooting#your-context-window-is-full).
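The following sketch shows the order of events: the summary request comes first, so its failure ends the turn before the reply request exists. The exact threshold, the exception types, and the callbacks are assumptions for illustration.

```python
from typing import Callable

COMPACT_NEAR = 200_000  # assumption: the real trigger is near, not exactly at, 200K


class SummaryFailed(Exception):
    """Hypothetical error for a failed summary request."""


class TurnStopped(Exception):
    """Hypothetical error for a turn that ends without a reply."""


def run_turn(tokens: int, summarize: Callable[[], None],
             request_reply: Callable[[], str]) -> str:
    """Compact first when the conversation is large, then request the reply."""
    if tokens >= COMPACT_NEAR:
        try:
            summarize()
        except SummaryFailed as err:
            # The turn ends here, so `request_reply` is never called.
            raise TurnStopped("Prompt is too long") from err
    return request_reply()
```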

If the model behind the ID accepts 1M-token requests, follow [Use the 1M context window](#use-the-1m-context-window).

### Declare a window other than 1M tokens

On each device, set [`CLAUDE_CODE_MAX_CONTEXT_TOKENS`](https://code.claude.com/docs/en/model-config#which-ids-claude_code_max_context_tokens-applies-to) to the window in tokens, such as `500000`, in the `env` block of [Claude Code managed settings](https://code.claude.com/docs/en/settings#settings-files). The variable changes the window only for IDs that the session doesn't recognize and would otherwise assume 200K tokens for. It applies to every such ID on the device, so use the smallest window among the models behind those IDs.
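This minimal sketch picks the smallest window and prints the matching `env` fragment. The aliases, their window sizes, and the function name are hypothetical, and the sketch assumes that values in the `env` block are strings.

```python
import json


def env_fragment(windows: dict[str, int]) -> str:
    """Hypothetical helper: build the `env` block from per-ID context windows."""
    # One value applies to every unrecognized ID, so the smallest window wins.
    smallest = min(windows.values())
    # Assumption: environment values are written as strings.
    return json.dumps({"env": {"CLAUDE_CODE_MAX_CONTEXT_TOKENS": str(smallest)}}, indent=2)


# Hypothetical routing aliases and the windows of the models behind them.
print(env_fragment({"example-alias-a": 500_000, "example-alias-b": 750_000}))
```

With these example values, the fragment sets the variable to `500000`. The output is a fragment to merge into your managed settings, not a complete settings file.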

New managed settings can replace Claude Desktop's policy, including the sandbox, so follow the steps in [Add a key to Claude Code managed settings](/docs/third-party/claude-desktop/code-managed-settings) when you add the variable.