# LLM gateway requirements
Source: https://claude.com/docs/third-party/claude-desktop/gateway-requirements

Check what an LLM gateway must forward for Claude Desktop on 3P: caching, streaming, usage, errors, preserved thinking, and MCP tool search.

Sessions in the Claude and Code tabs run on Claude Code, which sends their requests to your [LLM gateway](/docs/third-party/claude-desktop/gateway). Check your gateway against each requirement before you roll Claude Desktop out:

* **[Implement the Messages API](/docs/third-party/claude-desktop/gateway#connect-claude-desktop-to-your-gateway)**: affects every session
* **[Forward `cache_control`](#prompt-caching)**: affects the cost and latency of each turn
* **[Stream responses without buffering](#streaming-and-timeouts)**: affects Auto mode verdicts and the compaction of long conversations
* **[Return the provider's `usage` object](#usage-fields)**: affects when a session compacts
* **[Forward the provider's errors unchanged](#error-forwarding)**: affects recovery from too-long errors and rejected thinking blocks
* **[Accept the 1M context header value](/docs/third-party/claude-desktop/gateway-context-window#use-the-1m-context-window)**: affects models that you mark as supporting 1M tokens
* **[Forward request content unchanged](#gateway-requirements-for-preserved-thinking)**: affects models with preserved thinking
* **[Accept the tool search headers and fields](#mcp-tool-search)**: affects MCP tool search, and every message if the gateway refuses them with a status other than 400 or 422
* **[Accept the per-turn control header value](#per-turn-control-header-value)**: affects messages on newer models, such as Claude Sonnet 5.5
* **[Pass the Auto mode review through](/docs/third-party/claude-desktop/gateway-auto-mode#gateway-requirements-for-auto-mode-checks)**: affects Auto mode, and the [review of shell commands in **Manual** mode](/docs/third-party/claude-desktop/gateway-auto-mode#review-of-shell-commands-in-manual-mode)

For the endpoints, headers, and body fields that Claude Code uses, see the [Claude Code gateway compatibility guide](https://code.claude.com/docs/en/llm-gateway-protocol). If your gateway forwards to a provider with a different request format, such as Amazon Bedrock, start with [Format mismatch with the upstream](https://code.claude.com/docs/en/llm-gateway-protocol#format-mismatch-with-the-upstream).

## Prompt caching

Have your gateway preserve [prompt caching](https://platform.claude.com/docs/en/build-with-claude/prompt-caching). Sessions send `cache_control` breakpoints with each turn. Forward these fields, or translate them for your upstream provider.

* **What fails without it**: a gateway that strips `cache_control`, or that changes the system prompt or tool list from one request to the next, makes the provider reprocess the whole conversation on every turn at full input-token cost and higher latency.
* **How to check**: read the [usage fields](https://platform.claude.com/docs/en/build-with-claude/prompt-caching#tracking-cache-performance) your gateway returns or logs for Claude Desktop traffic. After the first request of a session, `cache_read_input_tokens` should be well above zero on most requests. If it is zero on every request, review the gateway's request transformation and caching settings.
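
The cache check can be scripted. This is a minimal sketch, assuming you can export one session's `usage` objects in request order. The function name and the token counts are hypothetical.

```python
def cache_hit_share(usages):
    """Return the share of requests after the first that read from the cache."""
    later = usages[1:]  # skip the first request of the session
    if not later:
        return None  # a single request says nothing about cache reads
    hits = sum(1 for u in later if (u.get("cache_read_input_tokens") or 0) > 0)
    return hits / len(later)


# Hypothetical usage logs, one entry per request in a session.
healthy = [
    {"cache_read_input_tokens": 0},
    {"cache_read_input_tokens": 9000},
    {"cache_read_input_tokens": 9400},
]
stripped = [{"cache_read_input_tokens": 0}] * 3

print(cache_hit_share(healthy))   # 1.0
print(cache_hit_share(stripped))  # 0.0
```

A share of `0.0` matches the failure case in which no request reads from the cache.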

In the Claude tab, the main conversation's breakpoints ask for a one-hour lifetime (`"ttl": "1h"`). In Claude Desktop 19.28495.1 or later, when a scheduled task's schedule starts a run, that run can ask for a five-minute lifetime for the conversation while still asking for one hour for the tools and the system prompt.
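
One request can therefore carry breakpoints with different lifetimes. This sketch lists each breakpoint with its lifetime, assuming the request body is parsed JSON and that a marker without `ttl` means five minutes. The function name and the sample request are hypothetical.

```python
def breakpoints(node, path=""):
    """Return (path, ttl) for every cache_control marker in a request body."""
    found = []
    if isinstance(node, dict):
        if "cache_control" in node:
            # Assumption: a marker without "ttl" uses the five-minute lifetime.
            found.append((path, node["cache_control"].get("ttl", "5m")))
        for key, value in node.items():
            if key != "cache_control":
                found += breakpoints(value, f"{path}/{key}")
    elif isinstance(node, list):
        for index, item in enumerate(node):
            found += breakpoints(item, f"{path}/{index}")
    return found


# Hypothetical request with mixed lifetimes.
request = {
    "system": [
        {"type": "text", "text": "System prompt",
         "cache_control": {"type": "ephemeral", "ttl": "1h"}},
    ],
    "messages": [
        {"role": "user", "content": [
            {"type": "text", "text": "Hello",
             "cache_control": {"type": "ephemeral"}},
        ]},
    ],
}

print(breakpoints(request))
# [('/system/0', '1h'), ('/messages/0/content/0', '5m')]
```

If your upstream uses the same request format, run the function on the request the gateway received and on the one it sent. The two lists should match.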

## Streaming and timeouts

[Stream responses](https://code.claude.com/docs/en/llm-gateway-protocol#streaming) to the client without buffering, including the provider's SSE `ping` events. On every proxy and load balancer on the route, set the response timeout to a value longer than your slowest complete response.

The summary request that [compacts a conversation](/docs/third-party/claude-desktop/gateway-context-window) carries the whole conversation. While the provider works on it, pings can be the only bytes on the connection.

* **If a proxy buffers the pings**: the session sees no bytes, and each attempt fails after about five minutes, or later if you raised `inferenceStreamIdleTimeoutSec`.
* **If a proxy's response timeout is shorter than the time the response takes**: the proxy ends the request with its own error, such as `504`.
* **How to check**: in a terminal, run a streaming `POST /v1/messages` request with `curl -N` against the hostname clients use. Confirm that events print as they are generated, not in one burst at the end.
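
As a scripted alternative to the `curl -N` check, this sketch records when each SSE event arrives and flags a burst at the end. It assumes that your gateway takes a bearer token. The function names, the prompt, and the 5% threshold are hypothetical choices.

```python
import json
import time
import urllib.request


def event_times(lines, start, clock=time.monotonic):
    """Return (seconds since start, event name) for each SSE event line."""
    return [
        (clock() - start, line[len(b"event:"):].strip().decode())
        for line in lines
        if line.startswith(b"event:")
    ]


def looks_buffered(times, threshold=0.05):
    """True if all events arrive within a small final slice of the total time."""
    first, last = times[0][0], times[-1][0]
    return (last - first) < threshold * last  # hypothetical 5% threshold


def probe(base_url, token, model):
    """Send one streaming request and time the events that come back."""
    body = json.dumps({
        "model": model,
        "max_tokens": 1024,
        "stream": True,
        "messages": [{"role": "user", "content": "Count from 1 to 300."}],
    }).encode()
    request = urllib.request.Request(
        f"{base_url}/v1/messages",
        data=body,
        headers={
            "content-type": "application/json",
            "anthropic-version": "2026-10-21",
            "authorization": f"Bearer {token}",  # assumption: bearer auth
        },
    )
    # Start the clock before the request, because a proxy can hold the headers too.
    start = time.monotonic()
    with urllib.request.urlopen(request) as response:
        return event_times(response, start)
```

Call `looks_buffered(probe(base_url, token, model))` with the hostname that clients use, so that the request crosses every proxy on the route.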

Raise [`inferenceStreamIdleTimeoutSec`](/docs/third-party/claude-desktop/configuration#inferencestreamidletimeoutsec) if your provider needs more time before its first output on a large request. The key's entry on that page states how long a session waits.

## Usage fields

Return the provider's `usage` object unchanged on every response, including `cache_creation_input_tokens` and `cache_read_input_tokens`.

* **What fails without it**: the session counts the conversation's tokens from the `usage` of the latest response. If the cache fields are missing, the session undercounts, and requests reach the provider's limit before the session compacts.
* **How to check**: compare the `usage` object in the gateway's upstream response log with the one the client receives for the same request. They should be identical.
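
This sketch shows the size of the undercount and the comparison itself. It assumes that the prompt size is the sum of the uncached, cache-write, and cache-read token counts, which may differ from the session's exact calculation. The function names and the numbers are hypothetical.

```python
# Assumption: these three fields add up to the size of the prompt.
INPUT_FIELDS = (
    "input_tokens",
    "cache_creation_input_tokens",
    "cache_read_input_tokens",
)


def prompt_tokens(usage):
    """Add up the prompt tokens that a usage object reports."""
    return sum(usage.get(field) or 0 for field in INPUT_FIELDS)


def usage_diff(upstream, client):
    """Map each differing field to its (upstream, client) values."""
    return {
        key: (upstream.get(key), client.get(key))
        for key in sorted(upstream.keys() | client.keys())
        if upstream.get(key) != client.get(key)
    }


# Hypothetical values for one request.
upstream = {
    "input_tokens": 1200,
    "cache_creation_input_tokens": 3000,
    "cache_read_input_tokens": 150000,
    "output_tokens": 800,
}
client = {"input_tokens": 1200, "output_tokens": 800}  # cache fields dropped

print(prompt_tokens(upstream))  # 154200
print(prompt_tokens(client))    # 1200
print(list(usage_diff(upstream, client)))
# ['cache_creation_input_tokens', 'cache_read_input_tokens']
```

An empty result from `usage_diff` is the outcome you want.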

Also return the provider's `cache_creation` object in `usage`, with its `ephemeral_5m_input_tokens` and `ephemeral_1h_input_tokens` fields. Without that object, the [API request event](/docs/cowork/monitoring#api-request-event) in your OpenTelemetry export reports `0` for both `cache_creation_5m_tokens` and `cache_creation_1h_tokens`.
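
This sketch shows where the object sits in `usage` and what is lost when it is dropped. It assumes that each event field comes directly from the matching `ephemeral_*` field. The function name and the numbers are hypothetical.

```python
def cache_write_split(usage):
    """Return the per-lifetime cache writes, with 0 for a missing field."""
    detail = usage.get("cache_creation") or {}
    # Assumption: each event field mirrors one field of cache_creation.
    return {
        "cache_creation_5m_tokens": detail.get("ephemeral_5m_input_tokens", 0),
        "cache_creation_1h_tokens": detail.get("ephemeral_1h_input_tokens", 0),
    }


# Hypothetical usage objects for the same response.
complete = {
    "cache_creation_input_tokens": 3000,
    "cache_creation": {
        "ephemeral_5m_input_tokens": 500,
        "ephemeral_1h_input_tokens": 2500,
    },
}
trimmed = {"cache_creation_input_tokens": 3000}

print(cache_write_split(complete))
# {'cache_creation_5m_tokens': 500, 'cache_creation_1h_tokens': 2500}
print(cache_write_split(trimmed))
# {'cache_creation_5m_tokens': 0, 'cache_creation_1h_tokens': 0}
```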

## Error forwarding

[Forward the provider's status code and error body unchanged](https://code.claude.com/docs/en/llm-gateway-protocol#automatic-retry-and-error-forwarding) when the provider rejects a request.

* **What fails without it**: when the provider's too-long error is what triggers compaction, the session compacts and retries only if that error reaches it unchanged.
* **How to check**: send an oversized request through the gateway and confirm that the client receives the provider's status code and error body.
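
Many HTTP clients raise an exception on an error status, and a generic handler can then replace the provider's response. This is a minimal sketch of relaying the error instead, assuming a gateway built on `urllib`. The function names, the URL, and the error body are hypothetical.

```python
import io
import urllib.error
import urllib.request


def open_upstream(request, urlopen=urllib.request.urlopen):
    """Return (status, readable body) for success and error responses alike."""
    try:
        response = urlopen(request)
        return response.status, response
    except urllib.error.HTTPError as error:
        # HTTPError is file-like, so the provider's bytes can be relayed as is.
        return error.code, error


# Hypothetical provider rejection, used in place of a network call.
PROVIDER_BODY = b'{"type":"error","error":{"message":"provider text"}}'


def rejecting_upstream(request):
    raise urllib.error.HTTPError(
        "https://provider.example/v1/messages", 400, "Bad Request",
        {}, io.BytesIO(PROVIDER_BODY),
    )


status, body = open_upstream(None, urlopen=rejecting_upstream)
relayed = body.read()
print(status, relayed == PROVIDER_BODY)  # 400 True
```

The function returns an unread body, so the caller can copy it to the client as it arrives without parsing or rewriting it.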

## Gateway requirements for preserved thinking

On models with [preserved thinking](https://platform.claude.com/docs/en/build-with-claude/preserved-thinking), the provider ties each thinking block that Claude produces to the `system`, `tools`, and `messages` content that came before it. A session sends the thinking blocks from earlier turns back in later requests, and the provider [can reject the request](#when-a-provider-rejects-thinking-blocks) if that content has changed.

On these models, your gateway needs to do the following:

* **Forward the request content unchanged**: send `system`, `tools`, and `messages` to the provider as the session sent them, including the [attribution block](https://code.claude.com/docs/en/llm-gateway-protocol#system-prompt-attribution-block) that Claude Code puts first in the `system` array. To check, compare these fields in the request that the gateway received and in the one that it sent to the provider. Apart from `cache_control` markers, their content should be identical.
* **Forward the rejection unchanged**: when the provider's status code and error body reach the session unchanged, the session removes the earlier thinking blocks and retries. The user sees only the reply. To check, see [Error forwarding](#error-forwarding).
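
The request comparison can be sketched as follows, assuming that both request bodies are available as parsed JSON in the Messages API format. The function names and the sample requests are hypothetical.

```python
def without_cache_control(node):
    """Return a copy of node with every cache_control key removed."""
    if isinstance(node, dict):
        return {
            key: without_cache_control(value)
            for key, value in node.items()
            if key != "cache_control"
        }
    if isinstance(node, list):
        return [without_cache_control(item) for item in node]
    return node


def changed_fields(received, sent):
    """Name the fields whose content the gateway changed."""
    return [
        field
        for field in ("system", "tools", "messages")
        if without_cache_control(received.get(field))
        != without_cache_control(sent.get(field))
    ]


# Hypothetical requests: the gateway puts its own block first in system.
received = {
    "system": [{"type": "text", "text": "Session prompt",
                "cache_control": {"type": "ephemeral"}}],
    "messages": [{"role": "user", "content": "Hello"}],
}
sent = {
    "system": [{"type": "text", "text": "Gateway notice"},
               {"type": "text", "text": "Session prompt"}],
    "messages": [{"role": "user", "content": "Hello"}],
}

print(changed_fields(received, sent))  # ['system']
```

The comparison treats list order as significant, so it also reports reordered tools or content blocks.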

### When a provider rejects thinking blocks

The provider can answer with a `400` in cases such as these:

* **The earlier content has changed**: this can happen, for example, in your gateway or after a Claude Desktop update. The message says that the block is `bound to a different conversation`.
* **You routed an alias to a different model**: a conversation from before the change sends the earlier model's thinking blocks to the new model. The message says that a thinking block's signature is invalid. In versions earlier than Claude Desktop 19.28495.1, if your gateway's responses name the model behind the alias, a conversation that a user reopens after the change leaves those blocks out.

### When your gateway changes the rejection

If your gateway changes the rejection's status code or replaces its message, Claude Desktop 18.19841.1 or later handles the rejection as follows:

* **A `422` that keeps the provider's message**: the session removes the earlier thinking blocks and retries. The user sees only the reply.
* **A `400` or `422` with only your gateway's own text**: the session can [send the request two more times](#repeated-requests-after-your-gateway-refuses-a-request). If one of these requests succeeds, the user sees only the reply.
* **Another status code, such as `403` or `500`, or an error inside a response stream that started with `200`**: the user sees the error, and each later message in the conversation fails the same way.

Keep forwarding the rejection unchanged, because the session doesn't send the two extra requests in every case. In earlier versions of Claude Desktop, if your gateway changes the rejection's status code or replaces its message, each later message in the conversation fails.
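
These cases can be summarized as a decision function. This is a sketch of the behavior described for 18.19841.1 or later, not the session's own code. It assumes that a `400` with the provider's message counts as an unchanged rejection. The function name and the labels are hypothetical.

```python
def rejection_outcome(status, keeps_provider_message, inside_stream=False):
    """Describe what follows the rejection that the gateway returns."""
    if inside_stream or status not in (400, 422):
        return "error repeats on each later message"
    if keeps_provider_message:
        # Assumption: a 400 with the provider's message is the unchanged case.
        return "retry without earlier thinking blocks"
    return "two more requests possible, not guaranteed"


print(rejection_outcome(422, keeps_provider_message=True))
# retry without earlier thinking blocks
print(rejection_outcome(403, keeps_provider_message=True))
# error repeats on each later message
```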

### Repeated requests after your gateway refuses a request

In Claude Desktop 18.19841.1 or later, on any model, a `400` or `422` with only your gateway's own text can lead to [two more requests](https://code.claude.com/docs/en/llm-gateway-protocol#retry-unchanged-then-without-earlier-thinking), first unchanged and then without the earlier thinking blocks. This can happen when the refused request carries thinking blocks, even if the response carries `x-should-retry: false`. One example is a refusal by your gateway's content filter that lacks the [code for a content policy](#refuse-a-message-under-your-content-policy). Another is a different provider error that your gateway rewrote, such as the too-long error.

* **What your gateway receives**: both requests go through your gateway, and the second one has no `thinking` or `redacted_thinking` blocks in its `messages`. A refusal at a later message can again lead to two more requests.
* **What the user sees**: if your gateway refuses every request for one message this way, the user sees the error, which can end with `If other sessions work and this one keeps failing, start a new session.`
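
To recognize these requests in your gateway's logs, you can compare their `messages` with those of the refused request. This sketch assumes that the second request differs only in the removed blocks. The function names, the labels, and the sample messages are hypothetical.

```python
THINKING_TYPES = {"thinking", "redacted_thinking"}


def without_thinking(messages):
    """Return messages with thinking and redacted_thinking blocks removed."""
    result = []
    for message in messages:
        content = message["content"]
        if isinstance(content, list):  # string content has no blocks to filter
            content = [b for b in content if b.get("type") not in THINKING_TYPES]
        result.append({**message, "content": content})
    return result


def classify_repeat(refused, later):
    """Label a later request's messages relative to the refused request."""
    if later == refused:
        return "unchanged retry"
    # Assumption: the session removes the blocks and changes nothing else.
    if later == without_thinking(refused):
        return "retry without thinking"
    return "other request"


# Hypothetical conversation.
refused = [
    {"role": "user", "content": "First question"},
    {"role": "assistant", "content": [
        {"type": "thinking", "thinking": "reasoning", "signature": "sig"},
        {"type": "text", "text": "First answer"},
    ]},
    {"role": "user", "content": "Second question"},
]

print(classify_repeat(refused, refused))                    # unchanged retry
print(classify_repeat(refused, without_thinking(refused)))  # retry without thinking
```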

### Refuse a message under your content policy

To refuse a message for what it contains, for example under a data loss prevention rule, have your gateway answer `400` with `dlp_request_denied` in `error.details.error_code` and your own text in `error.message`:

```json theme={null}
{
  "type": "error",
  "error": {
    "type": "invalid_request_error",
    "message": "Account numbers can't be sent to Claude. Questions? Write to data-protection@example.com.",
    "details": { "error_code": "dlp_request_denied" }
  }
}
```

* **What the user sees**: the Claude and Code tabs show a **Blocked by your organization’s policy** card with your message as plain text. Keep the message under 1,000 characters, because the card cuts off a longer one.
* **What your gateway receives**: with this code, the session doesn't send the refused request again. The refused message stays in the conversation, so each later request carries it too, until the user edits the message in the Claude tab, selects **Rewind** in the Code tab, or starts a new task or session. Have your gateway check the whole conversation in each request, not only the newest message.
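
This is a minimal sketch of a check that covers the whole conversation, assuming that a regular expression can express the rule. The `ACCT-` pattern and the function names are hypothetical, and the sketch inspects text only, not images or files.

```python
import re

# Hypothetical account number format; replace it with your own rule.
ACCOUNT_NUMBER = re.compile(r"\bACCT-\d{8}\b")


def strings(node):
    """Yield every string value in nested content, including tool results."""
    if isinstance(node, str):
        yield node
    elif isinstance(node, dict):
        for value in node.values():
            yield from strings(value)
    elif isinstance(node, list):
        for item in node:
            yield from strings(item)


def dlp_refusal(body):
    """Return (status, error body) to refuse a request, or None to forward it."""
    # Scan every message, because a refused one stays in later requests.
    if not any(ACCOUNT_NUMBER.search(s) for s in strings(body.get("messages", []))):
        return None
    return 400, {
        "type": "error",
        "error": {
            "type": "invalid_request_error",
            "message": "Account numbers can't be sent to Claude.",
            "details": {"error_code": "dlp_request_denied"},
        },
    }


# The match is in an earlier message, not in the newest one.
request = {"messages": [
    {"role": "user", "content": "Look up ACCT-12345678"},
    {"role": "user", "content": "Never mind, summarize the report"},
]}
print(dlp_refusal(request)[0])  # 400
```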

When a user reaches a budget, use the [response for a spend limit](/docs/third-party/claude-desktop/gateway-spend-limits#block-requests-at-a-spend-limit) instead.

## MCP tool search

[MCP tool search](https://code.claude.com/docs/en/mcp#scale-with-mcp-tool-search) loads MCP tool schemas on demand instead of inlining every schema into the context window. With tool search on, sessions send experimental request headers and fields to your gateway or provider. On some deployments, tool search is [off by default](#deployments-with-tool-search-off-by-default).

### Tool search on most gateway deployments

In Claude Desktop 18.57950.1 or later, tool search is on unless you set [`toolSearchEnabled`](/docs/third-party/claude-desktop/configuration#toolsearchenabled) to `false`. Earlier versions leave tool search off unless you set the key to `true`.

With tool search on, sessions add the tool-search request shape: the `tool-search-tool-2025-10-19` value in the `anthropic-beta` header, deferred tool loading, and `tool_reference` content blocks. LiteLLM in passthrough mode and Cloudflare AI Gateway both forward `anthropic-beta` headers and `tool_reference` content blocks.
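
To check that all three parts reach the provider, you can summarize them on each side of the gateway and compare. This sketch assumes that the header value is comma-separated and that deferred tools carry a `defer_loading` flag, so confirm that field name against your own traffic. The function names and the sample request are hypothetical.

```python
TOOL_SEARCH_BETA = "tool-search-tool-2025-10-19"


def count_blocks(node, block_type):
    """Count content blocks of one type at any nesting depth."""
    if isinstance(node, dict):
        own = 1 if node.get("type") == block_type else 0
        return own + sum(count_blocks(v, block_type) for v in node.values())
    if isinstance(node, list):
        return sum(count_blocks(item, block_type) for item in node)
    return 0


def tool_search_shape(beta_header, body):
    """Summarize the tool search parts of one request."""
    betas = {value.strip() for value in beta_header.split(",")}
    return {
        "beta": TOOL_SEARCH_BETA in betas,
        # Assumption: deferred tools are marked with defer_loading.
        "deferred_tools": sum(
            1 for tool in body.get("tools", []) if tool.get("defer_loading")
        ),
        "tool_references": count_blocks(body.get("messages", []), "tool_reference"),
    }


# Hypothetical request body.
body = {
    "tools": [{"name": "lookup", "defer_loading": True}, {"name": "search"}],
    "messages": [{"role": "user", "content": [
        {"type": "tool_result", "content": [{"type": "tool_reference"}]},
    ]}],
}

print(tool_search_shape(TOOL_SEARCH_BETA, body))
# {'beta': True, 'deferred_tools': 1, 'tool_references': 1}
```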

If your gateway refuses that shape with HTTP 400 or 422, the session sends the request again without tool search.

> [!WARNING]
>
> If your gateway refuses that shape with any other status, such as HTTP 403, each message fails until you set `toolSearchEnabled` to `false` and users [quit and reopen Claude Desktop](/docs/third-party/claude-desktop/configuration-format#when-a-configuration-change-on-a-device-takes-effect).

Claude Desktop turns off Claude Code's other experimental beta features on these deployments, apart from the provider's [Auto mode review](/docs/third-party/claude-desktop/gateway-auto-mode) and the [per-turn control and thinking values](#per-turn-control-header-value).

### Per-turn control header value

In Claude Desktop 19.28495.1 or later, sessions on newer models such as Claude Sonnet 5.5 also send the `per-turn-control-2026-07-01` value in the `anthropic-beta` header, unless `toolSearchEnabled` is `false`. This holds on [most gateway deployments](#tool-search-on-most-gateway-deployments) and on the deployments where [tool search is off by default](#deployments-with-tool-search-off-by-default). In Claude Desktop 20.24353.0 or later, these sessions can also send `thinking-token-count-2026-05-13` and `thinking-display-updates-2026-08-18`.

If your gateway or provider refuses one of these values with HTTP 400 or 422, the session sends the request again without that value. In Claude Desktop 19.39161.0 or later, the session also retries this way after an HTTP 403 whose error message names the value.

> [!WARNING]
>
> After any other refusal of one of these values, each message on those models fails until you set `toolSearchEnabled` to `false` and users quit and reopen Claude Desktop.
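
If your gateway has to refuse one of these values, a `400` that names the value lets the session recover. This is a minimal sketch, assuming a comma-separated header. The list of refused values, the function name, and the message text are hypothetical.

```python
# Hypothetical policy: values that this gateway does not forward.
REFUSED_BETAS = {"thinking-display-updates-2026-08-18"}


def beta_refusal(beta_header):
    """Return (status, error body) for a refused value, or None to forward."""
    for value in (part.strip() for part in beta_header.split(",")):
        if value in REFUSED_BETAS:
            # 400 is one of the statuses after which the session retries.
            return 400, {
                "type": "error",
                "error": {
                    "type": "invalid_request_error",
                    "message": f"Unsupported anthropic-beta value: {value}",
                },
            }
    return None


header = "per-turn-control-2026-07-01, thinking-display-updates-2026-08-18"
print(beta_refusal(header)[0])                      # 400
print(beta_refusal("per-turn-control-2026-07-01"))  # None
```

The sketch lists refused values rather than accepted ones, so any other value in the header passes through.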

### Deployments with tool search off by default

On these deployments, Claude Desktop turns off tool search together with Claude Code's other experimental beta features, apart from the provider's [Auto mode review](/docs/third-party/claude-desktop/gateway-auto-mode) and the [per-turn control and thinking values](#per-turn-control-header-value):

* Microsoft Foundry
* A [Claude apps gateway](https://code.claude.com/docs/en/claude-apps-gateway) whose policy has `code` settings
* Any provider other than **Gateway** that is configured with a custom base URL, unless the URL is [at Amazon's or Google's own host](#tool-search-with-an-amazon-or-google-base-url)

To turn tool search on for these deployments, set [`toolSearchEnabled`](/docs/third-party/claude-desktop/configuration#toolsearchenabled) to `true`. Setting the `ENABLE_TOOL_SEARCH` environment variable to `true` doesn't turn it on.

> [!WARNING]
>
> On these deployments, setting the key to `true` lifts the experimental-beta suppression for the sessions, so requests also carry Claude Code's other experimental beta headers and fields for that provider. Set it to `true` only if your proxy or provider forwards and accepts those headers and fields. Otherwise, requests can fail with HTTP 400.

### Tool search with an Amazon or Google base URL

Tool search and Claude Code's experimental beta features are on by default when the base URL is at the provider's own host:

* **Amazon Bedrock and Amazon Bedrock Mantle**: Amazon's host, including a VPC endpoint
* **Google Cloud's Agent Platform**: Google's host, including a Private Service Connect name

To turn off tool search and the beta features, apart from the provider's [Auto mode review](/docs/third-party/claude-desktop/gateway-auto-mode), set [`toolSearchEnabled`](/docs/third-party/claude-desktop/configuration#toolsearchenabled) to `false`. In versions earlier than Claude Desktop 19.56994.0, both are [off by default](#deployments-with-tool-search-off-by-default) with these URLs.

### Tool search on providers with no custom base URL

On Claude API, Google Cloud's Agent Platform, Amazon Bedrock, and Amazon Bedrock Mantle deployments with no custom base URL, tool search is on by default from Claude Desktop 1.49585.0 and `toolSearchEnabled` isn't needed. These versions leave Claude Code's experimental beta features on for those providers. On Google Cloud's Agent Platform, tool search applies to Claude 4.5 and later models. Tool search is also on by default on Claude Platform on AWS and Claude Models on Google Cloud (Anthropic managed).

To turn tool search off on these deployments, set `ENABLE_TOOL_SEARCH` to `false` in the `env` block of [Claude Code managed settings](https://code.claude.com/docs/en/settings#settings-files) on the device.

New managed settings can replace Claude Desktop's policy, including the sandbox, so follow [Add a key to Claude Code managed settings](/docs/third-party/claude-desktop/code-managed-settings).
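
This sketch shows only the shape of the change: it adds the key to the `env` block and keeps the other settings. It assumes that the settings are parsed JSON and that `env` values are strings. It doesn't replace the steps on that page. The function name and the existing variable are hypothetical.

```python
import json


def with_tool_search_off(settings):
    """Return a copy of settings with ENABLE_TOOL_SEARCH set to "false"."""
    # Assumption: env values are strings, so the value is "false", not False.
    env = {**settings.get("env", {}), "ENABLE_TOOL_SEARCH": "false"}
    return {**settings, "env": env}


# Hypothetical existing settings.
existing = {"env": {"EXAMPLE_VARIABLE": "1"}}

print(json.dumps(with_tool_search_off(existing)))
# {"env": {"EXAMPLE_VARIABLE": "1", "ENABLE_TOOL_SEARCH": "false"}}
```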

On app versions earlier than 1.49585.0, these providers also have tool search off by default, and setting `toolSearchEnabled` to `true` turns it on.
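
The defaults on this page can be summarized as a lookup by deployment type and app version. This sketch assumes that neither `toolSearchEnabled` nor `ENABLE_TOOL_SEARCH` is set, and it leaves out model limits such as the one on Google Cloud's Agent Platform. The deployment labels and the function names are hypothetical.

```python
# Hypothetical labels, mapped to the first version with tool search on by default.
ON_BY_DEFAULT_FROM = {
    "gateway": "18.57950.1",             # most gateway deployments
    "provider_host_url": "19.56994.0",   # base URL at Amazon's or Google's host
    "no_custom_base_url": "1.49585.0",   # provider with no custom base URL
    "off_by_default": None,              # for example, Microsoft Foundry
}


def parse_version(version):
    """Turn "19.56994.0" into a tuple that compares numerically."""
    return tuple(int(part) for part in version.split("."))


def tool_search_default(deployment, version):
    """Return True if tool search is on when neither setting is present."""
    first = ON_BY_DEFAULT_FROM[deployment]
    return first is not None and parse_version(version) >= parse_version(first)


print(tool_search_default("gateway", "19.28495.1"))            # True
print(tool_search_default("provider_host_url", "19.28495.1"))  # False
```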