# Spend limits on an LLM gateway
Source: https://claude.com/docs/third-party/claude-desktop/gateway-spend-limits

Show Claude Desktop users your own message when your LLM gateway blocks them at a budget or spend limit, and warn them before they reach it.

If your [LLM gateway](/docs/third-party/claude-desktop/gateway) enforces a budget or spend limit, you can have Claude Desktop show your own message when a user reaches it. Before that, you can [show users their limits](#show-users-their-limits) or [warn them in your own words](#warn-users-before-the-spend-limit).

## Block requests at a spend limit

When your gateway blocks a user at the limit, return HTTP `402` with your message in a [Messages API error body](https://platform.claude.com/docs/en/api/errors#error-shapes):

```json
{
  "type": "error",
  "error": {
    "type": "billing_error",
    "message": "You reached your monthly spend limit of $500. Ask your manager for an increase."
  }
}
```

Claude Desktop doesn't retry a `402`. Once your gateway accepts requests again, the user's next message in the same session goes through.
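
A minimal sketch of the check a gateway might run before it forwards a request. The function name `spend_limit_response`, the `(status, headers, body)` return shape, and amounts stored in cents are assumptions for illustration. The status code and error body come from this section.

```python
import json


def spend_limit_response(spent_cents: int, limit_cents: int):
    """Hypothetical helper: return (status, headers, body) to block, or None to allow."""
    if spent_cents < limit_cents:
        return None  # Under the limit: forward the request as usual.

    # Assumption: the limit is a whole number of US dollars, stored in cents.
    message = (
        f"You reached your monthly spend limit of ${limit_cents / 100:,.0f}. "
        "Ask your manager for an increase."
    )
    body = {"type": "error", "error": {"type": "billing_error", "message": message}}
    return 402, {"Content-Type": "application/json"}, json.dumps(body)


print(spend_limit_response(50_000, 50_000)[0])  # 402
print(spend_limit_response(27_140, 50_000))  # None
```

Because the check runs on every request, raising the limit is enough to let the user's next message through.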

The Claude and Code tabs show a **Billing issue** card, with your message below the app's own explanation.

![Card titled Billing issue. The app's explanation reads: You won't be able to start tasks until your IT team adds credits or updates billing. Below it, in monospace, is the gateway's message: You reached your monthly spend limit of \$500. Ask your manager for an increase.](https://mintcdn.com/claude-ai/_XP3pgAHpW92TgGc/images/third-party/gateway-billing-issue-card.png?fit=max\&auto=format\&n=_XP3pgAHpW92TgGc\&q=85\&s=b54737876348e2fa4f53a0adc5d01a1d)

The Billing issue card in a task, with an example gateway message in monospace.

> [!NOTE]
>
> The **Billing issue** card in the Claude tab requires Claude Desktop 4.4212.0 or later. In earlier versions, the Claude tab shows your message in a **Something went wrong** card with a **Try again** button.

### Write the spend limit message

Keep `error.message` short and say who can raise the limit. The **Billing issue** card shows your message as plain text, so a URL or email address in it isn't clickable. To give users a clickable HTTPS link, set `linkUrl` on the [`banner`](/docs/third-party/claude-desktop/configuration#banner), the notice across the top of the app window.

Avoid phrases that the app looks for in errors, such as "usage limit", "hit your limit", "hit your monthly limit", "out of usage", "budget exceeded", and "credit balance is too low". If your message contains one, the app can show its own card or text instead.
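
You could catch these problems before you deploy a message with a small check like the following sketch. The `check_message` helper is hypothetical, and it only knows the example phrases listed here (the app may look for others).

```python
import re

# Only the example phrases from this page; the app's own list may be longer.
RESERVED_PHRASES = (
    "usage limit",
    "hit your limit",
    "hit your monthly limit",
    "out of usage",
    "budget exceeded",
    "credit balance is too low",
)


def check_message(message: str) -> list:
    """Hypothetical helper: list the problems found in a spend limit message."""
    lowered = message.lower()  # This helper flags a phrase in any letter case.
    problems = [f"reserved phrase: {p}" for p in RESERVED_PHRASES if p in lowered]
    # Rough test for a URL or email address, which the card shows as plain text.
    if re.search(r"https?://|\S+@\S+", message):
        problems.append("link or email address isn't clickable")
    return problems


print(check_message("You hit your monthly limit."))
# ['reserved phrase: hit your monthly limit']
```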

### Other status codes at a spend limit

With these status codes, users can see a general error or a card about a different problem, and Code's card can hide or drop your message. In Claude Desktop 20.24353.0 or later, if the `type` of a `429` or `400` error is `budget_exceeded` and its message says "budget exceeded", Code shows **Spend limit reached** and the Claude tab shows **Stopped by a limit** instead.

* **`429`**: Claude Desktop can retry for about three minutes or longer before it shows an error, unless the response carries `x-should-retry: false`. Code then shows **Server is temporarily limiting requests**, and the Claude tab shows **Stopped by a limit**. When a [Claude apps gateway](https://code.claude.com/docs/en/claude-apps-gateway) blocks a user at a spend limit, Code shows another card instead:
  * **Local Code sessions outside WSL**: in Claude Desktop 4.23118.0 or later, **Spend limit reached** with the gateway's message
  * **Other Code sessions**: in Claude Desktop 19.9903.0 or later, the same card with `Ask your admin for a higher limit.` in place of the gateway's message
* **`401` or `403`**: Code shows a card about credentials, sign-in, or permissions.
* **`400`**: Code shows **Invalid request**.
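
If your gateway can only return `429`, a response along these lines combines the `budget_exceeded` type with `x-should-retry: false`. This sketch assumes that the error uses the same body shape as the `402` response, and the function name and message text are illustrative.

```python
import json


def budget_exceeded_429():
    """Hypothetical helper: return (status, headers, body) for a 429 at a spend limit."""
    headers = {
        "Content-Type": "application/json",
        # Without this header, Claude Desktop can retry for minutes first.
        "x-should-retry": "false",
    }
    # Assumption: the type goes in error.type, as in the Messages API error body.
    body = {
        "type": "error",
        "error": {
            "type": "budget_exceeded",
            # The message must say "budget exceeded" as well.
            "message": "Monthly budget exceeded. Ask your manager for an increase.",
        },
    }
    return 429, headers, json.dumps(body)


status, headers, body = budget_exceeded_429()
print(status, headers["x-should-retry"])  # 429 false
```

The `budget_exceeded` handling applies in Claude Desktop 20.24353.0 or later, so `402` is likely the safer choice when you control the status code.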

## Show users their limits

Users can see their own limits under **Settings > Usage**: the share used, the reset time, and the spend. They also see a notice above the message box when they come close to a limit. In Claude Desktop 20.3155.0 or later, the notice appears from these shares:

* **5-hour limit**: 90%
* **Weekly limit**: 75%
* **Spend limit**: 75%, and again from 95%

If a user is past these shares on several limits, the notice is about the limit that they're closest to reaching. Before Claude Desktop 20.3155.0, the notice appears from 75% of any limit, and again from 95%.
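
To predict which limit a user's notice is about in 20.3155.0 or later, you can model the rule roughly as follows. This is a sketch, not the app's code: `notice_limit` is hypothetical, it reads "closest" as the highest share used, and it ignores the second spend notice at 95%. The keys are the `kind` values of the usage response.

```python
from typing import Optional

# First share (in percent) at which each kind of limit triggers a notice.
THRESHOLDS = {"session": 90, "weekly_all": 75, "spend": 75}


def notice_limit(percent_by_kind: dict) -> Optional[str]:
    """Hypothetical helper: return the kind the notice is about, or None."""
    past = {k: p for k, p in percent_by_kind.items() if p >= THRESHOLDS[k]}
    # Assumption: the closest limit is the one with the highest share used.
    return max(past, key=past.get) if past else None


print(notice_limit({"session": 85, "weekly_all": 80}))  # weekly_all
print(notice_limit({"session": 92, "spend": 96}))  # spend
print(notice_limit({"session": 42, "weekly_all": 18}))  # None
```

In the first call, the 5-hour limit has the higher share but is still below its 90% threshold, so the weekly limit gets the notice.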

A [Claude apps gateway](https://code.claude.com/docs/en/claude-apps-gateway) that sets a spend limit needs no further setup. On another gateway, [answer the usage request](#answer-the-usage-request). Support depends on how users authenticate:

* **[Single sign-on](/docs/third-party/claude-desktop/gateway-sso) with your identity provider, or a [credential helper](/docs/third-party/claude-desktop/credential-helper)**: requires Claude Desktop 19.56994.0 or later.
* **Sign-in that your gateway runs itself**: the notice requires Claude Desktop 19.56994.0 or later. Earlier versions show the limits under **Settings > Usage**.
* **A static API key, or the `x-api-key` auth scheme**: Claude Desktop doesn't request the limits.
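
The three cases can be summarized as a lookup, which may help when you check what a given device supports. The function names and the `auth` labels are hypothetical, and the sketch assumes that a version string is three dot-separated numbers.

```python
MIN_VERSION = (19, 56994, 0)


def parse_version(version: str) -> tuple:
    """Compare versions as numbers: as text, "4.4212.0" sorts after "19.56994.0"."""
    return tuple(int(part) for part in version.split("."))


def limit_support(auth: str, version: str) -> tuple:
    """Hypothetical helper: return (limits on the Usage page, notice shown)."""
    recent = parse_version(version) >= MIN_VERSION
    # The auth labels below are made up for this example.
    if auth in ("sso", "credential_helper"):
        return recent, recent
    if auth == "gateway_sign_in":
        return True, recent  # Earlier versions show the page but no notice.
    if auth == "static_key":
        return False, False  # Claude Desktop doesn't request the limits.
    raise ValueError(f"unknown auth method: {auth}")


print(limit_support("gateway_sign_in", "4.4212.0"))  # (True, False)
print(limit_support("sso", "20.3155.0"))  # (True, True)
```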

### Let users request a higher spend limit

In Claude Desktop 20.10192.0 or later, users of a [Claude apps gateway](https://code.claude.com/docs/en/claude-apps-gateway) can ask for a higher limit. A user who is at or near their own weekly or monthly spend limit clicks **Request more** in the app. The button appears only if all of these are true:

* The gateway's version supports these requests
* The gateway's configuration sets `admin_groups`, and doesn't set `blocked_message`
* The user isn't a member of `admin_groups`
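
When you troubleshoot a missing button, these conditions can be checked with a sketch like this one. The function and parameter names are hypothetical.

```python
def can_request_more(
    gateway_supports_requests: bool,
    admin_groups_set: bool,
    blocked_message_set: bool,
    user_in_admin_groups: bool,
) -> bool:
    """Hypothetical helper: True if all three conditions for the button hold."""
    return (
        gateway_supports_requests
        and admin_groups_set  # admin_groups is set
        and not blocked_message_set  # blocked_message isn't set
        and not user_in_admin_groups  # the user isn't an admin
    )


print(can_request_more(True, True, False, False))  # True
print(can_request_more(True, True, False, True))  # False
```

The sketch leaves out the Claude Desktop version and whether the user is at or near their limit, which also have to hold.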

In Claude Desktop 20.12914.0 or later, a user can also click **Request more** when the shared budget of the user's group is used up, if the gateway's version supports that. Admins need this version too: an earlier version presents the request as one for the user's own limit, and raising that limit doesn't unblock the user.

The gateway sends no email about a request. Members of `admin_groups` see the number of open requests beside **Apps gateway admin** in Claude Desktop's account menu. On that page, they can raise the user's limit or the group's budget, or dismiss the request. In Claude Desktop 20.10192.0 or later, the page also shows how many users a spend limit currently blocks, if the gateway's version supports that. Clicking the number lists those users.

In Claude Desktop 20.24353.0 or later, you can also send users to your own page to ask for more. Update your devices first, because an [earlier version doesn't recognize the key](/docs/third-party/claude-desktop/mdm#keys-that-an-earlier-version-does-not-recognize). Then set [`usageLimitRequestUrl`](/docs/third-party/claude-desktop/configuration#usagelimitrequesturl) to the page's address. When a user reaches a Claude apps gateway's spend limit or the [token limit](/docs/third-party/claude-desktop/configuration#inferencemaxtokensperwindow) and can't ask for more in the app, the app shows a **Request more** button that opens your page.
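
One way to respect that order is to add the key only once every device reports a recent enough version. In this sketch, the `request_url_config` helper, the list of device versions, and the page address are assumptions. Only the key name and the minimum version come from this page.

```python
MIN_VERSION = (20, 24353, 0)


def request_url_config(device_versions: list, url: str) -> dict:
    """Hypothetical helper: return the key only when every device is updated."""
    parsed = [tuple(int(p) for p in v.split(".")) for v in device_versions]
    if parsed and all(v >= MIN_VERSION for v in parsed):
        return {"usageLimitRequestUrl": url}
    return {}  # No devices reported, or one is too old to recognize the key.


page = "https://it.example.corp/request-more"  # Placeholder address.
print(request_url_config(["20.24353.0", "20.12914.0"], page))  # {}
```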

### Answer the usage request

Serve `GET /api/oauth/usage` under your gateway's base URL. For a base URL of `https://llm-gateway.example.corp/claude`, the address is `https://llm-gateway.example.corp/claude/api/oauth/usage`. Claude Desktop sends the user's credential in an `Authorization: Bearer` header. Version 19.56994.0 or later also sends your configured headers.

Answer `200` with that user's limits:

```json
{
  "limits": [
    {"kind": "session", "percent": 42, "resets_at": "2027-01-05T15:00:00Z"},
    {"kind": "weekly_all", "percent": 18, "resets_at": "2027-01-11T00:00:00Z"},
    {
      "kind": "spend",
      "group": "monthly",
      "percent": 54,
      "resets_at": "2027-02-01T00:00:00Z",
      "is_active": true
    }
  ],
  "extra_usage": {
    "is_enabled": true,
    "monthly_limit": 50000,
    "used_credits": 27140,
    "utilization": 54,
    "currency": "USD"
  }
}
```

* **`limits`** is required. Send one entry for each limit, and leave out the kinds that you don't have: `session` is a 5-hour limit, `weekly_all` a weekly limit, and `spend` a spend limit. For a user with no limit, send an empty list.
* **`percent`** is the share used, from 0 to 100. For `spend`, Claude Desktop takes the share from `utilization` in `extra_usage` instead.
* **`resets_at`** is an ISO 8601 time. If it's missing or not in the future, the user sees the limit on the page but gets no notice.
* **`group`** gives the period of a spend limit: `daily`, `weekly`, or `monthly`. Claude Desktop shows one spend limit, the one with `"is_active": true`.
* **`extra_usage`** holds the amounts of that spend limit. All five fields are required. `monthly_limit` and `used_credits` are the amounts times 100, whatever the period, so `50000` is \$500.00. `is_enabled` must be `true`, and `currency` is a three-letter code in capitals. If a field is missing or malformed, users don't see the spend limit.
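
A minimal sketch of how a gateway might derive the spend fields from a user's amounts. The `spend_usage` helper is hypothetical, and rounding the share down and capping it at 100 are choices made for this example.

```python
from decimal import Decimal


def spend_usage(spent: Decimal, limit: Decimal, currency: str, period: str, resets_at: str) -> dict:
    """Hypothetical helper: build a usage body for a user with one spend limit."""
    # Amounts are sent times 100, whatever the period.
    limit_x100 = int(limit * 100)
    used_x100 = int(spent * 100)
    # Assumption: round down and cap at 100. Requires a limit above zero.
    share = min(100, used_x100 * 100 // limit_x100)
    return {
        "limits": [
            {
                "kind": "spend",
                "group": period,  # daily, weekly, or monthly
                "percent": share,
                "resets_at": resets_at,
                "is_active": True,
            }
        ],
        "extra_usage": {
            "is_enabled": True,
            "monthly_limit": limit_x100,
            "used_credits": used_x100,
            "utilization": share,  # The share that Claude Desktop uses for spend.
            "currency": currency.upper(),
        },
    }


usage = spend_usage(Decimal("271.40"), Decimal("500"), "usd", "monthly", "2027-02-01T00:00:00Z")
print(usage["extra_usage"]["used_credits"], usage["extra_usage"]["utilization"])  # 27140 54
```

`Decimal` avoids the rounding errors that multiplying a float amount by 100 can introduce.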

To show no limits, answer `404`. Also answer `404` if a credential helper prints one key for several users, because each of them would see the key's limits as their own. Don't forward the request to a model provider, because its answer isn't about the user.
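
These rules could look like the following WSGI sketch for the example base URL, which ends in `/claude`. The `USERS` table, its tokens, and its `shared` flag stand in for your own credential lookup, and answering `404` to an unknown credential is an assumption.

```python
import json

USAGE_PATH = "/claude/api/oauth/usage"

# Hypothetical lookup table: replace with your gateway's credential store.
USERS = {
    "token-alice": {
        "shared": False,
        "limits": [{"kind": "session", "percent": 42, "resets_at": "2027-01-05T15:00:00Z"}],
    },
    "token-team": {"shared": True, "limits": []},  # One key for several users.
}


def app(environ, start_response):
    """Answer the usage request locally, without calling a model provider."""
    auth = environ.get("HTTP_AUTHORIZATION", "")
    user = USERS.get(auth[len("Bearer "):]) if auth.startswith("Bearer ") else None
    is_usage = environ["REQUEST_METHOD"] == "GET" and environ["PATH_INFO"] == USAGE_PATH

    # Shared keys get 404. Assumption: unknown credentials get 404 as well.
    if not is_usage or user is None or user["shared"]:
        start_response("404 Not Found", [("Content-Type", "text/plain")])
        return [b"Not found"]

    start_response("200 OK", [("Content-Type", "application/json")])
    return [json.dumps({"limits": user["limits"]}).encode()]
```

To try it locally, you can serve it with `wsgiref.simple_server.make_server("127.0.0.1", 8000, app).serve_forever()`.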

### When Claude Desktop requests usage

Expect a request when Claude Desktop starts, when the user returns to the app, after a limit resets, and at these times:

* **After Claude's replies**: at most once a minute when the user is at 75% or more of a limit, and at most once every five minutes otherwise
* **When the user opens Settings > Usage**: right away, then every five minutes while the page is open in the active window
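
These rates give a rough upper bound on the load from requests sent after replies. The sketch assumes one active device per user and leaves out the other triggers (app start, return to the app, limit resets, and the Usage page). The function names and user counts are illustrative.

```python
def min_gap_seconds(percents: list) -> int:
    """Hypothetical helper: shortest gap between requests sent after replies."""
    return 60 if any(p >= 75 for p in percents) else 300


def peak_requests_per_minute(all_user_percents: list) -> float:
    """Upper bound, assuming one device per user and constant replies."""
    return sum(60 / min_gap_seconds(p) for p in all_user_percents)


# Example: 100 users near a limit and 900 users well below theirs.
users = [[80]] * 100 + [[20]] * 900
print(round(peak_requests_per_minute(users)))  # 280
```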

## Warn users before the spend limit

To show a one-line warning in your own words, use one of these places:

* **Across the top of the app window**: set the [`banner`](/docs/third-party/claude-desktop/configuration#banner) configuration key to show a one-line notice. If you serve configuration per user, for example from a [bootstrap server](/docs/third-party/claude-desktop/bootstrap), each user's notice can show their own figure, such as "You have used 82% of your monthly budget."
* **Above the message box**: set up a [status line](/docs/third-party/claude-desktop/status-line). Claude Desktop runs a program that you install on the user's device and shows the line it prints.
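
Either place needs a single line of text per user, which you might compute as in this sketch. The `budget_notice` helper, the amounts in cents, and the 75% starting point are assumptions. How the line reaches the `banner` key or the status line depends on your setup.

```python
from typing import Optional


def budget_notice(spent_cents: int, limit_cents: int, warn_at: int = 75) -> Optional[str]:
    """Hypothetical helper: return a one-line notice, or None below warn_at percent."""
    share = spent_cents * 100 // limit_cents  # Whole percent, rounded down.
    if share < warn_at:  # Assumption: stay quiet below 75% by default.
        return None
    return f"You have used {share}% of your monthly budget."


print(budget_notice(41_000, 50_000))  # You have used 82% of your monthly budget.
```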

Claude Desktop can also limit each user's tokens, separately from your gateway's budget, and warn users before they reach that limit. To set it up and check where it applies, see the [token limit keys](/docs/third-party/claude-desktop/configuration#inferencemaxtokensperwindow).

In Claude Desktop 20.24353.0 or later, you can have every user's token count start over on the first of each month at 00:00 UTC. Update your devices, and then set [`inferenceTokenWindowPeriod`](/docs/third-party/claude-desktop/configuration#inferencetokenwindowperiod) to `monthly` and `inferenceTokenWindowHours` to `720`. A [Claude apps gateway](https://code.claude.com/docs/en/claude-apps-gateway) that doesn't recognize `inferenceTokenWindowPeriod` fails to start if that key is in its configuration.
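
A short sketch of the two monthly settings, and of the reset time you could quote to users. Writing the hours as a number rather than a string is an assumption, and `next_monthly_reset` is a hypothetical helper.

```python
from datetime import datetime, timezone

# Assumption: the hours value is a number in your configuration format.
MONTHLY_WINDOW = {
    "inferenceTokenWindowPeriod": "monthly",
    "inferenceTokenWindowHours": 720,
}


def next_monthly_reset(now: datetime) -> datetime:
    """Hypothetical helper: the first of the next month at 00:00 UTC."""
    now = now.astimezone(timezone.utc)  # The month boundary is in UTC.
    year, month = (now.year + 1, 1) if now.month == 12 else (now.year, now.month + 1)
    return datetime(year, month, 1, tzinfo=timezone.utc)


now = datetime(2027, 1, 5, 15, 0, tzinfo=timezone.utc)
print(next_monthly_reset(now).isoformat())  # 2027-02-01T00:00:00+00:00
```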