# Set up single sign-on for an LLM gateway
Source: https://claude.com/docs/third-party/claude-desktop/gateway-sso

Have each Claude Desktop user sign in to your LLM gateway with their work account through Microsoft Entra ID, Okta, or another OIDC provider

With single sign-on, each user signs in with their own work account, so you don't distribute a shared API key for your [LLM gateway](/docs/third-party/claude-desktop/gateway). After the user signs in through their browser, the app sends a per-user token to your gateway on every request. Your gateway checks that token to confirm who the user is.

## Prerequisites for single sign-on

You need the following:

* An LLM gateway that can validate JSON Web Tokens (JWTs) and meets the [gateway requirements](/docs/third-party/claude-desktop/gateway-requirements). LiteLLM, Kong, Envoy, and Azure API Management all support JWT validation.
* Admin access to your identity provider to register a new application. The provider can be Microsoft Entra ID, Okta, or another OpenID Connect provider that doesn't require a client secret.
* A way to push managed configuration to user devices (your existing MDM)

> [!NOTE]
>
> Don't use Google Workspace as the identity provider. Google's token endpoint requires a client secret even for a client of the **Desktop app** type, and Claude Desktop doesn't send a client secret in this sign-in. To sign users in with Google, use a gateway that runs its own sign-in, such as a [Claude apps gateway](https://code.claude.com/docs/en/claude-apps-gateway-deploy#identity-provider-setup).

## Set up single sign-on

These steps use Microsoft Entra ID and sign users in through their browser.

* **For Okta**: take the values from [Use Okta as the identity provider](#use-okta-as-the-identity-provider)
* **For the OS identity broker in place of the browser**: read [the broker guide](/docs/third-party/claude-desktop/entra-broker) before you register the application

> [!NOTE]
>
> For a Microsoft Entra tenant in GCC High or DoD, register the application at `https://entra.microsoft.us`, and use `login.microsoftonline.us` wherever these steps show `login.microsoftonline.com`. These tenants sign in through the system browser, not the [OS identity broker](/docs/third-party/claude-desktop/entra-broker#gcc-high-and-dod-tenants).

**1. Register an application in Entra ID**

In the [Microsoft Entra admin center](https://entra.microsoft.com), go to **Identity > Applications > App registrations** and select **New registration**. Give it a name such as `Claude Desktop gateway`, choose **Accounts in this organizational directory only**, and select **Register**.

On the overview page, copy the **Application (client) ID** and **Directory (tenant) ID**.

Open the **Authentication** blade, select **Add a platform**, and choose **Mobile and desktop applications**. Under **Custom redirect URIs**, add exactly:

```text theme={null}
http://127.0.0.1/callback
```

Check these details:

* Use `127.0.0.1` (not `localhost`), and include the `/callback` path
* Add the URI under the **Mobile and desktop applications** platform. Entra allows any local port only on that platform, and the app picks a free port at sign-in.
* You don't need a client secret or any additional API permissions
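
To see why the registered URI has no port, here is a minimal sketch of a loopback listener that asks the operating system for a free port. The function name is hypothetical, and this is not Claude Desktop's code. It only illustrates the shape of the URI used at sign-in.

```python
import socket


def open_callback_listener():
    """Hypothetical helper: listen on a free loopback port for the redirect."""
    sock = socket.socket(socket.AF_INET, socket.SOCK_STREAM)
    # Port 0 tells the operating system to choose any free port.
    sock.bind(("127.0.0.1", 0))
    sock.listen(1)
    port = sock.getsockname()[1]
    return sock, f"http://127.0.0.1:{port}/callback"


listener, redirect_uri = open_callback_listener()
print(redirect_uri)  # The port can differ on each run.
listener.close()
```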

If you manage this configuration from the Enterprise Admin Console, and developers also sign in to the gateway from Claude Code in the terminal, add a second redirect URI. See [Prepare your gateway](/docs/third-party/claude-desktop/admin-console-claude-code#prepare-your-gateway).

By default, anyone in your tenant can sign in to the application. To choose who can sign in, see Microsoft's guide to [restricting an app to a set of users](https://learn.microsoft.com/entra/identity-platform/howto-restrict-your-app-to-a-set-of-users).

**2. Configure your gateway to validate the token**

Tell your gateway to accept the bearer token only if it was issued by your tenant for this application.

In LiteLLM, this setup requires a LiteLLM Enterprise license, a database, and a master key. For the full configuration, see LiteLLM's [JWT-based Auth](https://docs.litellm.ai/docs/proxy/token_auth) guide. Merge these settings into your LiteLLM `config.yaml`:

```yaml theme={null}
environment_variables:
  JWT_PUBLIC_KEY_URL: https://login.microsoftonline.com/YOUR_TENANT_ID/discovery/v2.0/keys
  JWT_AUDIENCE: YOUR_CLIENT_ID
  JWT_ISSUER: https://login.microsoftonline.com/YOUR_TENANT_ID/v2.0

general_settings:
  enable_jwt_auth: true
  litellm_jwtauth:
    user_id_jwt_field: oid
    enforce_rbac: true
```

Replace `YOUR_TENANT_ID` and `YOUR_CLIENT_ID` with the values that you copied from Entra ID. `JWT_ISSUER` must match the `iss` claim of the token your gateway receives. By default the app sends an ID token, and its `iss` is the **Issuer URL** that you enter in the app.
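
If you generate the gateway configuration from a script, a small sketch like this one keeps the key URL and the issuer on the same host and tenant. The function name is hypothetical. The URL patterns come from the YAML settings, and the `.us` host is the one for GCC High and DoD tenants.

```python
def entra_jwt_settings(tenant_id, client_id, host="login.microsoftonline.com"):
    """Hypothetical helper: build the three JWT settings for one tenant."""
    base = f"https://{host}/{tenant_id}"
    return {
        "JWT_PUBLIC_KEY_URL": f"{base}/discovery/v2.0/keys",
        "JWT_AUDIENCE": client_id,
        "JWT_ISSUER": f"{base}/v2.0",
    }


commercial = entra_jwt_settings("YOUR_TENANT_ID", "YOUR_CLIENT_ID")
# GCC High and DoD tenants swap only the host name.
government = entra_jwt_settings(
    "YOUR_TENANT_ID", "YOUR_CLIENT_ID", host="login.microsoftonline.us"
)
print(government["JWT_ISSUER"])
```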

> [!WARNING]
>
> The `JWT_AUDIENCE` line is required. Without it, your gateway accepts tokens issued to any application in your tenant, not just this one.

For Kong, Envoy, or Azure API Management, configure the equivalent JWT validation policy with the same JWKS URL, audience, and issuer.
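
Whichever gateway you use, the issuer and audience settings amount to claim comparisons like the ones in this sketch. It assumes the gateway has already verified the token's signature against the JWKS keys, which the sketch leaves out. The function name and sample claims are hypothetical, and no gateway's actual code is shown.

```python
import time


def check_claims(claims, issuer, audience, now=None):
    """Hypothetical claim check. Assumes the signature is ALREADY verified."""
    now = time.time() if now is None else now
    if claims.get("iss") != issuer:
        raise ValueError("token came from a different issuer")
    # The JWT `aud` claim can be a single string or a list of strings.
    aud = claims.get("aud")
    audiences = aud if isinstance(aud, list) else [aud]
    if audience not in audiences:
        raise ValueError("token was issued to a different application")
    if claims.get("exp", 0) <= now:
        raise ValueError("token has expired")
    return True


ISSUER = "https://login.microsoftonline.com/YOUR_TENANT_ID/v2.0"
# Hypothetical token from the same tenant, issued to another application.
other_app = {"iss": ISSUER, "aud": "OTHER_CLIENT_ID", "exp": 2000}
try:
    check_claims(other_app, ISSUER, "YOUR_CLIENT_ID", now=1000)
except ValueError as err:
    print(err)  # token was issued to a different application
```

The sample token passes the issuer check, so the audience check is the only one that stops it.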

**3. Create user records in LiteLLM**

Skip this step for other gateways. With `enforce_rbac` set to `true`, LiteLLM refuses a token that doesn't identify a user. LiteLLM also rejects a user who has no LiteLLM user record, so do one of these:

* Create each record with the user's `oid` value (`sub` for Okta) as its user ID
* [Create user records at first sign-in](#create-user-records-at-first-sign-in)
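
For the first option, this sketch builds one request per user without sending it. It assumes your LiteLLM version creates users through `POST /user/new` with a `user_id` field and accepts the master key as a bearer token, so check both against LiteLLM's API reference. The function name and the sample values are placeholders.

```python
import json
import urllib.request


def new_user_request(base_url, master_key, user_id):
    """Hypothetical helper: build (but don't send) a create-user request."""
    # Assumption: LiteLLM exposes POST /user/new and reads `user_id`.
    return urllib.request.Request(
        base_url.rstrip("/") + "/user/new",
        data=json.dumps({"user_id": user_id}).encode("utf-8"),
        headers={
            "Authorization": f"Bearer {master_key}",
            "Content-Type": "application/json",
        },
        method="POST",
    )


# Pass the user's `oid` value (`sub` for Okta) as the user ID.
request = new_user_request(
    "https://llm-gateway.example.corp", "YOUR_MASTER_KEY", "USER_OID"
)
print(request.get_method(), request.full_url)
```

To send the request, pass it to `urllib.request.urlopen`.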

**4. Configure the app**

Open the [in-app configuration window](/docs/third-party/claude-desktop/in-app-configuration#open-the-configuration-window) (**Developer > Configure Third-Party Inference…**). In the **Connection** section, set **Inference provider** to **Gateway** and **Credential kind** to **Interactive sign-in**. Then fill in these fields:

* **Gateway base URL**: enter your gateway's address, such as `https://llm-gateway.example.corp`. Leave out `/v1` at the end, because the app adds `/v1/messages`.
* **Gateway SSO IdP (OIDC)**:
  * **Client ID**: `YOUR_CLIENT_ID`
  * **Issuer URL**: `https://login.microsoftonline.com/YOUR_TENANT_ID/v2.0`
  * **Scopes**: leave empty for the default
  * **Redirect port**: leave empty
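
A base URL that already ends in `/v1` would repeat that path segment once the app adds `/v1/messages`. As a pre-deployment check, a minimal sketch (hypothetical function name, and assuming the suffix is appended to the base URL as plain text) could look like this:

```python
def messages_url(base_url):
    """Hypothetical check: return the request URL, or reject a /v1 suffix."""
    base = base_url.rstrip("/")
    if base.endswith("/v1"):
        raise ValueError("remove /v1 from the gateway base URL")
    # Assumption: the app appends this path directly to the base URL.
    return base + "/v1/messages"


print(messages_url("https://llm-gateway.example.corp"))
# https://llm-gateway.example.corp/v1/messages
```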

**5. Test and deploy the configuration**

Continue from **Test the connection** in [Connect Claude Desktop to your gateway](/docs/third-party/claude-desktop/gateway#connect-claude-desktop-to-your-gateway). When you click **Test connection**, the app might open your browser so you can sign in.

**6. Check the sign-in on a device**

When a user next opens Claude Desktop, they see a **Sign in with your organization** button. The button opens your Entra sign-in page in their browser. If the sign-in fails, see [Sign-in errors](/docs/third-party/claude-desktop/gateway-troubleshooting#sign-in-errors).

The app keeps users signed in and refreshes the token in the background. If the session is revoked or expires under your tenant's policy, the app shows a **Sign in again** prompt, which reopens the sign-in page in the browser.

## Use Okta as the identity provider

Follow [Set up single sign-on](#set-up-single-sign-on) with these changes.

**1. Register an application in Okta**

In the Okta Admin Console, create a **Native** application with the **Authorization Code** and **Refresh Token** grant types. Okta requires the redirect URI to match exactly, including the port, so pick a fixed port (for example `53180`) and register `http://127.0.0.1:53180/callback`.

The [second redirect URI for Claude Code in the terminal](/docs/third-party/claude-desktop/admin-console-claude-code#register-the-redirect-uri-for-the-terminal) uses the same port.
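
The fixed port follows from how each provider compares redirect URIs. This sketch is a simplified model of the two rules described on this page, not either provider's real matching logic. The function names and the port `61234` are hypothetical.

```python
from urllib.parse import urlsplit


def matches_exactly(registered, requested):
    """Simplified Okta rule: the whole URI must match, including the port."""
    return registered == requested


def matches_any_port(registered, requested):
    """Simplified Entra desktop-platform rule: ignore the loopback port."""
    a, b = urlsplit(registered), urlsplit(requested)
    return (a.scheme, a.hostname, a.path) == (b.scheme, b.hostname, b.path)


# Hypothetical URI with a port picked at sign-in.
requested = "http://127.0.0.1:61234/callback"
print(matches_any_port("http://127.0.0.1/callback", requested))       # True
print(matches_exactly("http://127.0.0.1:53180/callback", requested))  # False
```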

**2. Configure your gateway to validate the token**

In your gateway's JWT validation, set the JWKS URL to `https://YOUR_ORG.okta.com/oauth2/v1/keys`. For a custom authorization server, use the `jwks_uri` value from its metadata document instead. Set the audience to the Okta client ID and the issuer to your **Issuer URL**. In LiteLLM, also set `user_id_jwt_field` to `sub`:

```yaml theme={null}
environment_variables:
  JWT_PUBLIC_KEY_URL: https://YOUR_ORG.okta.com/oauth2/v1/keys
  JWT_AUDIENCE: YOUR_CLIENT_ID
  JWT_ISSUER: https://YOUR_ORG.okta.com

general_settings:
  enable_jwt_auth: true
  litellm_jwtauth:
    user_id_jwt_field: sub
    enforce_rbac: true
```

**3. Configure the app**

In **Gateway SSO IdP (OIDC)**, enter the Okta client ID, set **Issuer URL** to `https://YOUR_ORG.okta.com`, and set **Redirect port** to the port that you registered.

> [!NOTE]
>
> Use the issuer value, not the **Metadata URI** (which ends in `/.well-known/openid-configuration`). If you are unsure, open the metadata URI in a browser and copy the `"issuer"` field from the JSON response. For a custom Okta authorization server, the issuer is `https://YOUR_ORG.okta.com/oauth2/AUTH_SERVER_ID`.
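
You can also read the issuer and the JWKS URL from the metadata document with a script. In this sketch, the function names are hypothetical and the sample document is trimmed to two fields so it runs without a network call.

```python
import json
import urllib.request


def fetch_metadata(metadata_uri):
    """Hypothetical helper: download the OIDC metadata document."""
    with urllib.request.urlopen(metadata_uri, timeout=10) as response:
        return json.load(response)


def gateway_values(metadata):
    """Return the Issuer URL and the JWKS URL from the metadata."""
    return metadata["issuer"], metadata["jwks_uri"]


# Trimmed stand-in for the result of fetch_metadata(...).
sample = {
    "issuer": "https://YOUR_ORG.okta.com",
    "jwks_uri": "https://YOUR_ORG.okta.com/oauth2/v1/keys",
}
issuer, jwks_uri = gateway_values(sample)
print(issuer, jwks_uri)
```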

## Map users at the gateway

Claude Desktop forwards the identity provider's token to your gateway verbatim. It doesn't add, remove, or rewrite any claims.

With the default scopes (`openid profile email offline_access`), the ID token your gateway receives contains the standard OIDC `sub`, `email`, and `name` claims, plus whatever your provider includes for the `profile` scope. To confirm exactly which claims are present, base64url-decode the middle segment (the payload, between the two dots) of the `Authorization: Bearer` value your gateway receives.
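
A minimal sketch of that inspection follows. It only reads the claims and doesn't verify the signature, so use it for debugging and never to authenticate a request. The function name and the sample token are hypothetical.

```python
import base64
import json


def decode_claims(authorization):
    """Hypothetical helper: read JWT claims WITHOUT verifying the signature."""
    token = authorization.split()[-1]  # Drop the "Bearer" prefix.
    payload = token.split(".")[1]      # A JWT is header.payload.signature.
    # JWT segments omit base64 padding, so add it back before decoding.
    padded = payload + "=" * (-len(payload) % 4)
    return json.loads(base64.urlsafe_b64decode(padded))


# Build a fake token whose header and signature are placeholders.
claims = {"sub": "USER_SUB", "email": "user@example.com", "name": "Example User"}
segment = base64.urlsafe_b64encode(json.dumps(claims).encode()).decode().rstrip("=")
header_value = f"Bearer header.{segment}.signature"
print(sorted(decode_claims(header_value)))  # ['email', 'name', 'sub']
```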

Key the gateway's user record on the provider's immutable user ID rather than on the email address, so the record survives email or name changes:

* **Entra ID**: `oid`
* **Okta and most other OIDC providers**: `sub`

### Create user records at first sign-in

If your gateway has no existing user records to preserve, you can have it create them at first sign-in. For LiteLLM, add `user_id_upsert: true` under `litellm_jwtauth`, and keep the rest of the settings that validate the token.
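
This sketch models the difference between rejecting an unknown user and creating a record at first sign-in. It is not LiteLLM's implementation: the in-memory dictionary, function name, and sample claims are all hypothetical, and the token is assumed to be validated already.

```python
def resolve_user(claims, records, id_claim, upsert):
    """Hypothetical lookup keyed on an immutable claim (`oid` or `sub`)."""
    user_id = claims.get(id_claim)
    if not user_id:
        raise PermissionError("token doesn't identify a user")
    if user_id not in records:
        if not upsert:
            raise PermissionError("no user record for this ID")
        records[user_id] = {}  # First sign-in creates the record.
    # Email is stored as an attribute, not used as the key.
    records[user_id]["email"] = claims.get("email")
    return user_id


records = {}
resolve_user({"oid": "USER_OID", "email": "old@example.com"}, records, "oid", True)
resolve_user({"oid": "USER_OID", "email": "new@example.com"}, records, "oid", True)
print(records)  # {'USER_OID': {'email': 'new@example.com'}}
```

Because the key is the `oid` value, the email change updates the existing record instead of creating a second one.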

### Send more claims to the gateway

If you need additional claims (for example, a `groups` claim for team-level budgets), add them on your identity provider's authorization server. To request a non-default scope, set `scopes` in [`inferenceGatewayOidc`](/docs/third-party/claude-desktop/gateway#inferencegatewayoidc).

## Refresh tokens and session lifetime

Silent token refresh requires the `offline_access` scope on the authorization request. Whether the request includes it depends on how you set `scopes` and `bearerTokenType`:

* **`scopes` left unset**: the default (`openid profile email offline_access`) includes the scope.
* **`bearerTokenType: "access_token"`**: Claude Desktop automatically appends `offline_access` to whatever `scopes` value you supply, unless `appendOfflineAccess` is set to `false`.
* **`bearerTokenType: "id_token"` (the default) with `scopes` set explicitly**: Claude Desktop doesn't add `offline_access` for you. Include it in your `scopes` value if you want silent refresh. Without it, users are prompted to sign in again each time the ID token expires (commonly about one hour).

Keep the automatic append for Entra ID, Okta, and Auth0. If your authorization server rejects `offline_access` with an `invalid_scope` error, set `appendOfflineAccess` to `false` and include your provider's own refresh-token scope in `scopes`.
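
The rules in this section can be sketched as a single function. The function name is hypothetical, and `scopes` is a space-separated string. The `api.read` scope is a placeholder.

```python
DEFAULT_SCOPES = "openid profile email offline_access"


def effective_scopes(scopes=None, bearer_token_type="id_token",
                     append_offline_access=True):
    """Hypothetical model of the scopes sent on the authorization request."""
    if scopes is None:
        return DEFAULT_SCOPES.split()  # The default includes offline_access.
    requested = scopes.split()  # Space-separated string.
    # The automatic append applies only to access tokens.
    if bearer_token_type == "access_token" and append_offline_access:
        requested.append("offline_access")
    return requested


print(effective_scopes("openid api.read"))
# ['openid', 'api.read']
print(effective_scopes("openid api.read", "access_token"))
# ['openid', 'api.read', 'offline_access']
```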

### Limit how long a sign-in stays valid

Set the limit at your identity provider. It must apply to refresh tokens and count from the time the user signs in. To show users a re-authentication banner before they reach that limit, set [`inferenceSessionLifetimeSec`](/docs/third-party/claude-desktop/configuration#inferencesessionlifetimesec) to the same length of time, in seconds. Claude Desktop uses this key only to time the banner and doesn't sign users out when that time runs out.
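
For example, assuming a hypothetical 12-hour limit at the identity provider, the matching value in seconds works out as follows:

```python
from datetime import timedelta

# Hypothetical limit. Use the one configured at your identity provider.
idp_limit = timedelta(hours=12)
session_lifetime_sec = int(idp_limit.total_seconds())
print(session_lifetime_sec)  # 43200
```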

## Single sign-on configuration keys

To turn on single sign-on, set `inferenceCredentialKind` to `interactive` and supply `inferenceGatewayOidc`. Setting `interactive` without `inferenceGatewayOidc` selects a different mode, in which the gateway itself acts as the authorization server.

> [!WARNING]
>
> `inferenceGatewayOidc` is one MDM key whose value is a JSON string, not separate keys like `inferenceGatewayOidc.clientId`. See [how object-typed keys are encoded](/docs/third-party/claude-desktop/configuration-format#value-types). The in-app **Export** produces the correct format automatically.

In a macOS `.mobileconfig` payload, the keys for Okta look like this:

```xml theme={null}
<key>inferenceCredentialKind</key>
<string>interactive</string>
<key>inferenceGatewayOidc</key>
<string>{"issuer":"https://YOUR_ORG.okta.com","clientId":"YOUR_CLIENT_ID","redirectPort":53180}</string>
```
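
If you build the payload with a script instead of the in-app **Export**, serialize the object to a JSON string first. This sketch writes only these two keys as a property list. It is not a complete `.mobileconfig` profile, and the variable names are illustrative.

```python
import json
import plistlib

oidc = {
    "issuer": "https://YOUR_ORG.okta.com",
    "clientId": "YOUR_CLIENT_ID",
    "redirectPort": 53180,
}
keys = {
    "inferenceCredentialKind": "interactive",
    # One key with a JSON string value, not a nested dictionary.
    "inferenceGatewayOidc": json.dumps(oidc, separators=(",", ":")),
}
xml = plistlib.dumps(keys, sort_keys=False).decode("utf-8")
print(xml)
```

Passing `oidc` without `json.dumps` would produce a nested `<dict>` element instead of the `<string>` value this key expects.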

For every field, see [`inferenceGatewayOidc`](/docs/third-party/claude-desktop/gateway#inferencegatewayoidc). [`inferenceGatewayOidcAuthFlow`](/docs/third-party/claude-desktop/gateway#inferencegatewayoidcauthflow) can run the sign-in through the [OS identity broker](/docs/third-party/claude-desktop/entra-broker).

You might also come across these values:

* **`external-idp`**: you can write the equivalent `inferenceCredentialKind: "external-idp"`, the **Identity provider sign-in (OIDC)** credential kind, with [`inferenceIdpOidc`](/docs/third-party/claude-desktop/configuration#inferenceidpoidc) and `inferenceIdpAuthFlow`. [Amazon Bedrock identity provider sign-in](/docs/third-party/claude-desktop/bedrock#sign-in-with-your-identity-provider) uses the same keys. `interactive` with `inferenceGatewayOidc` keeps working, so keep that form until every device runs Claude Desktop 2.7032.0 or later.
* **`sso`**: `inferenceGatewayAuthScheme: "sso"` is deprecated, so set `inferenceCredentialKind: "interactive"` instead. The [configuration changelog](/docs/third-party/claude-desktop/configuration-changelog#v2-26454-0) says which app versions read the deprecated value.
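
To catch these cases before you deploy, you could run a check like this sketch over your MDM keys. The function name and messages are hypothetical, it assumes the keys are loaded into a flat dictionary, and it covers only the rules in this section.

```python
def review_keys(keys):
    """Hypothetical lint for single sign-on MDM keys (flat dictionary)."""
    notes = []
    kind = keys.get("inferenceCredentialKind")
    oidc = keys.get("inferenceGatewayOidc")
    if keys.get("inferenceGatewayAuthScheme") == "sso":
        notes.append("sso is deprecated: use inferenceCredentialKind interactive")
    if kind == "interactive" and oidc is None:
        notes.append("no inferenceGatewayOidc: gateway acts as authorization server")
    if kind == "external-idp":
        notes.append("confirm every device runs 2.7032.0 or later")
    # The value must be one JSON string, not an object or dotted keys.
    dotted = any(name.startswith("inferenceGatewayOidc.") for name in keys)
    if dotted or (oidc is not None and not isinstance(oidc, str)):
        notes.append("inferenceGatewayOidc must be a single JSON string")
    return notes


notes = review_keys({
    "inferenceCredentialKind": "interactive",
    "inferenceGatewayOidc.clientId": "YOUR_CLIENT_ID",
})
print(len(notes))  # 2
```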