# Troubleshoot an LLM gateway
Source: https://claude.com/docs/third-party/claude-desktop/gateway-troubleshooting

Fix sign-in, certificate, model picker, context window, and Auto mode errors in Claude Desktop on 3P with an LLM gateway

If Claude Desktop on third-party (3P) doesn't work with your [LLM gateway](/docs/third-party/claude-desktop/gateway), start with the message that the app shows.

> [!NOTE]
>
> These cases are covered on other pages:
>
> * **Problems that aren't specific to a gateway**: see [Troubleshoot installation and setup](/docs/third-party/claude-desktop/installation-troubleshooting)
> * **Cards about billing or limits**: see [Spend limits on an LLM gateway](/docs/third-party/claude-desktop/gateway-spend-limits)

## Sign-in errors

For the setup steps, see [Set up single sign-on for an LLM gateway](/docs/third-party/claude-desktop/gateway-sso).

### `This server isn’t set up for sign-in`

The sign-in page shows this message, and `main.log` in the [logs directory](/docs/third-party/claude-desktop/data-storage#where-data-lives) has `gateway SSO: server does not advertise device_authorization_endpoint`. The app couldn't read your `inferenceGatewayOidc` value, so it fell back to treating the gateway itself as the sign-in server.

This almost always means that the value is missing or isn't valid JSON, for example because it was written as separate dotted keys instead of one `inferenceGatewayOidc` value. Re-export the configuration from the in-app configuration window, or copy the `.mobileconfig` example under [Single sign-on configuration keys](/docs/third-party/claude-desktop/gateway-sso#single-sign-on-configuration-keys).
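
To rule out a syntax error before you push the profile again, you can parse the value on its own. This is a minimal sketch, not the app's validation. It assumes that `python3` is installed, that the value is one JSON object with an `issuer` key, and that you saved it to a file. The function name `check_oidc_value` and the file name `oidc-value.json` are hypothetical.

```bash theme={null}
# Hypothetical helper: prints "ok" if standard input is one JSON object with an "issuer" key.
# Assumptions: python3 is installed, and the value is an object that contains "issuer".
check_oidc_value() {
  python3 -c '
import json, sys
try:
    value = json.load(sys.stdin)
except ValueError as err:
    sys.exit("not valid JSON: %s" % err)
if not isinstance(value, dict) or "issuer" not in value:
    sys.exit("expected one JSON object with an issuer key")
print("ok")
'
}

# Usage (hypothetical file name):
#   check_oidc_value < oidc-value.json
```

An `ok` result only shows that the value parses. It doesn't show that the other fields are correct.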

### `OIDC discovery failed (HTTP 404)` or `(HTTP 405)`

The `issuer` value isn't the issuer base URL. Most often, the metadata URI (ending in `/.well-known/openid-configuration`) was pasted instead. Discovery appends that path to `issuer`, so the path appears twice in the request. Remove the suffix so that `issuer` is `https://YOUR_ORG.okta.com`, or the equivalent for your provider.
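
To confirm the fix from a terminal, you can strip the suffix and request the metadata document yourself. This sketch follows standard OpenID Connect discovery and assumes that `curl` can reach your provider. The function names are hypothetical.

```bash theme={null}
# Hypothetical helper: removes the metadata suffix if it was pasted into the issuer value.
normalize_issuer() {
  printf '%s\n' "${1%/.well-known/openid-configuration}"
}

# Hypothetical helper: prints the HTTP status of the discovery request for an issuer.
discovery_status() {
  local issuer
  issuer=$(normalize_issuer "$1")
  curl -sS -o /dev/null -w '%{http_code}\n' "${issuer%/}/.well-known/openid-configuration"
}

normalize_issuer "https://YOUR_ORG.okta.com/.well-known/openid-configuration"
# prints https://YOUR_ORG.okta.com
```

Run `discovery_status` with your own issuer URL. A `200` status suggests that the base URL is right.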

### `no credential configured for provider "gateway"`

The full message is `no credential configured for provider "gateway": set inferenceCredentialKind or one of the credential fields`. `inferenceCredentialKind: "interactive"` isn't present in the configuration Claude Desktop is using. Add it where Claude Desktop gets its configuration:

* **A managed profile that doesn't set `bootstrapUrl`**: add the key to the profile you push to devices.
* **A [bootstrap server](/docs/third-party/claude-desktop/bootstrap)**: return the key in the response, then quit and reopen Claude Desktop. A copy of the key in the managed profile has no effect. A message that also includes `bootstrap response failed validation` comes from this case.

A [Claude apps gateway](https://code.claude.com/docs/en/claude-apps-gateway) is a bootstrap server that sets the connection keys in its own response, so you can't add this key in the gateway's configuration. Earlier gateway versions send `inferenceGatewayAuthScheme: "sso"` in place of this key. Either [upgrade the gateway](https://code.claude.com/docs/en/claude-apps-gateway-deploy#upgrades) to the current Claude Code version and then quit and reopen Claude Desktop, or update Claude Desktop to a version that [reads `inferenceGatewayAuthScheme: "sso"`](/docs/third-party/claude-desktop/configuration-changelog#v2-26454-0).
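
To see which of the two keys your bootstrap server returns, you can search a saved copy of its response. This sketch assumes that the response is JSON with each key and its value on the same line. The function name and `bootstrap-response.json` are hypothetical.

```bash theme={null}
# Hypothetical helper: reports which sign-in key a saved bootstrap response contains.
# Assumption: the file is JSON with each key and its value on the same line.
credential_key_status() {
  if grep -Eq '"inferenceCredentialKind"[[:space:]]*:[[:space:]]*"interactive"' "$1"; then
    echo "inferenceCredentialKind is set"
  elif grep -Eq '"inferenceGatewayAuthScheme"[[:space:]]*:[[:space:]]*"sso"' "$1"; then
    echo "only inferenceGatewayAuthScheme is set"
  else
    echo "neither key is set"
  fi
}

# Usage (hypothetical file name):
#   credential_key_status bootstrap-response.json
```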

### `Token exchange failed (HTTP 401)`

You see this message, or the browser shows "Connected" but the app reports that the sign-in failed. This usually means the identity provider's application is registered as a confidential (Web) client, which expects a client secret. Claude Desktop is a public PKCE client and doesn't send one.

Register a public (native) client instead: **Native Application** in Okta, or the **Mobile and desktop applications** platform in Entra ID. The application type generally can't be changed after creation, so you may need to create a new application. If your identity provider is Google Workspace, see [Prerequisites for single sign-on](/docs/third-party/claude-desktop/gateway-sso#prerequisites-for-single-sign-on).
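
One rough way to check the client type is to send a standard OAuth 2.0 token request with a PKCE verifier, no client secret, and a deliberately invalid code, and then read the error code. This is a sketch of a generic request, not the request that Claude Desktop sends. The function names are hypothetical, and you supply the token endpoint, client ID, and redirect URI. Providers check these fields in different orders, so treat the result as a hint.

```bash theme={null}
# Hypothetical helper: sends a secretless token request with an invalid code.
# Arguments: token endpoint URL, client ID, redirect URI (all supplied by you).
probe_token_endpoint() {
  curl -sS "$1" \
    --data-urlencode 'grant_type=authorization_code' \
    --data-urlencode "client_id=$2" \
    --data-urlencode "redirect_uri=$3" \
    --data-urlencode 'code=not-a-real-code' \
    --data-urlencode 'code_verifier=dBjftJeZ4CVP-mB92K27uhbUJU1p1r_wW1gFWFOEjXk' # RFC 7636 example value
}

# Hypothetical helper: maps the OAuth error code on standard input to a hint.
classify_token_error() {
  local body
  body=$(cat)
  case "$body" in
    *invalid_client*) echo "client rejected: confidential client or wrong client ID" ;;
    *invalid_grant*)  echo "code rejected: no evidence that a secret is required" ;;
    *)                echo "inconclusive" ;;
  esac
}

# Usage:
#   probe_token_endpoint "$TOKEN_URL" "$CLIENT_ID" "$REDIRECT_URI" | classify_token_error
```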

### The sign-in succeeds, and the gateway refuses requests

Check the audience, issuer, and keys that your gateway validates against [the token that it receives](/docs/third-party/claude-desktop/gateway-sso#map-users-at-the-gateway). LiteLLM also rejects a user who has no LiteLLM user record. See **Create user records in LiteLLM** under [Set up single sign-on](/docs/third-party/claude-desktop/gateway-sso#set-up-single-sign-on).
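
If the token is a JWT (an assumption, since some providers issue opaque tokens), you can decode it locally and compare its values with your gateway's settings. This sketch only decodes the token and doesn't verify its signature. The function name `jwt_part` and the `TOKEN` variable are hypothetical.

```bash theme={null}
# Hypothetical helper: decodes one base64url segment of a JWT without verifying it.
# Arguments: the token, then 1 for the header or 2 for the claims.
jwt_part() {
  local part
  part=$(printf '%s' "$1" | cut -d. -f"$2" | tr '_-' '/+') # base64url to base64 alphabet
  while [ $(( ${#part} % 4 )) -ne 0 ]; do part="${part}="; done # restore the padding
  printf '%s' "$part" | base64 --decode
}

# Usage (TOKEN is assumed to hold the token that the gateway received):
#   jwt_part "$TOKEN" 1   # header: "kid", if present, names the signing key
#   jwt_part "$TOKEN" 2   # claims: compare "aud" and "iss" with the gateway's settings
```

Decoding on your own machine avoids pasting a live token into a website.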

## Certificate errors

These errors come from the chain of TLS certificates behind your gateway's address, or from a missing client certificate.

### `SSL certificate verification failed (UNABLE_TO_VERIFY_LEAF_SIGNATURE)`

Sessions in the Claude tab fail with this message when Claude Code can't find the certificate authority (CA) that issued your gateway's certificate. Two causes can produce it: the gateway doesn't send its intermediate certificate, or the device doesn't trust your private CA. A passing connection test in the app doesn't rule out a missing intermediate certificate, because the app can fetch one itself and Claude Code can't.

To see which certificates your gateway sends, run this command in a terminal on a machine that connects to the gateway directly. Use your gateway's host name in place of `llm-gateway.example.corp`:

```bash theme={null}
openssl s_client -connect llm-gateway.example.corp:443 -servername llm-gateway.example.corp -showcerts </dev/null
```

If the output doesn't include the intermediate certificate that issued the gateway's certificate, configure the gateway, or the load balancer in front of it, to send its full certificate chain. For a private CA, see [TLS-intercepting proxies](/docs/third-party/claude-desktop/network-proxy#tls-intercepting-proxies).
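
The check amounts to finding the issuer (`i:`) of the first certificate among the subjects (`s:`) of the others. This sketch does that on the `openssl s_client` output, assuming the usual `0 s:` and `i:` lines in its certificate chain section. The function name `check_chain` is hypothetical.

```bash theme={null}
# Hypothetical helper: reads "openssl s_client -showcerts" output on standard input
# and reports whether the issuer of the first certificate was also sent.
check_chain() {
  awk '
    /^ *[0-9]+ s:/ { sub(/^ *[0-9]+ s:/, ""); subject[n++] = $0; next }
    /^ +i:/ && leaf_issuer == "" { sub(/^ +i:/, ""); leaf_issuer = $0 }
    END {
      if (n == 0) { print "no certificate chain in the output"; exit }
      for (i = 1; i < n; i++)
        if (subject[i] == leaf_issuer) { print "issuer sent"; exit }
      print "issuer not sent: " leaf_issuer
    }'
}

# Usage:
#   openssl s_client -connect llm-gateway.example.corp:443 \
#     -servername llm-gateway.example.corp -showcerts </dev/null 2>/dev/null | check_chain
```

`issuer not sent` isn't a problem if a trusted root CA issued the gateway's certificate directly, because servers don't have to send the root.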

### `Unable to connect to API (INVALID_PURPOSE)`

A certificate in your gateway's chain isn't valid for its purpose. Either a root or intermediate certificate isn't marked as a certificate authority, or a certificate's extended key usage leaves out server authentication. See [Check private root and intermediate certificates](/docs/third-party/claude-desktop/network-proxy#check-private-root-and-intermediate-certificates).
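
To look at both properties, you can summarize the text form of each certificate. This sketch assumes one PEM certificate per file and OpenSSL's usual extension labels. The function name and `intermediate.pem` are hypothetical, and the output reports the extensions without reproducing the full path validation.

```bash theme={null}
# Hypothetical helper: reads "openssl x509 -text" output on standard input and
# reports the CA flag and whether server authentication is listed.
cert_purpose() {
  local text
  text=$(cat)
  case "$text" in
    *CA:TRUE*) echo "CA: yes" ;;
    *)         echo "CA: no" ;;
  esac
  case "$text" in
    *"Extended Key Usage"*"TLS Web Server Authentication"*) echo "server authentication: listed" ;;
    *"Extended Key Usage"*) echo "server authentication: missing" ;;
    *)                      echo "server authentication: no extended key usage extension" ;;
  esac
}

# Usage (hypothetical file name, run once per certificate in the chain):
#   openssl x509 -in intermediate.pem -noout -text | cert_purpose
```

Look for `CA: no` on a root or intermediate certificate, and for `server authentication: missing` on any certificate.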

### `Unable to connect to API (EPROTO)` or `No required SSL certificate was sent`

Sessions can fail with either message when your gateway requires a client certificate and Claude Code has none, even if **Test connection** passes. [Set up a client certificate](/docs/third-party/claude-desktop/gateway#set-up-a-client-certificate) on the device.

If the Code tab works and the Claude tab fails, check whether `CLAUDE_CODE_CLIENT_CERT` and `CLAUDE_CODE_CLIENT_KEY` are set in `~/.claude/settings.json`. Sessions in the Claude tab don't read that file, so [move each `CLAUDE_CODE_CLIENT_*` variable to Claude Code managed settings](/docs/third-party/claude-desktop/gateway#set-up-a-client-certificate).
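
This sketch lists the variables that you'd need to move, and compares a request with and without the client certificate. It assumes PEM certificate and key files that `curl` can read, and it uses `/v1/models` only as a convenient path. The function names and file names are hypothetical.

```bash theme={null}
# Hypothetical helper: lists the CLAUDE_CODE_CLIENT_* names that appear in a settings file.
list_client_vars() {
  grep -o '"CLAUDE_CODE_CLIENT_[A-Z_]*"' "$1" | tr -d '"' | sort -u
}

# Hypothetical helper: prints the HTTP status without, then with, a client certificate.
# Arguments: gateway base URL, certificate file, key file (assumed to be PEM).
compare_client_cert() {
  curl -sS -o /dev/null -w 'without certificate: %{http_code}\n' "$1/v1/models"
  curl -sS -o /dev/null -w 'with certificate: %{http_code}\n' --cert "$2" --key "$3" "$1/v1/models"
}

# Usage:
#   list_client_vars ~/.claude/settings.json
#   compare_client_cert https://llm-gateway.example.corp client.pem client-key.pem
```

If the two requests get different results, the gateway most likely requires the certificate.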

## Model picker problems

For where the picker's entries come from, see [Models](/docs/third-party/claude-desktop/gateway#models).

### The model picker is empty or missing models

Check your gateway's `GET /v1/models` response and your `inferenceModels` list. When `/v1/models` is unreachable or returns an error, the picker falls back to the `inferenceModels` list. If that list is empty, so is the picker.
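
To see what discovery returns, you can call the endpoint yourself. This sketch assumes that your gateway accepts an `Authorization: Bearer` header and lists each model with an `id` field. Adjust the header if yours uses another scheme. The function names and the `GATEWAY_KEY` variable are hypothetical.

```bash theme={null}
# Hypothetical helper: requests the model list. Assumption: bearer authentication.
# -f makes curl fail on an HTTP error status instead of printing the error body.
fetch_models() {
  curl -fsS -H "Authorization: Bearer $2" "$1/v1/models"
}

# Hypothetical helper: prints the value of each "id" field on standard input, one per line.
model_ids() {
  grep -o '"id"[[:space:]]*:[[:space:]]*"[^"]*"' | sed 's/.*"\([^"]*\)"$/\1/'
}

# Usage:
#   fetch_models https://llm-gateway.example.corp "$GATEWAY_KEY" | model_ids
```

If `curl` reports an error, the picker depends on `inferenceModels`.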

### The 1M context window entry is missing from the picker

`supports1m` takes effect only when the entry's `name` matches the model ID that the picker uses. If you set it on a bare alias (for example `sonnet`) while discovery returns full model IDs, nothing matches. Set `supports1m` on an entry whose `name` is the exact ID that your gateway's `/v1/models` endpoint returns. With `prefer1m` or `modelPrefer1mContext` set, a model whose `name` matches has a single entry with no **1M context window** label, so a missing label doesn't mean a mismatch in that case.
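
To find entries that can't match, you can compare each `name` with the IDs in a saved `/v1/models` response. This sketch assumes an exact, case-sensitive comparison and an `id` field per model. The function name, `models.json`, and `example-full-model-id` are hypothetical.

```bash theme={null}
# Hypothetical helper: checks each name for an exact match among the response's "id" values.
# Arguments: a saved /v1/models response, then one or more entry names.
check_names() {
  local file="$1" ids name
  shift
  ids=$(grep -o '"id"[[:space:]]*:[[:space:]]*"[^"]*"' "$file" | sed 's/.*"\([^"]*\)"$/\1/')
  for name in "$@"; do
    # -F treats the name as plain text, and -x requires the whole line to match.
    if printf '%s\n' "$ids" | grep -Fxq -- "$name"; then
      echo "$name: match"
    else
      echo "$name: no match"
    fi
  done
}

# Usage (hypothetical file name and model ID):
#   check_names models.json sonnet example-full-model-id
```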

## Conversation errors

Have your gateway's logs at hand, because most of these checks start from a logged request or response.

### `Your context window is full`

The app shows this card when Claude Code reports `Prompt is too long · automatic compaction failed: …`. A session tried to shorten the conversation by summarizing it ([compacting](/docs/third-party/claude-desktop/gateway-context-window)), and the summary request failed.

In the Claude tab, the card also reads `Couldn’t compact this conversation to free up space. Try again, or start a new session.` On Claude Desktop versions earlier than 2.37337, a task shows `This conversation is too long to continue. Start a new session, or remove some tools to free up space.` for the same failure.

#### Find why the summary request failed

Look in the gateway's logs for the response to the session's last `POST /v1/messages` request before the failure. Match its error to a cause:

* **A timeout, `504`, or `524`**: a proxy or load balancer on the route closed the summary response before it finished. See [Streaming and timeouts](/docs/third-party/claude-desktop/gateway-requirements#streaming-and-timeouts).
* **`401`, `402`, or `403`**: the gateway credential expired, or the gateway's quota for the user is spent. For an expired credential, have the user sign in again, or issue a new key. For a spent quota, raise the quota.
* **`API returned an empty or malformed response`**: after certain streaming failures, such as a stream that stops partway, Claude Code sends the summary request again with the `stream` field set to `false`. This message means that the non-streaming request got a success status but a body that wasn't a Messages API response, for example an empty body, an HTML page, a stream of server-sent events, or JSON in another format. Find that request in the gateway's logs and check what the gateway returned for it. If the request isn't in the logs, something in front of the gateway, such as a proxy, firewall, or sign-in page, answered it.
* **`400` with your gateway's own error text**: the gateway rejected the summary request itself, for example on a request-size or token limit of its own. Raise or remove that limit for these requests.
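
For the empty or malformed response case, you can send a small non-streaming request along the same route and sort the body into the kinds listed above. This is a rough sketch, not the summary request that Claude Code sends. It assumes bearer authentication and treats `"type": "message"` as the sign of a Messages API response. The function names and variables are hypothetical.

```bash theme={null}
# Hypothetical helper: sends a small request with "stream" set to false.
# Arguments: gateway base URL, credential (assumed bearer), model ID.
send_nonstreaming() {
  curl -sS "$1/v1/messages" \
    -H "Authorization: Bearer $2" \
    -H 'anthropic-version: 2023-06-01' \
    -H 'content-type: application/json' \
    -d "{\"model\":\"$3\",\"max_tokens\":16,\"stream\":false,\"messages\":[{\"role\":\"user\",\"content\":\"ping\"}]}"
}

# Hypothetical helper: makes a rough guess at the kind of body on standard input.
classify_body() {
  local body
  body=$(cat)
  body="${body#"${body%%[![:space:]]*}"}" # trim leading whitespace
  case "$body" in
    "")             echo "empty body" ;;
    "<"*)           echo "HTML or XML page" ;;
    event:*|data:*) echo "server-sent events" ;;
    *)
      if printf '%s' "$body" | grep -Eq '"type"[[:space:]]*:[[:space:]]*"message"'; then
        echo "looks like a Messages API response"
      else
        echo "another format"
      fi
      ;;
  esac
}

# Usage:
#   send_nonstreaming https://llm-gateway.example.corp "$GATEWAY_KEY" "$MODEL_ID" | classify_body
```

A small request can succeed where a long summary request fails, so you can also run `classify_body` on the logged body of the failed request.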

#### Continue the conversation

The conversation isn't lost. After you fix the cause, the user's next message in the same session retries compaction. Each tab also does the following:

* **Code**: before the card appears, the session runs `/compact` itself, up to two times. If one run succeeds, Claude continues with no action from the user.
* **The Claude tab**: after you fix the cause, **Try again** compacts the conversation and finishes the stopped turn. While summary requests still fail, **Go back** removes the user's last message and puts its text back in the message box, so the user can go on with a smaller request.

#### Sessions that compact near 200K tokens

On a routing alias or another model ID that sessions don't recognize, [declare a larger window](/docs/third-party/claude-desktop/gateway-context-window#context-window-for-unrecognized-model-ids) if the model accepts more. Then have the user relaunch Claude Desktop and start a new session. If you already set `supports1m` or marked the model, check that your gateway [accepts the header value](/docs/third-party/claude-desktop/gateway-context-window#use-the-1m-context-window).

### `Prompt is too long` without a compaction error

If the session shows `Prompt is too long` without `automatic compaction failed`, or shows your gateway's own request-too-large error, first check the requirements for [usage fields](/docs/third-party/claude-desktop/gateway-requirements#usage-fields) and [error forwarding](/docs/third-party/claude-desktop/gateway-requirements#error-forwarding). [Prompt is too long](https://code.claude.com/docs/en/errors#prompt-is-too-long) in the Claude Code error reference covers the other causes.
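
As a first pass on usage fields, you can check that a logged response still carries numeric token counts. This sketch looks only for the Messages API's `input_tokens` and `output_tokens`, which is an assumption: the requirements page has the full list. The function name and `response.json` are hypothetical.

```bash theme={null}
# Hypothetical helper: prints each field that has no numeric value on standard input.
# Assumption: only these two fields are checked, which may be fewer than required.
missing_usage_fields() {
  local body field
  body=$(cat)
  for field in input_tokens output_tokens; do
    printf '%s' "$body" | grep -Eq "\"$field\"[[:space:]]*:[[:space:]]*[0-9]+" || echo "$field"
  done
}

# Usage (hypothetical file name, no output means that both fields are present):
#   missing_usage_fields < response.json
```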

### Every message in one conversation fails, and new conversations work

In Claude Desktop 18.19841.1 or later, the error can end with `If other sessions work and this one keeps failing, start a new session.` In Code, the user selects **View details** on the error card to see the error's text.

1. In the gateway's logs, find the provider's response to a failed request that carries earlier thinking blocks.
2. If its message says that a thinking block is `bound to a different conversation`, or that a thinking block's signature is invalid, compare it with the response that your gateway returned for that request.
3. If the status code or the error body differs, see [Gateway requirements for preserved thinking](/docs/third-party/claude-desktop/gateway-requirements#gateway-requirements-for-preserved-thinking).

Once your gateway forwards the error unchanged, the user's next message in the same conversation goes through.
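
The comparison in steps 2 and 3 can be sketched as follows, assuming that you copied both status codes and saved both error bodies from the logs. The function name, file names, and status values in the usage line are hypothetical.

```bash theme={null}
# Hypothetical helper: compares the provider's error with the one that the gateway returned.
# Arguments: provider status, provider body file, gateway status, gateway body file.
compare_error() {
  if [ "$1" != "$3" ]; then
    echo "status differs: provider $1, gateway $3"
  elif ! cmp -s "$2" "$4"; then
    echo "body differs"
  else
    echo "forwarded unchanged"
  fi
}

# Usage (hypothetical values):
#   compare_error 400 provider-error.json 500 gateway-error.json
```

`cmp` compares bytes, so it also reports differences in whitespace or key order that your logging may have introduced.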

## Auto mode errors

To see what happened to the provider's Auto mode review, [test Auto mode checks on one device](/docs/third-party/claude-desktop/gateway-auto-mode#test-auto-mode-checks-on-one-device).

### `Auto mode’s safety check was unavailable` or `Auto mode is unavailable`

These messages follow actions that show as `Blocked`. The session can't read the verdicts of the provider's [Auto mode review](/docs/third-party/claude-desktop/gateway-auto-mode). Follow the `server_unrecognized_result` row under [Auto mode check results in the diagnostic report](/docs/third-party/claude-desktop/gateway-auto-mode#auto-mode-check-results-in-the-diagnostic-report).

If Code shows `Connection problem` cards instead, or a task shows `API Error: Connection lost mid-response` first, the responses end before the verdicts arrive. See [Streaming and timeouts](/docs/third-party/claude-desktop/gateway-requirements#streaming-and-timeouts).
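
To check for a cut-off response, you can look for the `message_stop` event that closes a Messages API stream. This sketch assumes that you saved a streamed response as the client received it. It detects truncation only and doesn't check the verdicts. The function name and `stream.txt` are hypothetical.

```bash theme={null}
# Hypothetical helper: reports whether a saved event stream includes its closing event.
stream_status() {
  if grep -Eq '^event:[[:space:]]*message_stop' "$1"; then
    echo "stream reached message_stop"
  else
    echo "stream ended early"
  fi
}

# Usage (hypothetical file name):
#   stream_status stream.txt
```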

### Every Auto mode turn fails

If new Code sessions in **Manual** mode work, your gateway, or the provider behind it, rejects the requests that ask for the provider's [Auto mode review](/docs/third-party/claude-desktop/gateway-auto-mode). The built-in safety check [doesn't take over after such errors](/docs/third-party/claude-desktop/gateway-auto-mode#what-users-see-when-no-auto-mode-verdict-arrives).

When a turn fails, users see messages such as these, which don't name Auto mode or **Server-side Auto mode checks**:

* **`401` with a static API key**: Code shows `Credentials rejected` right away.
* **`401` where users sign in through an identity provider**: the session can first retry for a few minutes, and Code then shows `Authentication failed`.
* **`404`**: Code shows `Model isn’t available`, and a task shows `This model isn’t available`.
* **`500` with a `request-id` header**: the session retries for about three minutes. Code then shows `Server error`, and a task shows `Claude is temporarily unavailable. Try again in a moment.`

Until the gateway meets [the requirements](/docs/third-party/claude-desktop/gateway-auto-mode#gateway-requirements-for-auto-mode-checks), use one of these options to stop the failures:

* Set `inferenceGatewayAutoModeServerChecks` to `false`, as described in [Turn off server-side Auto mode checks](/docs/third-party/claude-desktop/gateway-auto-mode#turn-off-server-side-auto-mode-checks). This works only until the built-in safety check ends.
* Have users start new sessions in **Manual** mode. This doesn't stop the failures in every case:
  * **The Claude tab**: in Claude Desktop 19.28495.1 or later, this may not help, because **Manual** mode [asks for the review too](/docs/third-party/claude-desktop/gateway-auto-mode#review-of-shell-commands-in-manual-mode).
  * **After the built-in safety check ends**: new sessions in **Manual** mode also ask for the review when Claude can act in a browser or the preview pane.
  * **A Code session where turns already failed**: switching to **Manual** mode may not stop the failures, because the session keeps sending [the review's `anthropic-beta` value](/docs/third-party/claude-desktop/gateway-auto-mode#gateway-requirements-for-auto-mode-checks).
  * **Plan mode**: this mode doesn't stop the failures. While Auto mode is available, Code sessions in **Plan** mode ask for the review too, and Claude can enter **Plan** mode on its own.
* Turn off both **Allow Auto mode** ([`autoModeEnabled`](/docs/third-party/claude-desktop/configuration#automodeenabled)) and [**Server-side Auto mode checks**](/docs/third-party/claude-desktop/gateway-auto-mode#turn-off-server-side-auto-mode-checks). Turning off **Allow Auto mode** removes Auto mode from both tabs. Then have users quit and reopen Claude Desktop. These steps stop the failures even after the built-in safety check ends.
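
The last option needs both settings off, so it can help to check the configuration before users relaunch. This sketch assumes that you have the configuration as JSON and that `inferenceGatewayAutoModeServerChecks` is the key behind **Server-side Auto mode checks**. The function name and `config.json` are hypothetical.

```bash theme={null}
# Hypothetical helper: prints each key that isn't explicitly set to false in a JSON file.
# Assumption: each key and its value are on the same line, as false or "false".
keys_still_on() {
  local key
  for key in autoModeEnabled inferenceGatewayAutoModeServerChecks; do
    grep -Eq "\"$key\"[[:space:]]*:[[:space:]]*\"?false" "$1" || echo "$key"
  done
}

# Usage (hypothetical file name, no output means that both keys are false):
#   keys_still_on config.json
```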

### `Auto mode needs a newer version of Claude Code`

The [built-in safety check has ended](/docs/third-party/claude-desktop/gateway-auto-mode#keep-auto-mode-working-after-the-built-in-safety-check-ends), but an earlier version of Claude Desktop still tries to use it. Update Claude Desktop to 19.9903.1 or later. Until you update, have users work in **Manual** mode and avoid asking Claude to use a browser or the preview pane.
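
If you check installed versions with a script, compare each part as a number, because a plain text comparison puts `19.28495.1` before `19.9903.1`. This sketch assumes three dot-separated numeric parts that compare from left to right. The function name is hypothetical.

```bash theme={null}
# Hypothetical helper: succeeds if the installed version is the minimum version or later.
# Assumption: versions have up to three numeric parts, compared left to right.
version_at_least() {
  local lowest
  lowest=$(printf '%s\n%s\n' "$1" "$2" | sort -t. -k1,1n -k2,2n -k3,3n | head -n 1)
  [ "$lowest" = "$2" ]
}

if version_at_least 19.28495.1 19.9903.1; then echo "new enough"; else echo "update needed"; fi
# prints new enough
```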

### `Auto isn’t available for this task. Switched to Manual.` or `Couldn’t switch to Auto.`

Claude Code can't run Auto mode for the task, for example because the task's model [doesn't support it](https://code.claude.com/docs/en/permission-modes#eliminate-prompts-with-auto-mode). Have the user pick a model that does, and then pick **Auto**. A scheduled task keeps its stored mode, so each run on a model that doesn't support Auto mode switches to **Manual** again. Some installs still show `Automatically approve` and `Manually approve` as the mode names in these messages.