# Deploy Claude Desktop on 3P with Claude Models on Google Cloud (Anthropic managed)
Source: https://claude.com/docs/third-party/claude-desktop/google-cloud-anthropic-managed

Connect Claude Desktop on 3P to Claude Models on Google Cloud (Anthropic managed) with in-app Google sign-in, gcloud, a credentials file, or a helper script

Claude Models on Google Cloud (Anthropic managed) is the Claude API, operated by Anthropic and billed through Google Cloud. If your organization subscribes to the service, you can connect Claude Desktop on 3P to one of your Claude workspaces.

> [!NOTE]
>
> These cases are covered on other pages:
>
> * **You use Google Cloud's Agent Platform (formerly Vertex AI), which Google manages**: see [Deploy with Google Cloud's Agent Platform](/docs/third-party/claude-desktop/vertex)
> * **You buy the Claude API from Anthropic directly**: see [Deploy with the Claude API](/docs/third-party/claude-desktop/claude-api)

## Conversation data handling

Your users' conversations are sent to Anthropic and governed by Anthropic's [Commercial Terms of Service](https://www.anthropic.com/legal/commercial-terms).

Anthropic's [Business Associate Agreement (BAA)](/docs/third-party/claude-desktop/overview#hipaa) doesn't cover Claude Desktop when it connects through Claude Platform on AWS or Claude Models on Google Cloud (Anthropic managed), even with HIPAA readiness enabled. Keep protected health information (PHI) out of sessions that use these providers.

Every workspace uses `global` as its [default inference geography](https://platform.claude.com/docs/en/manage-claude/data-residency#workspace-level-restrictions), and the setting is read-only. To select a region for inference, use [Google Cloud's Agent Platform](/docs/third-party/claude-desktop/vertex).

## Before you begin

You need:

* **Claude Desktop 19.9903.0 or later** on each device. For [in-app Google sign-in](#set-up-in-app-google-sign-in), each device needs 19.28495.1 or later.
* **A Google Cloud project that's set up for the service.** See [Set up your account](https://platform.claude.com/docs/en/build-with-claude/claude-models-on-google-cloud/anthropic-managed#set-up-your-account).
* **Your Claude workspace ID.** [Open the Claude Console from Google Cloud](https://platform.claude.com/docs/en/build-with-claude/claude-models-on-google-cloud/anthropic-managed#using-the-claude-console) and go to **Settings > Workspaces**. Opening the Claude Console requires a role such as `roles/claude.admin`. If you don't have such a role, ask someone who does for the ID.
* **The `roles/claude.user` role** on the project, for each person or service account that connects. The role applies to every workspace in the project. See [IAM roles](https://platform.claude.com/docs/en/build-with-claude/claude-models-on-google-cloud/anthropic-managed#iam-roles).
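
As a minimal sketch, you can grant `roles/claude.user` from the gcloud CLI. It assumes that you're signed in to gcloud as someone who can change the project's IAM policy. The function name `grant_claude_user` is hypothetical.

```bash
#!/bin/bash
# grant_claude_user is a hypothetical helper name.
# Usage: grant_claude_user PROJECT_ID MEMBER
grant_claude_user() {
  local project="$1" member="$2"

  # IAM members need a type prefix, so reject a bare email address.
  case "$member" in
    user:*|serviceAccount:*) ;;
    *) echo "MEMBER must start with user: or serviceAccount:" >&2; return 1 ;;
  esac

  # Add an unconditional project-level binding for the role.
  gcloud projects add-iam-policy-binding "$project" \
    --member="$member" \
    --role="roles/claude.user" \
    --condition=None
}
```

For example, with placeholder values: `grant_claude_user my-project user:alice@example.com`.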

You can configure this provider in the app, with MDM, with a bootstrap server, or in the [Enterprise Admin Console](#configure-the-provider-in-the-enterprise-admin-console).

## Choose how Claude Desktop authenticates

Claude Desktop gets Google credentials through one of these methods:

| Method | When to use it | Models |
| - | - | - |
| [In-app Google sign-in](#set-up-in-app-google-sign-in) | Your users have their own Google accounts, and you don't want to install tools or distribute a credentials file | You list them |
| [gcloud sign-in](#sign-in-with-the-gcloud-cli) | Your users have the gcloud CLI and their own Google accounts | You list them |
| [Credentials file](#distribute-a-credentials-file) | You distribute a Google credentials file to devices | You list them |
| [Helper script](#install-a-helper-script) | Your own tooling gets Google access tokens | Claude Desktop finds them |

### Set up in-app Google sign-in

With in-app Google sign-in, users click **Sign in with Google Cloud** in Claude Desktop and sign in through their browser. The sign-in uses an OAuth client that you create in your Google Cloud project. Claude Desktop [stores each user's Google token on their device](/docs/third-party/claude-desktop/data-storage#credentials).

1. Update every device to Claude Desktop 19.28495.1 or later before you deploy this method.
2. In the Google Cloud project that's set up for the service, [configure the OAuth consent screen](https://developers.google.com/workspace/guides/configure-oauth-consent). Under **Audience**, select a user type:
   * **Internal**: select this type if the project belongs to the same Google organization as your users.
   * **External**: select this type otherwise, and add each user under **Test users**. A test user's sign-in expires after seven days. For the other limits, and for publishing the app, see Google's [Manage App Audience](https://support.google.com/cloud/answer/15549945).
3. In the Google Cloud console, go to **APIs & Services > Credentials**, click **Create credentials > OAuth client ID**, and select **Desktop app** as the application type. Create a new client even if you have one for Google Cloud's Agent Platform, so that Claude Desktop doesn't reuse an earlier sign-in that has broader access.
4. Copy the client ID and the client secret. You enter both when you [configure the app](#configure-the-app).
5. Tell your users that Google can show a checkbox labeled **See, create, edit, and delete your Anthropic-managed Claude Platform resources**. Users must select that checkbox to finish signing in.

If your organization restricts which apps can access Google data, ask your Google administrator to allow the OAuth client under **Security > Access and data control > API controls** in the Google Admin console. Have the administrator choose **Specific Google data** with the scopes that Claude Desktop requests by default: `openid`, `email`, `profile`, and `https://www.googleapis.com/auth/claude.api`.

### Sign in with the gcloud CLI

Install the [gcloud CLI](https://cloud.google.com/sdk/docs/install) on each device. Have each user run this command in their terminal and sign in when the browser opens:

```bash
gcloud auth application-default login
```

The command saves the user's Application Default Credentials on the device. Claude Desktop uses those credentials when you [configure the app](#configure-the-app) with no credentials file path. When the sign-in expires, the user runs the command again.
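
To find out whether a user needs to sign in again, one approach is to request a token and open the sign-in only when that request fails. This is a sketch, and the function name `ensure_adc` is hypothetical.

```bash
#!/bin/bash
# ensure_adc is a hypothetical helper name.
ensure_adc() {
  # Request a token from the saved credentials, and discard it so that
  # it never appears in the terminal.
  if gcloud auth application-default print-access-token >/dev/null 2>&1; then
    echo "credentials are current"
  else
    # The request failed, for example because the sign-in is missing or
    # expired, so start the browser sign-in.
    gcloud auth application-default login
  fi
}
```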

### Distribute a credentials file

Put a Google credentials JSON file, such as a service account key, at the same absolute path on each device. You enter that path when you [configure the app](#configure-the-app). For the accepted file formats, see [Credentials file](/docs/third-party/claude-desktop/vertex#credentials-file) on the Agent Platform page.

> [!WARNING]
>
> A service account key is a long-lived secret. Anyone who can read the file can act as that service account.
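
One way to limit who can read the key on macOS or Linux is to copy it with owner-only permissions. This sketch assumes that it runs as the same user who runs Claude Desktop, so that the app can still read the file. The function name `install_credentials` is hypothetical.

```bash
#!/bin/bash
# install_credentials is a hypothetical helper name.
# Assumption: this runs as the user who runs Claude Desktop.
# Usage: install_credentials SOURCE_FILE ABSOLUTE_DESTINATION
install_credentials() {
  local src="$1" dest="$2"

  # The app configuration needs an absolute path.
  case "$dest" in
    /*) ;;
    *) echo "destination must be an absolute path" >&2; return 1 ;;
  esac

  mkdir -p "$(dirname "$dest")" || return 1

  # Mode 600 lets only the file's owner (and root) read or write it.
  install -m 600 "$src" "$dest"
}
```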

### Install a helper script

Install an executable on each device that prints a Google access token. For example, on macOS or Linux, this script prints a token for a user who has [signed in with the gcloud CLI](#sign-in-with-the-gcloud-cli). That token carries all of the user's Google Cloud permissions, so don't use this script if your users run [Code sessions over SSH](#code-sessions-over-ssh).

```bash
#!/bin/bash
# Print an access token from the user's Application Default Credentials.
exec gcloud auth application-default print-access-token
```

For the output format, caching, and Windows paths, see [Write a credential helper](/docs/third-party/claude-desktop/credential-helper).
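
Before you deploy a helper, it can be useful to confirm the basics on a test device. This sketch checks only that the path is absolute, the file is executable, and the script prints something. It doesn't check that Google accepts the token. The function name `check_helper` is hypothetical.

```bash
#!/bin/bash
# check_helper is a hypothetical helper name.
# Usage: check_helper ABSOLUTE_PATH_TO_SCRIPT
check_helper() {
  local helper="$1" token

  case "$helper" in
    /*) ;;
    *) echo "path is not absolute" >&2; return 1 ;;
  esac
  [ -x "$helper" ] || { echo "file is not executable" >&2; return 1; }

  # Capture the output in a variable so that the token isn't displayed.
  token="$("$helper")" || { echo "helper exited with an error" >&2; return 1; }
  [ -n "$token" ] || { echo "helper printed nothing" >&2; return 1; }

  # Report only the length of the output.
  echo "helper printed ${#token} characters"
}
```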

## Configure the app

First, [set up your authentication method](#choose-how-claude-desktop-authenticates) for the device that you're configuring.

**1. Enter the connection**

Open the [in-app configuration window](/docs/third-party/claude-desktop/in-app-configuration#open-the-configuration-window) (**Developer > Configure Third-Party Inference…**). In the **Connection** section, set **Inference provider** to **Claude Models on Google Cloud (Anthropic managed)**. Fill in the **Google Cloud project ID** and **Claude workspace ID** fields.

**2. Select the credential**

Set **Credential kind** for your method:

* **In-app Google sign-in**: select **Interactive sign-in**, fill in **Google OAuth client ID** and **Google OAuth client secret**, and leave **Google OAuth scopes** empty
* **gcloud sign-in**: select **Cloud vendor profile** and leave **GCP credentials file path** empty
* **Credentials file**: select **Cloud vendor profile** and enter the file's absolute path in **GCP credentials file path**
* **Helper script**: select **Helper script** and enter the script's absolute path

With **Interactive sign-in** or **Cloud vendor profile**, also add at least one full model ID under **Models**. Model IDs are the same as on the Claude API, such as `claude-sonnet-5-5`.

**3. Test and apply**

Check the connection for your method:

* **In-app Google sign-in**: click **Apply Changes** and **Save & Restart**. After the app restarts, click **Sign in with Google Cloud**, complete the sign-in, and send a message. A reply from Claude confirms the connection. The **Test connection** button can't check this method.
* **Other methods**: click **Test connection**. When the test passes, click **Apply Changes** and **Save & Restart**.

If you get an error, see [Troubleshoot a failed connection](#troubleshoot-a-failed-connection).

To set up other devices, [open the configuration window](/docs/third-party/claude-desktop/in-app-configuration#open-the-configuration-window) again, click **Export**, and deploy the file as described in [Deploy with MDM](/docs/third-party/claude-desktop/mdm).

### Configuration keys

If you write the configuration yourself instead of exporting it from the app, set these keys:

| Configuration key | Needed for | Value |
| - | - | - |
| `inferenceProvider` | All methods | `anthropicGoogleCloud` |
| `inferenceAnthropicGoogleCloudProjectId` | All methods | The project's ID or number. If the ID contains a colon, use the number. |
| `inferenceAnthropicGoogleCloudWorkspaceId` | All methods | The ID that starts with `wrkspc_` |
| `inferenceCredentialKind` | All methods | `interactive` for in-app Google sign-in, `vendor-profile` for gcloud sign-in or a credentials file, or `helper-script` |
| `inferenceModels` | In-app Google sign-in, gcloud sign-in, credentials file | A [model list](/docs/third-party/claude-desktop/configuration#inferencemodels) with at least one full model ID |
| `inferenceVertexOAuthClientId` | In-app Google sign-in | Your OAuth client's ID |
| `inferenceVertexOAuthClientSecret` | In-app Google sign-in | Your OAuth client's secret |
| `inferenceVertexCredentialsFile` | Credentials file | The file's absolute path |
| `inferenceCredentialHelper` | Helper script | The script's absolute path |

Google Cloud's Agent Platform shares the key names in this table that start with `inferenceVertex`. If you move from Agent Platform, write a new configuration that uses Claude API model IDs. Claude Desktop sends this provider's requests to the `global` location at `claude.googleapis.com`, even if `inferenceVertexRegion` or `inferenceVertexBaseUrl` is set.
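
The following sketch shows how the keys fit together for the credentials file method. The key names and values come from the table. In a macOS configuration profile or the Windows registry, write the `inferenceModels` array as a JSON string. The function name `print_config` is hypothetical.

```bash
#!/bin/bash
# print_config is a hypothetical helper name.
# Pass arguments that contain no quotes or backslashes (nothing is escaped).
# Usage: print_config PROJECT WORKSPACE_ID CREDENTIALS_PATH
print_config() {
  local project="$1" workspace="$2" creds="$3"
  cat <<EOF
{
  "inferenceProvider": "anthropicGoogleCloud",
  "inferenceAnthropicGoogleCloudProjectId": "$project",
  "inferenceAnthropicGoogleCloudWorkspaceId": "$workspace",
  "inferenceCredentialKind": "vendor-profile",
  "inferenceVertexCredentialsFile": "$creds",
  "inferenceModels": ["claude-sonnet-5-5"]
}
EOF
}
```

For gcloud sign-in, leave out `inferenceVertexCredentialsFile` and keep the other keys.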

If you use a bootstrap server, the project ID, the workspace ID, the OAuth client ID, the credentials file path, and the helper script path are [keys that require user consent](/docs/third-party/claude-desktop/bootstrap#keys-that-require-user-consent).
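
`inferenceAnthropicGoogleCloudProjectId` takes the project number when the project ID contains a colon. A small sketch that applies this rule, assuming that your gcloud account can view the project, is below. The function name `resolve_project` is hypothetical.

```bash
#!/bin/bash
# resolve_project is a hypothetical helper name.
# Prints the value to use for inferenceAnthropicGoogleCloudProjectId.
resolve_project() {
  local project="$1"
  case "$project" in
    # The ID contains a colon, so look up the project number.
    *:*) gcloud projects describe "$project" --format="value(projectNumber)" ;;
    # Any other ID can be used as is.
    *) echo "$project" ;;
  esac
}
```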

## Configure the provider in the Enterprise Admin Console

If you use the [Enterprise Admin Console](/docs/third-party/claude-desktop/admin-console), enter the connection in the console instead of exporting a file from the app.

> [!WARNING]
>
> Before you save Claude Models on Google Cloud (Anthropic managed) as the provider, check whether your organization manages these products from the console:
>
> * **Claude Code outside Claude Desktop**: Claude Code doesn't use this connection. It uses the provider and credentials that the computer sets, and doesn't start if the computer sets no provider.
> * **Claude for Microsoft 365**: the add-in can't use this connection.

1. Update every device to Claude Desktop 19.9903.0 or later. For in-app Google sign-in, update every device to 19.28495.1 or later.
2. [Allow network access](#allow-network-access-to-google-cloud) from your devices.
3. [Set up your authentication method](#choose-how-claude-desktop-authenticates), and [test the connection in the app](#configure-the-app) on a device that the console doesn't manage.
4. On claude.ai, switch to your deployment's organization. Go to **Organization settings > Desktop 3P > Connection** and set **Inference provider** to **Claude Models on Google Cloud (Anthropic managed)**.
5. Fill in **Google Cloud project ID** and **Claude workspace ID**.
6. Set **Credential kind** and its fields as you did in your test. For gcloud sign-in, make sure that **GCP credentials file path** is empty. For a credentials file, the path must exist on every device. For a helper script on both macOS and Windows devices, put the Windows path in **Helper script (Windows)**.
7. Unless you use a helper script, add at least one full model ID under **Models**, such as `claude-sonnet-5-5`. Changing the provider clears the **Models** settings. Whichever method you use, re-enter the settings that you still want, and update any permission policy that selects models.
8. Click **Save changes**, then [onboard your users](/docs/third-party/claude-desktop/admin-console#set-up-the-admin-console).
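
If you check device versions with a script, compare each part as a number: 19.28495.1 is later than 19.9903.0, although a text comparison puts it first. This sketch assumes that versions have three numeric parts and that your device inventory already reports the installed version. The function names and the method label `in-app` are hypothetical.

```bash
#!/bin/bash
# version_at_least and ready_for are hypothetical helper names.
# Assumption: versions look like MAJOR.MINOR.PATCH with numeric parts.

# Succeeds if INSTALLED is the same as or later than MINIMUM.
version_at_least() {
  local installed="$1" minimum="$2" lowest
  # Sort numerically on each dot-separated part and take the lower version.
  lowest="$(printf '%s\n%s\n' "$installed" "$minimum" |
    sort -t. -k1,1n -k2,2n -k3,3n | head -n 1)"
  [ "$lowest" = "$minimum" ]
}

# Succeeds if INSTALLED meets the minimum for the authentication method.
ready_for() {
  local installed="$1" method="$2"
  if [ "$method" = "in-app" ]; then
    version_at_least "$installed" "19.28495.1"
  else
    version_at_least "$installed" "19.9903.0"
  fi
}
```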

## Allow network access to Google Cloud

In your firewall, allow the hosts on the **Google Cloud (Anthropic managed)** tab under [Inference provider hosts](/docs/third-party/claude-desktop/firewall#inference-provider-hosts).
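
As a rough check from a device, you can try an HTTPS request to each host on that tab. This sketch treats any HTTP response as reachable, so a block page from an intercepting proxy can also pass. The function name `check_hosts` is hypothetical.

```bash
#!/bin/bash
# check_hosts is a hypothetical helper name.
# Usage: check_hosts HOST [HOST...]
check_hosts() {
  local host failed=0
  for host in "$@"; do
    # Without --fail, curl succeeds on any HTTP status code and fails on
    # DNS, connection, TLS, or timeout errors.
    if curl --silent --output /dev/null --max-time 10 "https://$host/"; then
      echo "reachable: $host"
    else
      echo "unreachable: $host"
      failed=1
    fi
  done
  return "$failed"
}
```

For example, run `check_hosts claude.googleapis.com`, followed by the other hosts on the tab.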

## Review of shell commands in Manual mode

In Claude Desktop 19.39161.1 or later, a **Manual** mode session in the Claude tab asks your inference provider to review Claude's shell commands and the sub-agents that Claude starts, even when [`autoModeEnabled`](/docs/third-party/claude-desktop/configuration#automodeenabled) is `false`. The review also covers scheduled task runs and chats where [advanced file analysis](/docs/third-party/claude-desktop/chat#advanced-file-analysis) is on. No Claude Desktop setting turns this review off.

* **What the provider receives**: each request in such a session includes a description of the session, with details such as folder paths and a user name.
* **If the review flags a command**: the command doesn't run, and Claude doesn't ask the user.
* **If a command gets no verdict**: your [`builtinToolPolicy`](/docs/third-party/claude-desktop/configuration#builtintoolpolicy) decides. By default, the command runs, but Claude can refuse it if the request's content prevented the review, for example because the request was too long. With `Bash` set to `"ask"`, Claude asks the user first.
* **If you send requests through your own proxy**: have the proxy pass each request through unchanged. If the proxy refuses requests that ask for the review, turns in the Claude tab can fail.
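
The outcomes for flagged and unreviewed commands can be summarized as a small decision function. This sketch only models the behavior that this section describes and isn't how Claude Desktop implements it. The function name `review_outcome` and the labels `flagged`, `none`, and `default` are hypothetical.

```bash
#!/bin/bash
# review_outcome and its labels are hypothetical, for illustration only.
# Usage: review_outcome VERDICT BASH_POLICY
review_outcome() {
  case "$1:$2" in
    # A flagged command doesn't run, and the user isn't asked.
    flagged:*)    echo "blocked" ;;
    # No verdict, with Bash set to "ask": the user is asked first.
    none:ask)     echo "ask the user" ;;
    # No verdict, default policy: the command runs, but Claude can refuse it
    # if the request's content prevented the review.
    none:default) echo "run, unless Claude refuses" ;;
    # Other combinations are outside this sketch.
    *) echo "not modeled" >&2; return 1 ;;
  esac
}
```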

Your inference provider is Claude Models on Google Cloud (Anthropic managed), which Anthropic operates. Your users' conversations are [sent to Anthropic](#conversation-data-handling).

## Code sessions in WSL

In Claude Desktop 20.10192.0 or later, Code sessions in Windows Subsystem for Linux (WSL) work with in-app Google sign-in if you leave **Google OAuth scopes** empty. Claude Code in the WSL distribution then gets the user's short-lived access token. Earlier versions can refuse to start these sessions. With gcloud sign-in or a credentials file, Claude Desktop refuses to start WSL sessions, so use a helper script instead.

## Code sessions over SSH

In Claude Desktop 20.12914.0 or later, [SSH remote sessions](/docs/third-party/claude-desktop/ssh-remote-sessions) work as follows:

* **In-app Google sign-in, with Google OAuth scopes left empty or no wider than the default**: Claude Desktop passes the user's access token to the host and renews it. The token lasts an hour and gives access only to Claude on Google Cloud and to the user's name and email address.
* **gcloud sign-in, a credentials file, or in-app Google sign-in with wider scopes**: on a macOS or Linux host, users [sign in to Google on the host](/docs/third-party/claude-desktop/ssh-remote-sessions#sign-in-on-the-host-with-aws-or-google). A credentials file must be under the user's home directory, in the same location on the device and on the host. For a Windows host, use a helper script on the user's device.
* **With [a launcher](/docs/third-party/claude-desktop/code-launcher) on the host**: Claude Desktop passes no credential. Put a credentials file on the host and have the launcher set `GOOGLE_APPLICATION_CREDENTIALS` to that file's path.

In earlier versions, SSH sessions work only with a launcher on the host or with a helper script on the user's device.
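
For the launcher case, this sketch writes a script that sets `GOOGLE_APPLICATION_CREDENTIALS` and then runs a command. It assumes that the launcher receives the command to run as its arguments, so confirm the calling convention on the launcher page before you use it. The function name `write_launcher` is hypothetical.

```bash
#!/bin/bash
# write_launcher is a hypothetical helper name.
# Assumption: the launcher gets the command to run as its arguments.
# Usage: write_launcher LAUNCHER_PATH CREDENTIALS_PATH
write_launcher() {
  local dest="$1" creds="$2"

  # $creds expands now. The escaped \$@ stays in the file and expands
  # when the launcher runs.
  cat > "$dest" <<EOF
#!/bin/bash
export GOOGLE_APPLICATION_CREDENTIALS="$creds"
exec "\$@"
EOF

  # Only the owner (and root) can read, change, or run the launcher.
  chmod 700 "$dest"
}
```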

For a credentials file on the host and for the helper script's token, use an identity whose only role is `roles/claude.user`, such as a dedicated service account. Claude Desktop uses the helper script's identity for sessions on the device too.
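
One way to get such a token without a key file is service account impersonation, which is a choice made for this sketch and not a requirement. It assumes a project ID without a colon, that the IAM Service Account Credentials API is enabled, and that the user has run `gcloud auth login`. The function names are hypothetical.

```bash
#!/bin/bash
# create_claude_identity and print_claude_token are hypothetical names.
# Assumption: impersonation is acceptable in your organization.

# Run once as an administrator.
# Usage: create_claude_identity PROJECT_ID ACCOUNT_NAME USER_EMAIL
create_claude_identity() {
  local project="$1" name="$2" user="$3"
  local sa="${name}@${project}.iam.gserviceaccount.com"

  gcloud iam service-accounts create "$name" --project="$project" || return 1

  # The only project role that this function gives the service account.
  gcloud projects add-iam-policy-binding "$project" \
    --member="serviceAccount:$sa" \
    --role="roles/claude.user" \
    --condition=None || return 1

  # Let the user create short-lived tokens for this service account.
  gcloud iam service-accounts add-iam-policy-binding "$sa" \
    --project="$project" \
    --member="user:$user" \
    --role="roles/iam.serviceAccountTokenCreator"
}

# Call from the helper script on the user's device.
# Usage: print_claude_token SERVICE_ACCOUNT_EMAIL
print_claude_token() {
  gcloud auth print-access-token --impersonate-service-account="$1"
}
```

The token then carries the service account's permissions instead of the user's. New service accounts and role bindings can take a short time to propagate, so retry a step that fails right after setup.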

> [!WARNING]
>
> Unless a launcher starts the session, Claude Desktop passes the SSH host either the helper script's token or the token from in-app Google sign-in with the default scopes. The SSH user or a root user can get that token, and can read a credentials file or gcloud sign-in on the host. Commands, hooks, and local MCP servers on the host may be able to use the file too. A service account key is a long-lived secret, so put the file only on hosts that you trust, and make it readable only by the SSH user.
>
> A file or token from a user's gcloud sign-in carries that user's other Google Cloud permissions too. An identity with only `roles/claude.user` can still read and change resources in every workspace in the project. List only hosts that you trust in `sshHostAllowlist`, as described under [Inference credentials on the remote host](/docs/third-party/claude-desktop/ssh-remote-sessions#inference-credentials-on-the-remote-host).

## Troubleshoot a failed connection

If a message fails, click **View details** on the error to see Google's response. In the first column of this table, find that response, the error from **Test connection**, or the error from signing in:

| What you see | What to check |
| - | - |
| An "Access blocked" page from Google | The OAuth client ID is right, the client's user type includes this user, and your Google administrator has [allowed the OAuth client](#set-up-in-app-google-sign-in) |
| `Token exchange failed` | The OAuth client secret belongs to the OAuth client ID |
| `Claude didn’t get the access it needs` | The user selected the checkbox on Google's permission page |
| HTTP 400, such as `Invalid workspace ID` | The workspace ID matches the one in the Claude Console, and the project ID and model ID are right |
| HTTP 401 or an expired session, with in-app Google sign-in | The user has signed in again. If the error continues, ask your Google administrator whether a Context-Aware Access rule blocks the OAuth client. |
| HTTP 401, or missing or expired credentials, with another method | The user has a current [gcloud sign-in](#sign-in-with-the-gcloud-cli), the helper script prints a current token, or the credential that the credentials file holds or points to is still valid |
| HTTP 403 | The project ID is right, `claude.googleapis.com` is enabled on the project, and the account has `roles/claude.user` there |
| HTTP 404 | The project ID, workspace ID, and model ID are right, and your organization has access to the model |
| An error that names the credentials file | The file exists at that path on the device |
| `invalid_client` | With in-app Google sign-in, the OAuth client ID is right. With a credentials file, the file holds valid Google credentials. |
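
For HTTP 403, you can check the API and the role from the gcloud CLI. This sketch assumes that your account can list the project's services and read its IAM policy. It finds only direct project-level bindings, so it misses a role granted through a group or inherited from a folder or organization. The function name `check_403` is hypothetical.

```bash
#!/bin/bash
# check_403 is a hypothetical helper name.
# Usage: check_403 PROJECT_ID MEMBER (for example, user:alice@example.com)
check_403() {
  local project="$1" member="$2" failed=0

  # Look for the service in the project's enabled APIs.
  if gcloud services list --enabled --project="$project" \
      --format="value(config.name)" | grep -qxF "claude.googleapis.com"; then
    echo "API: enabled"
  else
    echo "API: not enabled"
    failed=1
  fi

  # List the members bound directly to the role, and look for this one.
  if gcloud projects get-iam-policy "$project" \
      --flatten="bindings[].members" \
      --filter="bindings.role=roles/claude.user" \
      --format="value(bindings.members)" | grep -qxF "$member"; then
    echo "role: granted"
  else
    echo "role: no direct binding"
    failed=1
  fi

  return "$failed"
}
```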