# Deploy and restrict hooks
Source: https://claude.com/docs/third-party/claude-desktop/hooks

Run a hook for every user of Claude Desktop on 3P, turn off the hooks that users add, and make hooks work on Windows devices without Git.

[Hooks](https://code.claude.com/docs/en/hooks) run at set points in a session, for example to log each prompt or block a tool call. As an administrator, you can [run a hook for every user](#run-a-hook-for-every-user) and [turn off users' own hooks](#turn-off-user-hooks).

## Run a hook for every user

Deliver the hook in Claude Code managed settings or in a plugin. Either way, it runs in tasks, chats, and local Code sessions. Use managed settings for a hook that users must not be able to turn off or change.

> [tab] Claude Code managed settings
>
> 1. Write the hooks under the [`hooks`](https://code.claude.com/docs/en/settings-reference#hooks) key of the Claude Code [managed settings](/docs/third-party/claude-desktop/code#interaction-with-claude-code%E2%80%99s-own-managed-settings).
> 2. Put the hooks' scripts on the device, where users can't change them.
> 3. Deploy the hooks to each device by following [Add a key to Claude Code managed settings](/docs/third-party/claude-desktop/code-managed-settings). Use that procedure because new managed settings can replace Claude Desktop's policy, including the sandbox.
> 4. If Code sessions get server-managed settings or a Claude apps gateway's `code` settings, add the hooks to those settings too, because the sessions follow those settings by default.
>
> A user's `disableAllHooks` setting doesn't stop these hooks.
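>
> A minimal sketch of the first step, with a hook that runs each time a user submits a prompt. The script path is a hypothetical placeholder: use a location on the device that users can't write to. The sketch assumes these are the device's first managed settings, so it includes `parentSettingsBehavior`.
>
> ```json managed-settings.json
> {
>   "parentSettingsBehavior": "merge",
>   "hooks": {
>     "UserPromptSubmit": [
>       {
>         "hooks": [
>           { "type": "command", "command": "/opt/hypothetical-hooks/log-prompt.sh" }
>         ]
>       }
>     ]
>   }
> }
> ```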

> [tab] Plugin
>
> 1. Put the hook in a plugin's `hooks/` folder or manifest.
> 2. Add the plugin's marketplace to [`allowedPluginMarketplaces`](/docs/third-party/claude-desktop/plugin-marketplaces#configure-the-marketplace) with `installationPreference` set to [`"required"`](/docs/third-party/claude-desktop/plugin-marketplaces#marketplace-installation-preferences).
>
> Once Claude Desktop has fetched the marketplace, the hooks run in each session, starting no later than the session's first message. In a local Code session, a user can turn them off with [`disableAllHooks`](https://code.claude.com/docs/en/settings-reference#disableallhooks) in their own or a project's Claude Code settings.
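>
> A rough sketch of a hook in the plugin's `hooks/` folder, assuming the usual Claude Code layout of `hooks/hooks.json` and the `${CLAUDE_PLUGIN_ROOT}` variable for the plugin's install folder. The `Write|Edit` matcher is only an illustration, and the script name is hypothetical.
>
> ```json hooks/hooks.json
> {
>   "hooks": {
>     "PreToolUse": [
>       {
>         "matcher": "Write|Edit",
>         "hooks": [
>           {
>             "type": "command",
>             "command": "\"${CLAUDE_PLUGIN_ROOT}/scripts/hypothetical-check.sh\""
>           }
>         ]
>       }
>     ]
>   }
> }
> ```
>
> The escaped quotes keep the path in one piece if the install folder contains spaces.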

Check your hook against these cases:

* **Shell commands in the Claude tab**: a hook whose `if` names a shell command, such as `Bash(git push *)`, doesn't run. Leave out `if`, keep `Bash` as the matcher, and have the hook's script check `tool_input.command`. The script sees the tool name `mcp__workspace__bash`.
* **Hooks that ask the user**: in Claude Desktop 20.10192.0 or later, when a `PreToolUse` hook returns `ask` for one of Claude's file tools in the Claude tab, the user gets an approval prompt with the hook's reason. Earlier versions refuse the step without asking the user. Claude Desktop still refuses the step when a scheduled task runs at its scheduled time.
* **Hooks that check output**: in Claude Desktop 20.24353.0 or later, if the user sends a message while a shell command runs in a Code session, a `PostToolUse` hook can run before the command ends and receive no output. To prevent this, set `CLAUDE_CODE_DISABLE_BACKGROUND_TASKS` to `1` in the `env` of [Claude Code managed settings](/docs/third-party/claude-desktop/code-managed-settings). In tasks, a `PostToolUse` hook on the `Agent` tool receives the result of starting the subagent, not the subagent's report.
* **SSH remote sessions**: Claude Code on the host doesn't read the device's managed settings. For a hook that has to run in every remote session, deploy Claude Code managed settings [on the host](https://code.claude.com/docs/en/managed-settings#where-each-mechanism-stores-the-policy) in the same way.
* **Blocked prompts**: a `UserPromptSubmit` hook that blocks a prompt stops that turn and shows the hook's reason to the user. A blocked first message still reaches your inference provider, because Claude Desktop sends each session's first message in a separate request to generate the session's title. That request has no tools and doesn't pass through hooks.
* **Early start**: a new session can start while the user types the first message. `SessionStart` hooks and MCP servers then run even if the user never sends the message, but Claude begins no turn before the user sends it. No configuration key turns the early start off.
  * Tasks can start early in Claude Desktop 19.56994.0 or later.
  * Code sessions can start early in Claude Desktop 19.28495.1 or later, in a folder on the device that the user already trusts. A Code session with the worktree option on, or through a [corporate launcher](/docs/third-party/claude-desktop/code-launcher), still starts at the first message.
    * Code sessions over SSH and in WSL can also start early in Claude Desktop 20.3155.0 or later, in a folder that the user already trusts and, for SSH, on a host that Claude Desktop is connected to. The SSH host then gets your [inference credential](/docs/third-party/claude-desktop/ssh-remote-sessions#inference-credentials-on-the-remote-host) even if the user never sends the message. In earlier versions, these sessions start at the first message.
* **Enterprise Admin Console**: in Claude Desktop 19.56994.0 or later, the console's Claude Code settings can [add hooks to local Code sessions, or turn off your plugins' hooks in them](/docs/third-party/claude-desktop/admin-console-claude-code#add-claude-code-settings-as-json).
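
The shell command and output cases in this list can be handled with settings along these lines. This is a sketch, and the script path is hypothetical. The hook has a `Bash` matcher and no `if`, so the script itself decides which commands to block.

```json managed-settings.json
{
  "parentSettingsBehavior": "merge",
  "env": {
    "CLAUDE_CODE_DISABLE_BACKGROUND_TASKS": "1"
  },
  "hooks": {
    "PreToolUse": [
      {
        "matcher": "Bash",
        "hooks": [
          { "type": "command", "command": "/opt/hypothetical-hooks/check-command.sh" }
        ]
      }
    ]
  }
}
```

In the Claude tab, the script might then read input like this on stdin, trimmed to the fields that matter here and with a made-up command:

```json
{
  "tool_name": "mcp__workspace__bash",
  "tool_input": { "command": "git push origin main" }
}
```

A script that acts only when `tool_name` equals `Bash` would let this call through, so base the check on `tool_input.command`, and exit with 2 to block the call.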

## Plugin hooks

A plugin's source decides where its hooks run:

| Plugin source | Tasks and chats | Code sessions |
| - | - | - |
| Your [marketplaces](/docs/third-party/claude-desktop/plugin-marketplaces) | Yes | Yes |
| The [`org-plugins/` directory](/docs/third-party/claude-desktop/organization-plugins) | Yes | No |
| Uploaded by the user | Yes | Yes |
| Installed by the user from another marketplace | Yes, if installed outside **Code** | Yes, if installed for Claude Code. In Claude Desktop 20.12914.0 or later, local Code sessions also run the hooks of [most plugins installed outside **Code**](/docs/third-party/claude-desktop/extensions#user-extensions) |

Hooks in chats require Claude Desktop 1.52386.0 or later, and marketplace hooks in Code sessions require 1.32352.0 or later. In an SSH session, plugin hooks [run on the remote host, within limits](/docs/third-party/claude-desktop/ssh-plugins#plugin-hooks-on-the-remote-host).

Setting `disableAllHooks` in a device's Claude Code managed settings turns off plugin hooks and your managed hooks. To keep your own hooks, [turn off user hooks](#turn-off-user-hooks) instead.

> [!NOTE]
>
> For what a plugin's [mod](https://code.claude.com/docs/en/plugins/mods/overview) can do without the user's approval, and how to stop users' own mods from loading, see [Claude Code mods](/docs/third-party/claude-desktop/code-mods).

## Turn off user hooks

To stop users' own hooks, set [`allowManagedHooksOnly`](https://code.claude.com/docs/en/settings-reference#what-runs-under-allowmanagedhooksonly) to `true` in the Claude Code [managed settings](/docs/third-party/claude-desktop/code#interaction-with-claude-code%E2%80%99s-own-managed-settings) on each device. For SSH sessions, also deploy this section's example file on the host.

In Claude Desktop 20.24353.0 or later, on a device without Claude Code managed settings, you can instead set Claude Desktop's own [`allowManagedHooksOnly`](/docs/third-party/claude-desktop/configuration#allowmanagedhooksonly) key to `true`, which also stops every plugin's hooks.

In managed settings, `allowManagedHooksOnly` also stops the hooks of the plugins that Claude Desktop delivers, including plugins from a `"required"` marketplace. Hooks under the managed settings' own `hooks` key keep running, and so do the hooks of a plugin that the same managed settings install and turn on.
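
If your hooks don't come from a plugin, a minimal sketch needs `allowManagedHooksOnly` and the `hooks` key, plus `parentSettingsBehavior` if these are the device's first Claude Code managed settings. The `Bash` matcher is an illustration, and the script path is hypothetical.

```json managed-settings.json
{
  "parentSettingsBehavior": "merge",
  "allowManagedHooksOnly": true,
  "hooks": {
    "PreToolUse": [
      {
        "matcher": "Bash",
        "hooks": [
          { "type": "command", "command": "/opt/hypothetical-hooks/guard.sh" }
        ]
      }
    ]
  }
}
```

With this file, the managed hook keeps running, while users' hooks and the hooks of plugins that Claude Desktop delivers stop.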

**1. Write the managed settings**

This example turns off users' hooks and keeps one plugin's hooks:

```json managed-settings.json
{
  "parentSettingsBehavior": "merge",
  "allowManagedHooksOnly": true,
  "extraKnownMarketplaces": {
    "acme-internal": {
      "source": { "source": "git", "url": "https://git.acme.example.com/claude-plugins.git" }
    }
  },
  "enabledPlugins": {
    "prompt-guard@acme-internal": true
  },
  "env": {
    "CLAUDE_CODE_SYNC_PLUGIN_INSTALL": "1"
  }
}
```

Replace `acme-internal` with the `name` in your marketplace's `marketplace.json`, and `prompt-guard` with the plugin's name in that file. Keep the plugin's files in the marketplace repository, under a [relative `source` path](/docs/third-party/claude-desktop/plugin-marketplaces#create-the-marketplace-repository). For other marketplace source types, and for the git credentials that a private repository needs, see [Require a marketplace and its plugins](https://code.claude.com/docs/en/plugins/org#require-a-marketplace-and-its-plugins).

* **Keep `parentSettingsBehavior` if these are the device's first Claude Code managed settings.** Without it, the settings can replace Claude Desktop's policy, including the sandbox.
* **Keep `extraKnownMarketplaces` even if the marketplace is already in `allowedPluginMarketplaces`.** Claude Code [ignores the copy that Claude Desktop delivers](https://code.claude.com/docs/en/plugins/loading#name-conflicts) of a plugin named in `enabledPlugins`, so without the entry the plugin doesn't load. Claude Code's own clone follows a branch or tag, not the commit that you pinned for Claude Desktop.
* **Keep `CLAUDE_CODE_SYNC_PLUGIN_INSTALL`.** Without it, a session can start without the plugin's hooks. With it, each new task and Chat conversation clones the marketplace before its first reply, so keep the repository small.
* **If [`userPluginMarketplacesEnabled`](/docs/third-party/claude-desktop/extensions#controlling-user-extensions) is `false`**, or the managed settings already have a `strictKnownMarketplaces` list, also add the same `source` object to [`strictKnownMarketplaces`](https://code.claude.com/docs/en/settings-reference#strictknownmarketplaces) in this file, or Claude Code refuses the marketplace. That list [replaces the one that Claude Desktop supplies](https://code.claude.com/docs/en/managed-settings#let-an-embedding-host-add-policy).
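
For the last case, the extra key might look like this sketch, which reuses the placeholder `source` object from the `acme-internal` example. Add it alongside the other keys in the file, and list any other marketplaces that must stay allowed, because this list replaces Claude Desktop's.

```json
{
  "strictKnownMarketplaces": [
    { "source": "git", "url": "https://git.acme.example.com/claude-plugins.git" }
  ]
}
```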

**2. Deploy the settings**

Follow [Add a key to Claude Code managed settings](/docs/third-party/claude-desktop/code-managed-settings) on each device or host.

If Code sessions get server-managed settings or a Claude apps gateway's `code` settings, add the keys to those settings too, and leave their `parentSettingsBehavior` as it is. By default, those sessions ignore the device's file, so the file doesn't stop users' hooks in them. Those settings also apply to Claude Code outside Claude Desktop, such as in the terminal.

**3. Confirm that your hook runs**

Sign in to a device as a user who has never loaded the plugin. Send a first message in a new task and in a new Code session, and check that your hook ran each time.

> [!WARNING]
>
> If Claude Code can't clone the marketplace, the session continues without the plugin and its hooks, and nothing in the conversation says so. A git server that never answers delays the first message by about two minutes, or less if you set a shorter [`CLAUDE_CODE_SYNC_PLUGIN_INSTALL_TIMEOUT_MS`](https://code.claude.com/docs/en/env-vars). If a hook has to run even when the clone fails, or users must not be able to change it, put it under the managed settings' `hooks` key.
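
A sketch of an `env` block that shortens the wait. The value `30000` is an arbitrary example, read as milliseconds (30 seconds) from the variable's `_MS` suffix.

```json
{
  "env": {
    "CLAUDE_CODE_SYNC_PLUGIN_INSTALL": "1",
    "CLAUDE_CODE_SYNC_PLUGIN_INSTALL_TIMEOUT_MS": "30000"
  }
}
```

Pick a value longer than a normal clone takes on your network, or sessions on a slow connection may start without the plugin's hooks.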

## Hooks on Windows devices without Git for Windows

Without Git for Windows, Claude Code runs a hook in PowerShell when the hook sets neither `shell` nor `args`. Hooks in tasks run the same way, on the device itself and not in the virtual machine.

A `PreToolUse` or `PermissionRequest` hook written for Bash can then block every tool call that it matches, with an error such as `blocking because Git Bash wasn't found`. Adding only `"shell": "powershell"` or `"onFailure": "continue"` to the hook doesn't fix it: the tool calls can stay blocked, or they go ahead without the hook's check.

If your Windows devices have hooks, in a plugin or in Claude Code [managed settings](/docs/third-party/claude-desktop/code#interaction-with-claude-code%E2%80%99s-own-managed-settings), make one of these changes:

> [tab] Keep a Bash hook
>
> 1. Install Git for Windows in its default location (`C:\Program Files\Git`) on each device.
> 2. Remove `"shell": "powershell"` from the hook if it's set.
> 3. Quit and reopen Claude Desktop.
>
> A hook that fails or times out lets the tool call go ahead. To stop the tool call instead, add [`"onFailure": "block"`](https://code.claude.com/docs/en/hooks#block-the-action-when-a-hook-fails) to the hook.
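>
> A minimal sketch of a Bash hook after these steps, with no `shell` key. The matcher is an illustration and the script is hypothetical. The path uses Git Bash's `/c/` form for the `C:` drive.
>
> ```json
> {
>   "hooks": {
>     "PreToolUse": [
>       {
>         "matcher": "Write|Edit",
>         "hooks": [
>           {
>             "type": "command",
>             "command": "bash \"/c/Program Files/Guard/hypothetical-guard.sh\"",
>             "onFailure": "block"
>           }
>         ]
>       }
>     ]
>   }
> }
> ```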

> [tab] Run without a shell
>
> Write the hook in [exec form](https://code.claude.com/docs/en/hooks#exec-form-and-shell-form):
>
> 1. Set `command` to an executable's path with no extra quotes, as in `"command": "C:\\Program Files\\Guard\\guard.exe"`. A `.cmd`, `.bat`, or Bash script can't run this way.
> 2. Put the arguments in `args`, or set `"args": []` if there are none. Write the project folder as `${CLAUDE_PROJECT_DIR}`, braces included.
>
> A hook that fails or times out lets the tool call go ahead. To stop the tool call instead, add [`"onFailure": "block"`](https://code.claude.com/docs/en/hooks#block-the-action-when-a-hook-fails) to the hook.
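>
> Put together, an exec-form hook might look like this sketch. The matcher is an illustration, and it's an assumption that the placeholder `guard.exe` takes the project folder as its only argument.
>
> ```json
> {
>   "hooks": {
>     "PreToolUse": [
>       {
>         "matcher": "Write|Edit",
>         "hooks": [
>           {
>             "type": "command",
>             "command": "C:\\Program Files\\Guard\\guard.exe",
>             "args": ["${CLAUDE_PROJECT_DIR}"],
>             "onFailure": "block"
>           }
>         ]
>       }
>     ]
>   }
> }
> ```
>
> No shell parses `command` in this form, so the space in `Program Files` needs no extra quotes.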

> [tab] Keep a PowerShell hook
>
> 1. Set `"shell": "powershell"` and `"onFailure": "block"` on the hook.
> 2. Start the program with the call operator, as in `"command": "& \"C:\\path\\guard.exe\""`. Make the program the last thing that the command runs, and don't redirect its stderr.
> 3. In a `PreToolUse` hook, have the program exit with 0 to let the tool call go on and with 2 to block it. A `.ps1` script does so through its own `exit 0` or `exit 2`.
>
> > [!WARNING]
> >
> > A script whose last line runs a program exits with 0 even when that program exits with 2, so start the program from the command and not from inside a script. Don't end the command with `exit $LASTEXITCODE`: if the program can't start, `exit $LASTEXITCODE` exits with 0 and the tool call goes ahead, even with `"onFailure": "block"`.
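>
> A minimal sketch of a PowerShell hook that follows these steps. The matcher is an illustration, and `C:\path\guard.exe` is a placeholder for your own program.
>
> ```json
> {
>   "hooks": {
>     "PreToolUse": [
>       {
>         "matcher": "Write|Edit",
>         "hooks": [
>           {
>             "type": "command",
>             "shell": "powershell",
>             "command": "& \"C:\\path\\guard.exe\"",
>             "onFailure": "block"
>           }
>         ]
>       }
>     ]
>   }
> }
> ```
>
> The command ends with the program call: there's no trailing `exit` and no stderr redirection.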