# Import history from claude.ai
Source: https://claude.com/docs/third-party/claude-desktop/import

Bring conversations and projects from a claude.ai workspace, and local tasks and Code sessions from an earlier install, into Claude Desktop on 3P

Import brings a copy of your claude.ai conversations and projects into Claude Desktop on third-party (3P), along with any tasks and Code sessions already on this machine from an earlier install. Everything goes into the local session store described in [User identity and local data](/docs/third-party/claude-desktop/data-storage), so you can pick up work you started on claude.ai and continue it with your organization's own inference provider.

Each import is a one-time copy. New activity on claude.ai doesn't appear in Claude Desktop until you import again. Importing from claude.ai again doesn't create duplicates, but it brings back the chats and projects that you deleted in Claude Desktop since the earlier import.
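
One way to picture a repeated import is as a set union. The sketch below is a mental model, not the app's code. The function name and chat labels are hypothetical.

```python
def import_again(local: set[str], export: set[str]) -> set[str]:
    """Return the chats present locally after an import (hypothetical model)."""
    # Importing from claude.ai again does not create duplicates.
    return local | export


local = import_again(set(), {"chat-a", "chat-b"})  # first import
local.remove("chat-b")  # you delete a chat in Claude Desktop

# The second export still has chat-b and also has a chat started since.
local = import_again(local, {"chat-a", "chat-b", "chat-c"})
print(sorted(local))  # ['chat-a', 'chat-b', 'chat-c']
```

In this model, `chat-a` isn't duplicated, `chat-c` arrives, and the deleted `chat-b` comes back because the export still contains it.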

Sessions from an earlier third-party configuration on this computer can also be [imported automatically](#automatic-import-of-earlier-third-party-sessions).

> [!NOTE]
>
> To take your Claude Desktop data to a new device, see [Move to a new device](/docs/third-party/claude-desktop/move-to-new-device).

## Before you open the import wizard

Check these requirements first:

* Your administrator has turned import on by setting [`claudeAiImport`](/docs/third-party/claude-desktop/configuration#claudeaiimport) with `enabled` set to `true` in the managed configuration. The import wizard is off by default. While it's off, either Settings has no **Import & export** page, or the page has no **Import…** button and reports that import is turned off.
* If your administrator uses `allowedOrganizationUuids` under [`claudeAiImport`](/docs/third-party/claude-desktop/configuration#claudeaiimport) to list the claude.ai organizations you may import from, you can import only by signing in to claude.ai, and only from a listed organization. A sign-in to any other organization or to a personal account is refused, and the wizard's options to import from a file or from earlier sessions on this computer are turned off.
* Claude Desktop is installed and running in third-party mode. See [Installation and setup](/docs/third-party/claude-desktop/installation).
* To bring history over from a claude.ai Team or Enterprise workspace, an owner of that workspace has [enabled member data export](#enable-member-data-export-admins), which isn't possible in a HIPAA-ready organization. Personal claude.ai accounts can always export.

Neither `enabled` nor `allowedOrganizationUuids` affects the [automatic import of earlier third-party sessions](#automatic-import-of-earlier-third-party-sessions).
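
For administrators, here is a minimal sketch of how the import settings fit together. The key names come from this page, including `bannerBehavior` from [Open the import wizard](#open-the-import-wizard). The all-zero UUID is a placeholder. Check the [`claudeAiImport`](/docs/third-party/claude-desktop/configuration#claudeaiimport) reference before you deploy.

```python
# These keys go under claudeAiImport in the managed configuration.
import_settings = {
    "claudeAiImport": {
        # Turns the import wizard on. It's off by default.
        "enabled": True,
        # Optional. Setting it also turns off file and local-session import.
        # This UUID is a placeholder.
        "allowedOrganizationUuids": ["00000000-0000-0000-0000-000000000000"],
        # Optional. Hides the "Pick up where you left off" prompt.
        "bannerBehavior": "off",
    }
}
```

Leave out `allowedOrganizationUuids` if users need to import from a downloaded file or from earlier sessions on their computer.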

### Enable member data export (admins)

On Team and Enterprise workspaces, member data export is off by default.

> [!NOTE]
>
> In a [HIPAA-ready organization](https://support.claude.com/en/articles/13296973-hipaa-ready-enterprise-plans), member data export can't be turned on. Both ways to import claude.ai chats and projects in [step 1 of the import wizard](#step-1-claude-ai-chats-and-projects) need member data export, so neither works for members of that organization. If [`allowedOrganizationUuids`](/docs/third-party/claude-desktop/configuration#claudeaiimport) isn't set, they can still import tasks and Code sessions already on their computer in [step 2](#step-2-local-tasks-and-code-sessions).

To enable member data export, a workspace owner goes to [**Organization settings > Data and privacy**](https://claude.ai/admin-settings/data-privacy-controls) on claude.ai and turns on the **Allow members to export their own data** toggle. If you're a workspace owner and that page doesn't show the toggle, you can't turn on member data export yourself, so [contact Anthropic support](https://support.claude.com/en/articles/9015913-how-to-get-support).

![claude.ai organization settings, Data and privacy page, with the Allow members to export their own data toggle turned on and a confirmation toast reading Member data export enabled.](https://mintcdn.com/claude-ai/HpR2FaaZXZXkiUcV/images/third-party/import/import-admin-toggle.png?fit=max\&auto=format\&n=HpR2FaaZXZXkiUcV\&q=85\&s=f1f4696a2124cd36ee9a7366cb1c4772)

The member data export toggle in claude.ai organization settings. Only workspace owners see this control.

Members of the workspace can then export their own conversations. The toggle does not expose one member's data to another; each member can download only their own history.

If your claude.ai organization uses customer-managed encryption keys, its members can't import with **Sign in to claude.ai**. Some of these organizations can still export from claude.ai, and their members can then choose the downloaded file in the wizard. That works only if [`allowedOrganizationUuids`](/docs/third-party/claude-desktop/configuration#claudeaiimport) isn't set, because the setting turns the file option off.
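
Several conditions combine to decide which import routes are open. This sketch restates the rules above as code, assuming that the wizard is already turned on. The class, field, and route names are hypothetical.

```python
from dataclasses import dataclass


@dataclass(frozen=True)
class Situation:
    """Hypothetical summary of your account and your administrator's settings."""
    personal_account: bool = False
    member_export_on: bool = False
    hipaa_ready: bool = False
    customer_managed_keys: bool = False
    allowlist_set: bool = False  # allowedOrganizationUuids is set
    organization_listed: bool = False  # your organization is on that list


def available_routes(s: Situation) -> list[str]:
    # Personal accounts can always export. HIPAA-ready organizations never can.
    can_export = s.personal_account or (s.member_export_on and not s.hipaa_ready)
    # With an allowlist, personal accounts and unlisted organizations are refused.
    passes_allowlist = not s.allowlist_set or (
        s.organization_listed and not s.personal_account
    )

    routes = []
    if can_export and passes_allowlist and not s.customer_managed_keys:
        routes.append("sign in")
    # Simplification: only some organizations with customer-managed keys can export.
    if can_export and not s.allowlist_set:
        routes.append("downloaded file")
    if not s.allowlist_set:
        routes.append("local sessions")
    return routes


print(available_routes(Situation(hipaa_ready=True)))  # ['local sessions']
```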

## Open the import wizard

In Claude Desktop, go to **Settings > Import & export** and click **Import…** to open the **Import from Claude** wizard.

If Claude Desktop finds earlier Claude sessions on this computer that you haven't imported, a new chat or task shows a **Pick up where you left off** prompt. **Start import** on the prompt opens **Settings > Import & export**. Your administrator can hide the prompt by setting `bannerBehavior` to `off` under [`claudeAiImport`](/docs/third-party/claude-desktop/configuration#claudeaiimport).

The wizard has three steps: **Chats** (your claude.ai export), **Claude & Code** (local sessions on this machine), and **Review**. Skip any step you don't need. A fourth step, **Duplicates**, appears after the import only when an imported project has the same name as one you already have. See [If a project already exists](#if-a-project-already-exists).

## Step 1: claude.ai chats and projects

You can pull your claude.ai history straight into the wizard by signing in, or download it from claude.ai yourself and choose the file.

> [tab] Sign in to claude.ai (recommended)
>
> Click **Sign in to claude.ai…**. Your browser opens to claude.ai; sign in if prompted, choose your organization if you belong to more than one, and click **Authorize**.
>
> ![claude.ai organization selector titled Select organization, listing one organization.](https://mintcdn.com/claude-ai/HpR2FaaZXZXkiUcV/images/third-party/import/import-consent-org.png?fit=max\&auto=format\&n=HpR2FaaZXZXkiUcV\&q=85\&s=1657a03028a7ceb3d173e71ba27f591d)
>
> The organization selector, shown if your claude.ai account belongs to more than one workspace.
>
> ![claude.ai authorization card reading Claude Desktop Import would like to connect to your Claude chat account, with an Authorize button.](https://mintcdn.com/claude-ai/HpR2FaaZXZXkiUcV/images/third-party/import/import-consent-authorize.png?fit=max\&auto=format\&n=HpR2FaaZXZXkiUcV\&q=85\&s=55be3501d41c9e61b49154db66b71d5b)
>
> The authorization prompt. The only permission granted is a one-time export of your own data.
>
> Back in Claude Desktop, click **Fetch export**. The wizard requests an export from claude.ai, downloads it, and shows what it found.
>
> ![Import from Claude wizard step 1 showing a claude.ai export row with the account email and a summary of 7 chats and 1 project.](https://mintcdn.com/claude-ai/BX7ZzaXUd3XElYSd/images/third-party/import/import-signed-in.png?fit=max\&auto=format\&n=BX7ZzaXUd3XElYSd\&q=85\&s=63ca00602494cd1b0cf2b4219ce26851)
>
> The wizard after the export finishes downloading.

> [tab] Choose a downloaded file
>
> On claude.ai, go to **Settings > Privacy > Export data** and click **Export**. If you don't see **Export data**, ask a workspace owner to [enable member data export](#enable-member-data-export-admins).
>
> ![claude.ai settings Privacy page with the Export data subpage open, showing an Export button and a note that a download link will be sent by email.](https://mintcdn.com/claude-ai/HpR2FaaZXZXkiUcV/images/third-party/import/import-web-export.png?fit=max\&auto=format\&n=HpR2FaaZXZXkiUcV\&q=85\&s=1ed4aa5a08469420020d3ff83579c0de)
>
> The Export data page in claude.ai personal settings.
>
> claude.ai emails you a download link when the export is ready. The link expires after 24 hours.
>
> ![Email from Claude titled Your data is ready for download with a Download data button.](https://mintcdn.com/claude-ai/HpR2FaaZXZXkiUcV/images/third-party/import/import-email.png?fit=max\&auto=format\&n=HpR2FaaZXZXkiUcV\&q=85\&s=cf883e9c401401686568c77cb6ac45c1)
>
> The export-ready email.
>
> Download the `.zip` file, then in the import wizard click **Choose file…** and select it. If the export came as more than one `.zip` file, download them all and select them together.

Click **Continue**, or **Skip this step** if you only want to bring in local sessions.

## Step 2: local tasks and Code sessions

The wizard scans this machine for tasks and Code sessions from an earlier Claude Desktop install and lists what it finds. Choose how far back to go, and add any other folder that holds sessions (for example, a backup or a folder copied from another machine). On Windows, the folder has to be on a local disk. The wizard can't import from a network share or a mapped network drive, so copy the folder to the computer first.
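
File Explorer is enough for that copy. If you'd rather script it, here is a minimal sketch with the Python standard library. The helper name and the folder and file names are hypothetical, and a temporary folder stands in for the network share.

```python
import shutil
import tempfile
from pathlib import Path


def copy_to_local(source: Path, local_parent: Path) -> Path:
    """Copy a sessions folder into local_parent and return the new path."""
    destination = local_parent / source.name
    # copytree raises FileExistsError instead of overwriting an existing folder.
    shutil.copytree(source, destination)
    return destination


with tempfile.TemporaryDirectory() as tmp:
    # Hypothetical stand-in for a backup folder on a network share.
    backup = Path(tmp) / "share" / "sessions-backup"
    backup.mkdir(parents=True)
    (backup / "example.txt").write_text("placeholder")

    copied = copy_to_local(backup, Path(tmp) / "local")
    copied_names = sorted(p.name for p in copied.iterdir())

print(copied_names)  # ['example.txt']
```

Add the returned folder in the wizard. The source folder is left unchanged.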

From a folder that you add, the wizard imports only sessions, their output files, and project names. If you copy only the [application-data directory](/docs/third-party/claude-desktop/data-storage#where-data-lives) from another device, the wizard doesn't import that device's Code sessions. To move Code sessions, attached files, memory, project files, and your other data from another device, [export your data on that device](/docs/third-party/claude-desktop/move-to-new-device#move-data-with-an-export) instead.

![Import from Claude wizard step 2, listing 5 local sessions and an option to add another location.](https://mintcdn.com/claude-ai/BX7ZzaXUd3XElYSd/images/third-party/import/import-local-sessions.png?fit=max\&auto=format\&n=BX7ZzaXUd3XElYSd\&q=85\&s=4a0e136bd989d59007b1e9857ef87c0b)

Local sessions found on this machine.

Sessions are copied, not moved. Your original history stays where it is.

If you add the same folder again, the wizard skips the sessions it marks as already imported and copies the rest. A session that changed after you imported it is copied again as a separate session, and a project can arrive a second time with a number after its name, such as **Northwind (1)**. On Claude Desktop versions before 3.1623.0, the wizard copies every session again.
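
The sketch below models those three outcomes for version 3.1623.0 or later. How the wizard detects a change isn't documented here, so the sketch takes the changed sessions as an input. The session labels and the function name are hypothetical.

```python
def plan_folder_import(found: list[str], imported: set[str], changed: set[str]) -> dict[str, str]:
    """Map each session in the folder to an action (hypothetical model)."""
    plan = {}
    for session in found:
        if session not in imported:
            plan[session] = "copy"
        elif session not in changed:
            plan[session] = "skip"
        else:
            # Changed after you imported it: copied again as a separate session.
            plan[session] = "copy as separate session"
    return plan


plan = plan_folder_import(
    found=["s1", "s2", "s3"],
    imported={"s1", "s2"},
    changed={"s2"},
)
print(plan)  # {'s1': 'skip', 's2': 'copy as separate session', 's3': 'copy'}
```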

## Step 3: review and import

The **Review** step summarizes what will be added. Click **Import** to copy everything into your local session store.

To undo an import, go to **Settings > Import & export** and click **Remove** next to it under **Import history**.

**Remove** can't be undone. It deletes the sessions that the import brought and anything that you added to those sessions since. It can also delete the projects that the import made, and [the designs and slide decks that it brought](/docs/third-party/claude-desktop/move-to-new-device#remove-the-whole-earlier-import-instead). In Claude Desktop 20.24353.0 or later, **Remove** deletes a project's memory notes with the project, and keeps a project in which you started a chat, a task, or a Code session.

## What a claude.ai import includes

For a Claude Desktop export file from another device, see [What a Claude Desktop export moves](/docs/third-party/claude-desktop/move-to-new-device#what-a-claude-desktop-export-moves).

* **Your data only.** An export contains your own conversations, projects, and memory. Other workspace members' content is not included.
* **Chats and projects come over.** Each imported project appears on the **Projects** page. If the project has custom instructions, Claude Desktop shows them on [the project's page](#open-the-page-of-a-project) for you to review and accept before they take effect. In Chat, Claude can't read a folder that the import put on a project until you [add the folder to the project again](#make-an-imported-project-folder-readable-in-chat).
* **Memory comes over if you choose it.** In Claude Desktop 20.10192.0 or later, if the export contains memory, the wizard's **Review** step has the **Bring Claude’s memory too** checkbox. The checkbox starts out selected if you signed in to claude.ai, and cleared if you chose a file. Select it only for an export that you made yourself, because Claude uses the imported memory right away in your chats, tasks, and scheduled tasks. The import doesn't replace the notes that you already have. If you remove the import later, the imported memory outside projects stays until you [delete the notes](/docs/third-party/claude-desktop/data-storage#memory-controls-for-users). In Claude Desktop 20.24353.0 or later, **Remove** deletes a project's notes with the project. With an earlier version, delete any project notes that you don't want before you remove the import, because the app no longer shows them afterward. If your administrator has turned memory off, the import doesn't bring any memory.
* **Artifacts come over as files.** For artifacts Claude created in a conversation, and files Claude wrote with its file-creation tool, the import saves the final version as one of the imported conversation's output files. Earlier versions aren't kept. Past a size limit, the rest of a conversation's artifact content isn't imported, and the conversation says so.
* **Project knowledge files and conversation attachments don't come over.** A member's own export never includes the contents of files uploaded to a project's knowledge or attached to a conversation. This is a security policy on claude.ai, and it applies to both the **Sign in to claude.ai** and **Choose a downloaded file** paths. Imported chats keep the messages that referenced an attachment, but not the file itself. The only export that includes file contents is an organization-level export, which only a workspace owner can request.
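
The memory rules in this list can be summarized as a short decision. This is a sketch with hypothetical names. It assumes that versions before 20.10192.0, which have no checkbox, don't bring memory.

```python
from typing import Optional


def brings_memory(
    version: tuple[int, int, int],
    export_has_memory: bool,
    signed_in: bool,
    admin_turned_memory_off: bool = False,
    checkbox_choice: Optional[bool] = None,
) -> bool:
    """Say whether an import brings memory (hypothetical model)."""
    if admin_turned_memory_off or not export_has_memory:
        return False
    # Assumption: without the checkbox, memory isn't imported.
    if version < (20, 10192, 0):
        return False
    # None means you left the checkbox as it started out:
    # selected after a sign-in, cleared after choosing a file.
    return signed_in if checkbox_choice is None else checkbox_choice


print(brings_memory((20, 10192, 0), True, signed_in=True))  # True
print(brings_memory((20, 10192, 0), True, signed_in=False))  # False
```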

## Work with imported chats and projects

Imported chats appear in the sidebar, and imported projects appear on the **Projects** page.

### Projects that have a main chat and threads

In Claude Desktop 20.24353.0 or later, a claude.ai project that has a main chat and threads arrives as an ordinary project, with the main chat and each thread as a chat. Earlier versions don't import these projects. An export can also leave them out, for example when they're shared with other people.

The import doesn't bring the project's files or scheduled tasks. It brings the project's memory if you select **Bring Claude’s memory too**, except notes that it can't match to one project. An export from a Team or Enterprise plan has neither the project's instructions nor its memory. Check that each project arrived, and save what you need from claude.ai yourself.

### Continue an imported conversation

Open any imported conversation from the sidebar and keep chatting. The reply comes from your configured inference provider, not from claude.ai.

For some imported sessions, Claude Desktop asks you to confirm the first time you send a message:

* A session that you started under this app's earlier third-party configuration on this computer continues with no prompt, or shows a **Continue this conversation?** prompt. If a prompt appears, click **Continue**.
* Any other imported conversation or session shows a **Resume imported session?** prompt. Click **Trust and resume** to continue.

![A yellow Resume imported session card offering Go back and Trust and resume buttons.](https://mintcdn.com/claude-ai/BX7ZzaXUd3XElYSd/images/third-party/import/import-trust-resume.png?fit=max\&auto=format\&n=BX7ZzaXUd3XElYSd\&q=85\&s=97bee00a567ea3ca6f515396ef9f1ade)

The trust prompt shown the first time you resume a conversation imported from claude.ai.

### Open the page of a project

A project's page lists the project's tasks and chats, and has the **Instructions**, **Memory**, **Scheduled**, and **Folder** rows. In Claude Desktop 20.3155.0 or later, the page also has a **Files** row, where you can add files to the project. To open the page, go to the **Projects** page:

* **The project's card has a Folders and tasks link under it**: click the link. The card itself opens the project's chat.
* **The card has no such link**: click the card.

Before Claude Desktop 19.9903.0, the page has **Context** and **Memory** headings in place of the rows. The project's folders are listed under **Context**, and the **+** next to **Context** does what **Add** next to **Folder** does.

### Make an imported project folder readable in Chat

When an import brings over a project, it puts a folder on the project. In Chat, Claude can't read that folder until you add it to the project again. Add the folder once for each imported project.

1. Open [the imported project's page](#open-the-page-of-a-project).
2. Next to **Folder**, click **Add**. If the menu shows **Choose a folder**, select it. Under **Recent**, find the project's folder, which is dimmed and can't be selected, and note the path shown under its name.
3. Select **Choose a different folder**. In the folder dialog, go to the path you noted and select the project's folder.
4. Start a new conversation in the project. In the new conversation, Claude can read the files in the folder.

Importing the project again doesn't make its folder readable. If you delete the project, or remove the import under **Import history** in **Settings > Import & export**, and then import from claude.ai again, the new project uses the same folder. You need to add that folder to the new project too.

Your administrator can also limit which folders Claude reads. See [Project folders in Chat](/docs/third-party/claude-desktop/chat#project-folders-in-chat).

### If a project already exists

When an imported project has the same name as a project already in Claude Desktop, choose one of two options for each duplicate in the wizard's **Duplicates** step, which comes after the import finishes.

* **Merge into existing** moves the imported chats and sessions into your existing project and removes the duplicate.
* **Keep separate** leaves both projects in place. The imported one keeps a numbered name, such as **Northwind (1)**, and Claude Desktop stops offering to merge it.

![Import from Claude wizard step 4, Duplicates, headed These projects already exist, listing five Northwind projects each with Merge into existing and Keep separate buttons and a Continue button.](https://mintcdn.com/claude-ai/BX7ZzaXUd3XElYSd/images/third-party/import/import-duplicates.png?fit=max\&auto=format\&n=BX7ZzaXUd3XElYSd\&q=85\&s=617c9e89bfcaad8e12d292e646bebdcb)

The Duplicates step, listing imported projects that match ones you already have.

The **Projects** page offers **Merge into existing** and **Keep separate** in a row under the duplicate project's card and at the top of the duplicate project's own page. Use them if the wizard didn't show you the **Duplicates** step, or if you closed the wizard before choosing.
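
As a rough model of the two options, treat each project as a list of its chats and sessions. This sketch covers only those, and the function name, choice strings, and chat names are hypothetical.

```python
def resolve_duplicate(
    projects: dict[str, list[str]], existing: str, duplicate: str, choice: str
) -> dict[str, list[str]]:
    """Apply "merge" or "keep" to a duplicate project (hypothetical model)."""
    result = {name: list(items) for name, items in projects.items()}
    if choice == "merge":
        # Move the chats and sessions over, and remove the duplicate.
        result[existing].extend(result.pop(duplicate))
    elif choice != "keep":
        raise ValueError(f"unknown choice: {choice}")
    return result


projects = {"Northwind": ["kickoff"], "Northwind (1)": ["pricing"]}
merged = resolve_duplicate(projects, "Northwind", "Northwind (1)", "merge")
print(merged)  # {'Northwind': ['kickoff', 'pricing']}
```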

A merge handles the rest of the duplicate as follows:

* **Folders**: folders that you attached to the duplicate move too, if they're outside the **Projects** folder of your [Claude files folder](/docs/third-party/claude-desktop/data-storage#data-shared-with-standard-claude-desktop).
* **Instructions**: the imported project's instructions are shown in your existing project for you to review and accept. In Claude Desktop 20.10192.0 or later, this also happens if your existing project has instructions of its own. Claude keeps following your project's own instructions, and follows the imported ones only after you accept them. To accept them, go to the notice on the project's page and click **Use as is**, or click **Review instructions** to edit and save them. Until then, a project that has a [project chat](/docs/third-party/claude-desktop/data-storage#project-chats) opens without its project chat. Before Claude Desktop 20.10192.0, if your existing project has instructions of its own, the merge deletes the imported ones.
* **Memory**: the merge copies the duplicate's [memory notes](/docs/third-party/claude-desktop/data-storage#project-memory) into your existing project, where new tasks and scheduled tasks use them right away. If both projects have a note with the same file name, your existing project keeps its own note. In Claude Desktop 20.12914.0 or later, the duplicate's note comes over too, under a new name such as `contact-2.md`. On Claude Desktop versions before 6.6395.0, or when the disk is nearly full, the merge doesn't copy the notes. Notes that the merge doesn't copy stay on the computer, but the app doesn't show them. Ask your administrator to restore them.
* **Files**: the files that the import brought for the duplicate stay in its folder, which is in `~/Claude/Projects` by default. The folder has the project's name, plus a number such as `(1)` if a folder with that name already existed. In Claude Desktop 20.10192.0 or later, the merge adds that folder to your existing project if the folder holds files. Earlier versions don't add the folder. To add it yourself, open [your existing project's page](#open-the-page-of-a-project). Next to **Folder**, click **Add**, and select the duplicate's folder under **Recent**. If the menu shows **Choose a folder** in place of **Recent**, select **Choose a folder** first. If the menu doesn't list the duplicate's folder, select **Choose a different folder**. In Claude Desktop 20.3155.0 or later, if you added files to the duplicate yourself under **Files** on its page, the folder with those files does move to your existing project.
* **Later imports**: later imports from the same source go into the existing project as well, except from a folder you added, where Claude Desktop asks again. For a [Claude Desktop export](/docs/third-party/claude-desktop/move-to-new-device#move-data-with-an-export), Claude Desktop also asks again unless you click **Import as my own** each time. After a merge, later imports don't bring files for the duplicate.
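
The **Memory** rules depend on the version, so here is a sketch of them. The version thresholds and the `contact-2.md` example come from the list above. The sketch takes the new names as an input, and the function name is hypothetical.

```python
def merge_notes(
    existing: dict[str, str],
    duplicate: dict[str, str],
    new_names: dict[str, str],
    version: tuple[int, int, int],
    disk_nearly_full: bool = False,
) -> dict[str, str]:
    """Return the existing project's notes after a merge (hypothetical model)."""
    merged = dict(existing)
    if version < (6, 6395, 0) or disk_nearly_full:
        return merged  # no notes are copied
    for name, text in duplicate.items():
        if name not in existing:
            merged[name] = text
        elif version >= (20, 12914, 0):
            # Same file name: keep your note, and add the other under a new name.
            merged[new_names[name]] = text
    return merged


notes = merge_notes(
    {"contact.md": "mine"},
    {"contact.md": "imported"},
    {"contact.md": "contact-2.md"},
    (20, 12914, 0),
)
print(notes)  # {'contact.md': 'mine', 'contact-2.md': 'imported'}
```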

## Automatic import of earlier third-party sessions

Claude Desktop can automatically copy the chats, tasks, and Code sessions it stored on this computer under an earlier third-party configuration into your current history. In an organization managed from the [Enterprise Admin Console](/docs/third-party/claude-desktop/admin-console), whether this automatic copy is on by default [depends on the inference provider](/docs/third-party/claude-desktop/admin-console-migration#what-automatic-import-does), and your administrator can change that. In any other deployment, it runs only if your administrator turns it on.

The copy runs once on each computer, in the background shortly after the app starts, and the sessions then appear in the sidebar. Your original sessions stay where they were, and sessions you already imported under the new configuration are skipped.
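
Whether the copy runs at a given start can be sketched as follows. The function and parameter names are hypothetical and don't correspond to configuration keys.

```python
from typing import Optional


def runs_automatic_copy(
    managed_by_console: bool,
    on_by_default_for_provider: bool,
    admin_setting: Optional[bool],
    already_ran_here: bool,
) -> bool:
    """Say whether the session copy starts (hypothetical model)."""
    if already_ran_here:
        return False  # once on each computer
    if admin_setting is not None:
        return admin_setting  # an explicit choice overrides the default
    # No explicit choice: only console-managed organizations can default to on.
    return managed_by_console and on_by_default_for_provider


print(runs_automatic_copy(True, True, None, False))  # True
print(runs_automatic_copy(False, True, None, False))  # False
```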

Use the [import wizard](#open-the-import-wizard) for your claude.ai conversations and projects, and for any local sessions the automatic copy left out.

### What to check after the automatic copy

Along with the sessions, Claude Desktop 5.11492.0 or later brings your projects, live artifacts, and the other items under [What is migrated](/docs/third-party/claude-desktop/admin-console-migration#what-is-migrated). [Earlier versions bring less](#if-the-automatic-copy-ran-on-an-earlier-version). Check these items:

* **Projects**: in Claude Desktop 20.12914.0 or later, new tasks use the instructions of a copied project right away, unless the project was already on this computer. On an earlier version, or for a project that an earlier version copied, new tasks don't use the instructions until you accept them. A project's links aren't copied, so add them again.
* **Memory and instructions**: the copy brings your memory, unless you paused it, and your global instructions. New tasks use them right away. Instructions you already set under the new configuration are kept.
* **Scheduled tasks**: each stays on or off as it was. If you had already made a scheduled task under the new configuration, your earlier tasks in the same tab (Claude or Code) can arrive turned off instead. Turn on the ones that you still need. Each task arrives set to **Default model**, so set the model again. A task that ran on **Auto** or in bypass permissions mode arrives on **Auto** if the app offers that mode. Any other task arrives without its permission mode, and until you set the mode again, a run waits for you each time it needs an approval.
* **Uploaded plugins**: the copy brings plugins you uploaded, unless your administrator has turned off plugin uploads ([`userPluginUploadsEnabled`](/docs/third-party/claude-desktop/configuration#userpluginuploadsenabled)). Each stays on or off as it was.
* **Your organization's optional plugins**: the ones you had turned on are turned on again, if they come from your organization's plugins directory or from a marketplace hosted at the address of its gateway or bootstrap server. With Claude Desktop 2.42304.0 or later, plugins from other marketplaces, such as a git repository, are turned on again too, if your administrator offers the marketplace from the same repository or URL as before.
* **Designs and slide decks**: with Claude Desktop 7.37095.0 or later, the copy brings the [designs and decks](/docs/third-party/claude-desktop/design-and-slides) you made. They appear under **Artifacts** if your administrator has turned on Design and Slides. On a computer where the copy already ran, the app brings them the first time it starts on 7.37095.0 or later, if the automatic copy is still on.
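
The permission rule for scheduled tasks can be sketched as a small mapping. The function name and mode strings are hypothetical. The sketch assumes that an **Auto** or bypass task also arrives without a mode when the app doesn't offer **Auto**.

```python
from typing import Optional


def copied_permission_mode(earlier_mode: str, auto_offered: bool) -> Optional[str]:
    """Return the mode a copied scheduled task arrives with (hypothetical model)."""
    if earlier_mode in ("auto", "bypass") and auto_offered:
        return "auto"
    # None: no mode, so a run waits for you at each approval.
    # Assumption: this also covers auto and bypass tasks when Auto isn't offered.
    return None


print(copied_permission_mode("bypass", auto_offered=True))  # auto
print(copied_permission_mode("other", auto_offered=True))  # None
```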

The copy doesn't bring connector sign-ins, files you attached to Code sessions, or **Always allow** choices. It also doesn't bring app preferences such as the model, per-tool permissions, and notifications. With Claude Desktop 20.12914.0 or later, tools and connectors that you turned off stay off, and tools that you set to ask keep that setting, unless the connector has another name in your organization's configuration. Set everything else up again as you need it, along with the items under [What is not migrated](/docs/third-party/claude-desktop/admin-console-migration#what-is-not-migrated).

### Remove the automatic copy

The copy is listed under **Import history** in **Settings > Import & export**, where the **Remove** button deletes the copied sessions and the projects copied with them. The app doesn't copy them again later. In Claude Desktop 20.24353.0 or later, **Remove** deletes a project's memory notes with the project, and keeps a project in which you started a chat, a task, or a Code session.

Copied scheduled tasks, live artifacts, designs, and slide decks stay. A scheduled task in the Claude tab that belonged to a removed project keeps running without that project's description and memory, and the task's page has an **Unlink** button.

### If the automatic copy ran on an earlier version

If the copy ran on a Claude Desktop version before 5.11492.0, it left out some items or brought them differently. An update doesn't change what already arrived, but it can [bring some of the missing items](/docs/third-party/claude-desktop/admin-console-migration#devices-that-migrated-on-an-earlier-release).
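
Version numbers such as 5.1231.0 and 5.11492.0 are easy to misorder. Assuming that the three parts compare as whole numbers from left to right, this sketch checks a version against the threshold. The helper names are hypothetical.

```python
def parse_version(text: str) -> tuple[int, ...]:
    # Assumption: dot-separated whole numbers, compared left to right.
    return tuple(int(part) for part in text.split("."))


def is_before(version: str, threshold: str) -> bool:
    return parse_version(version) < parse_version(threshold)


print(is_before("5.1231.0", "5.11492.0"))  # True, because 1231 < 11492
print("5.1231.0" < "5.11492.0")  # False, because text compares character by character
```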

> [accordion] Items to check
>
> * **Items that never arrived**: the first time the app starts on 5.1231.0 or later, it brings the sidebar pins of your projects and custom groups of your sessions. If the automatic copy is still on, the app also brings earlier versions of your live artifacts and, if you had no earlier sessions, your projects, scheduled tasks, and instructions.
> * **Project descriptions**: if a description is missing, enter it again on the project's page.
> * **Folders**: if a task's folder isn't connected, connect it again. If a project's folder is empty, [add the original folder again](#add-the-original-folder-to-a-copied-project).
> * **Projects and scheduled tasks that appear twice**: archive the projects and delete the scheduled tasks that you don't need.
> * **Permission mode of scheduled tasks**: set the mode again. Until you do, every task waits for your approvals.
> * **Files you attached to sessions**: attach them again.
> * **Data that you had imported from a Claude Desktop export or a folder**: if the automatic copy is still on, Claude Desktop 5.11492.0 or later brings the projects and scheduled tasks of an export that you imported with **Import as my own**. The tasks arrive turned off, so turn on the tasks you want. For sessions that are still missing, use [step 2 of the import wizard](#step-2-local-tasks-and-code-sessions).

> [accordion] Add the original folder to a copied project
>
> To check a copied project, open [the copied project's page](#open-the-page-of-a-project) and click the **Folder** row. In the **Folder** dialog, click the project's folder to expand it. If the folder shows **Empty folder**, the copy didn't keep the original folder. The original folder and its files stay where they were. Close the dialog, then add the original folder once for each copied project whose folder shows **Empty folder**.
>
> 1. Open [the copied project's page](#open-the-page-of-a-project).
> 2. Next to **Folder**, click **Add**, then select **Choose a different folder**. If the menu shows **Choose a folder** instead, select that first. In the folder dialog, select the project's original folder.
> 3. Click the **Folder** row. The **Folder** dialog lists both folders, which can have the same name. Click each folder to expand it. Click the **x** on the row of the one that shows **Empty folder**.
>
> New tasks in the project now work in the original folder. Sessions that were copied with the project still use the empty folder. Start a new task to work with your files.

## Move your data to another device

To take your work to a new device, follow [Move to a new device](/docs/third-party/claude-desktop/move-to-new-device):

* **On the old device**: check [what an export moves](/docs/third-party/claude-desktop/move-to-new-device#what-a-claude-desktop-export-moves), then [export your data](/docs/third-party/claude-desktop/move-to-new-device#export-your-data-from-the-old-device).
* **On the new device**: [import your data](/docs/third-party/claude-desktop/move-to-new-device#import-your-data-on-the-new-device), [turn on plugins, skills, and scheduled tasks](/docs/third-party/claude-desktop/move-to-new-device#turn-on-imported-plugins-skills-and-scheduled-tasks), and [set up local MCP servers](/docs/third-party/claude-desktop/move-to-new-device#set-up-imported-local-mcp-servers).
* **If the move goes wrong**: [find the message or problem](/docs/third-party/claude-desktop/move-to-new-device#problems-when-you-move-to-another-device), or [get files that an earlier export left out](/docs/third-party/claude-desktop/move-to-new-device#get-files-that-an-earlier-export-left-out).

## Troubleshoot an import or export

For an export file from another device, see [Problems when you move to another device](/docs/third-party/claude-desktop/move-to-new-device#problems-when-you-move-to-another-device).

Claude Desktop runs each claude.ai import through the Claude CLI binary, the [helper program](/docs/third-party/claude-desktop/installation-troubleshooting#endpoint-security-software) that also runs your conversations. Unless your organization deploys the [offline installer](/docs/third-party/claude-desktop/offline-installation), Claude Desktop downloads the version of the binary that it needs, separately from the app, when you start a new conversation or task. If this computer doesn't have that version when you click **Import**, Claude Desktop 4.23118.0 or later tries to download it first, and the wizard shows **Downloading the program that converts your chats…** while you wait.

### The import can’t start until a one-time download finishes

The wizard shows this message when this computer has no version of the Claude CLI binary that can import a claude.ai export, and the download isn't finished. If you sign in to fetch the export, the message can appear right after you click **Fetch export**, under **Couldn’t fetch your export**. Wait a few minutes, then run the import again. A download in progress continues after the message appears, and running the import again retries a download that failed.

If the message comes back, ask your administrator to follow [Workspace or Claude CLI fails to download](/docs/third-party/claude-desktop/installation-troubleshooting#workspace-or-claude-cli-fails-to-download) and to leave any earlier version of the binary in place.

### Import failed with a code under the message

When an import fails and the wizard has no specific message for the cause, it shows a code, such as `IMPORTER_EXIT`, with **Import failed**, **Your claude.ai export didn’t import**, or **Couldn’t import this export**. If you can import only by signing in, the message asks you to sign in and fetch the export again. Your claude.ai export can still be valid.

1. If you import with **Choose file…**, use each `.zip` file as you downloaded it, not renamed or compressed again. On Windows, keep each file's full path under 260 characters, for example by moving it to your Downloads folder.
2. If you signed in to fetch the export and the wizard still shows **Import**, click it again without closing the wizard. Closing the wizard deletes the fetched export, and there's a limit on how often you can fetch one. Otherwise, run the import again from **Settings > Import & export**.
3. If the import still fails, go to **Help > Troubleshooting > Generate Diagnostic Report** before you quit Claude Desktop, and click **Export to file**. Review [what the report contains](/docs/third-party/claude-desktop/installation-troubleshooting#generate-a-diagnostic-report), then send your administrator the report's `.zip` file and the code, if the wizard shows one. Your administrator can pass them to your Anthropic representative.
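
To check the Windows path limit from step 1, you can count the characters in each file's full path. This is a minimal sketch, and the helper name and example paths are hypothetical.

```python
PATH_LIMIT = 260  # each full path must stay under this many characters


def paths_too_long(full_paths: list[str]) -> list[str]:
    """Return the paths to shorten. Assumption: each one is already a full path."""
    return [path for path in full_paths if len(path) >= PATH_LIMIT]


# Hypothetical example paths.
short_path = r"C:\Users\example\Downloads\export.zip"
long_path = "C:\\" + "nested\\" * 40 + "export.zip"

for path in paths_too_long([short_path, long_path]):
    print(f"Move this file ({len(path)} characters): {path}")
```

Move any file that the check lists to a shallower folder, and keep its name as it is.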

### That doesn’t look like a claude.ai export

Choose the `.zip` file of your [claude.ai export](#step-1-claude-ai-chats-and-projects) as you downloaded it. If the export came as more than one `.zip` file, choose all of them together.
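
To rule out a damaged download, you can test each file without changing it. This sketch checks only the zip container, not whether the contents are a valid claude.ai export. The helper and file names are hypothetical.

```python
import tempfile
import zipfile
import zlib
from pathlib import Path


def check_archive(path: Path) -> str:
    """Give a read-only verdict on a downloaded .zip file."""
    if not zipfile.is_zipfile(path):
        return "not a zip file"
    try:
        with zipfile.ZipFile(path) as archive:
            bad_entry = archive.testzip()  # first entry that fails its check, or None
    except (zipfile.BadZipFile, zlib.error):
        return "damaged"
    if bad_entry is not None:
        return "damaged"
    return "zip looks intact"


with tempfile.TemporaryDirectory() as tmp:
    sample = Path(tmp) / "sample.zip"  # hypothetical stand-in for an export
    with zipfile.ZipFile(sample, "w") as archive:
        archive.writestr("placeholder.txt", "hello")
    verdict = check_archive(sample)

print(verdict)  # zip looks intact
```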

On Claude Desktop versions before 4.23118.0, the message can also appear after you click **Import** on the **Review** step, and your claude.ai export can still be valid. [Have the app download the current Claude CLI binary](#importing-a-claude-ai-export-needs-a-newer-version-of-this-app), then import the export again. If you got the export by signing in, fetch it again first, because closing the wizard deletes it.

### Importing a claude.ai export needs a newer version of this app

Only Claude Desktop versions before 4.23118.0 show this message, and you don't need to update or reinstall the app. Close the wizard, send any message in a new conversation or task, and wait for Claude's reply. The reply can be slow while Claude Desktop downloads the current version of the Claude CLI binary. Then open the import wizard again.

If the message is still there, ask your administrator to follow [Workspace or Claude CLI fails to download](/docs/third-party/claude-desktop/installation-troubleshooting#workspace-or-claude-cli-fails-to-download) and to leave the earlier version of the binary in place, because your conversations run on it until the download succeeds.