# In-app configuration
Source: https://claude.com/docs/third-party/claude-desktop/in-app-configuration

Build, test, and export a Claude Desktop on 3P configuration from inside the app, with validation and per-provider guidance

The in-app configuration window is the recommended way to configure Claude Desktop for third-party inference. It validates values as you enter them, shows exactly which fields your inference provider requires, and computes the network egress allowlist for your settings. The **Test connection** button sends a test request to your endpoint. The exceptions are [some credential kinds of the **Vertex AI** provider](/docs/third-party/claude-desktop/vertex#check-the-connection-to-google-cloud) and [in-app Google sign-in for Claude Models on Google Cloud (Anthropic managed)](/docs/third-party/claude-desktop/google-cloud-anthropic-managed#configure-the-app). In those cases, check the connection by sending a message.

## Open the configuration window

On macOS, use the menu bar. On Windows and Linux, use the application menu (☰) in the top-left corner of the sign-in screen. Go to **Help → Troubleshooting → Enable Developer Mode**, then **Developer → Configure Third-Party Inference…**.

After Claude Desktop starts with a configuration that you applied, you can reopen the window in either of these ways:

* **Account menu**: open your account menu at the bottom of the sidebar and click **Setup**. The menu lists **Setup** unless a managed profile or a bootstrap server supplies the configuration.
* **Developer menu**: go to **Developer → Configure Third-Party Inference…**. If the **Developer** menu is gone, go to **Help → Troubleshooting → Enable Developer Mode** again. Developer Mode then stays on.

If the configuration sets [`developerModeEnabled`](/docs/third-party/claude-desktop/configuration#developermodeenabled) to `false`, neither the **Enable Developer Mode** item nor the **Developer** menu appears.
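
The rules above can be sketched as a small check that lists which routes a user can expect to have. The function `reopen_routes` and its `supplied_externally` parameter are hypothetical, and the sketch reads `developerModeEnabled` as a boolean under `workspace` in the JSON configuration.

```python
def reopen_routes(config: dict, supplied_externally: bool) -> list[str]:
    """Hypothetical helper: list the menu routes that reopen the window.

    supplied_externally is True when a managed profile or a bootstrap
    server supplies the configuration.
    """
    routes = []
    # The account menu lists Setup only when the configuration is not supplied externally.
    if not supplied_externally:
        routes.append("Account menu")
    # developerModeEnabled is a boolean under "workspace", and setting it
    # to false removes the Developer menu route.
    if config.get("workspace", {}).get("developerModeEnabled") is not False:
        routes.append("Developer menu")
    return routes


print(reopen_routes({}, supplied_externally=True))  # ['Developer menu']
```

Under these rules, an externally supplied configuration that also sets `developerModeEnabled` to `false` leaves neither route available.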

To turn Developer Mode off again, go to **Developer → Open Developer Config File**. In the file that opens, change `"allowDevTools": true` to `"allowDevTools": false` and save it, or delete the file. Then quit and reopen Claude Desktop. The **Developer** menu is gone on the next launch.
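
A minimal sketch of the same edit as a script, assuming the developer config file is plain JSON with `allowDevTools` as a top-level key. The function `disable_dev_tools` is hypothetical, and the caller supplies the path of the file that **Open Developer Config File** opens.

```python
import json
from pathlib import Path


def disable_dev_tools(path: Path) -> dict:
    """Hypothetical helper: set allowDevTools to false and keep other keys."""
    # Assumption: the file is a JSON object with allowDevTools at the top level.
    settings = json.loads(path.read_text(encoding="utf-8"))
    settings["allowDevTools"] = False
    path.write_text(json.dumps(settings, indent=2) + "\n", encoding="utf-8")
    return settings
```

Rewriting the one key instead of deleting the file keeps any other settings the file holds.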

![Claude Desktop in-app configuration window with the sidebar of setting groups on the left and the Connection form on the right.](https://mintcdn.com/claude-ai/kVj7_7KF4fI3bEAn/images/third-party/in-app-configuration-window.png?fit=max\&auto=format\&n=kVj7_7KF4fI3bEAn\&q=85\&s=c3f15a85dea85082bc6dbc9459e6a974)

The in-app configuration window, showing the Connection section for a gateway provider.

The sidebar groups settings the same way the [configuration reference](/docs/third-party/claude-desktop/configuration) does. Fill in **Connection** first, then work down through the sections your deployment needs.

## Apply locally or export for a fleet

Use **Apply Changes** to write the configuration to this device only and relaunch into it. This is the [single-machine setup](/docs/third-party/claude-desktop/installation#single-machine-setup) path for evaluation and pilots.

Use the **Export** menu to generate deployment artifacts for a fleet:

| Export option | Use with |
| - | - |
| `.mobileconfig` profile | Jamf or any macOS MDM |
| `.reg` policy file | Intune, Group Policy, or any Windows MDM |
| ADMX template (`.zip`) | Intune or Group Policy. The template is schema-only; you enter values in the management console |
| Profile Manifest (`.plist`) | A profile editor such as iMazing Profile Editor or ProfileCreator. The template is schema-only; you enter values in the editor to build the profile that your MDM installs |
| JSON config | The [Linux configuration file](/docs/third-party/claude-desktop/configuration-format#the-linux-configuration-file), the response body for a [bootstrap server](/docs/third-party/claude-desktop/bootstrap), a file to import into the [Enterprise Admin Console](/docs/third-party/claude-desktop/admin-console-migration#start-from-an-existing-configuration-file), or a file that a user loads with **Import configuration…** on a device without MDM |
| Firewall allowlist (`.txt`) | Your firewall or network team |

See [Deploy with MDM](/docs/third-party/claude-desktop/mdm) or [Deploy with a bootstrap server](/docs/third-party/claude-desktop/bootstrap) to distribute what you exported.
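
After your network team applies the firewall allowlist, a rough reachability check from a pilot device can show which entries are still blocked. This sketch takes entries that you copy from the `.txt` file and uses TCP port 443 unless an entry appears as `host:port`, which is how the exported list shows a configured URL that names another port. The function names and the `.example` hosts are hypothetical.

```python
import socket


def split_entry(entry: str) -> tuple[str, int]:
    """Hypothetical helper: return the host and port for one allowlist entry."""
    host, _, port = entry.partition(":")
    # Use port 443 unless the entry is written as host:port.
    return host, int(port) if port else 443


def unreachable_hosts(entries: list[str], timeout: float = 5.0) -> list[str]:
    """Hypothetical helper: return entries that refuse or time out a TCP connection."""
    failed = []
    for entry in entries:
        try:
            # Open a TCP connection and close it at once.
            with socket.create_connection(split_entry(entry), timeout=timeout):
                pass
        except OSError:  # Covers DNS failures, refusals, and timeouts.
            failed.append(entry)
    return failed


sample = ["gateway.example", "otlp.example:4318"]
print([split_entry(entry) for entry in sample])  # [('gateway.example', 443), ('otlp.example', 4318)]
```

The check opens direct TCP connections, so it doesn't exercise an HTTP proxy or TLS inspection on the path.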

When a managed profile on the device sets any key other than [app-behavior keys](/docs/third-party/claude-desktop/mdm#update-keys-and-managed-precedence), the configuration window opens in read-only mode and shows the deployed values. Its **Export** menu offers **JSON config (redacted)**, a file to [import into the Enterprise Admin Console](/docs/third-party/claude-desktop/admin-console-migration#start-from-an-existing-configuration-file). This option requires Claude Desktop 4.23118.0 or later. To author a new configuration, use a device without such a profile.
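
The read-only rule and the version requirement can be sketched as two checks. The function names and the example key names are hypothetical, the caller supplies the app-behavior keys from the linked list, and version strings are assumed to be dot-separated integers.

```python
REDACTED_EXPORT_MIN_VERSION = (4, 23118, 0)


def parse_version(version: str) -> tuple[int, ...]:
    """Assumption: versions are dot-separated integers, such as 4.23118.0."""
    return tuple(int(part) for part in version.split("."))


def is_read_only(managed_keys: set[str], app_behavior_keys: set[str]) -> bool:
    """Hypothetical helper: True when the profile sets any non-app-behavior key."""
    return bool(managed_keys - app_behavior_keys)


def offers_redacted_export(
    managed_keys: set[str], app_behavior_keys: set[str], version: str
) -> bool:
    """Hypothetical helper: read-only window on a new enough release."""
    new_enough = parse_version(version) >= REDACTED_EXPORT_MIN_VERSION
    return is_read_only(managed_keys, app_behavior_keys) and new_enough


# Placeholder key names, not real configuration keys.
print(offers_redacted_export({"keyA", "keyB"}, {"keyA"}, "4.4212.0"))  # False
```

Comparing integer tuples matters here: as plain strings, `"4.4212.0"` sorts after `"4.23118.0"`, even though it is the older release.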

### Set up a device without MDM

Export **JSON config** and send the file to the user. In the [configuration window](#open-the-configuration-window) on their device, the user opens the configuration picker at the top right, chooses **Import configuration…**, selects the file, clicks **Apply Changes**, and then clicks **Relaunch now**. The exported file holds your API key in plain text, so protect it as you would the key itself.
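
One possible precaution on macOS or Linux is to confirm that the export parses and restrict it to its owner while it sits on disk. The function `lock_down_export` is hypothetical, and the caller supplies the path where the export was saved.

```python
import json
import os
import stat
from pathlib import Path


def lock_down_export(path: Path) -> int:
    """Hypothetical helper: check the export is JSON, then limit it to its owner."""
    # Raises json.JSONDecodeError if the file is truncated or not JSON.
    json.loads(path.read_text(encoding="utf-8"))
    # Owner read and write only (0o600). Assumes POSIX permissions.
    os.chmod(path, stat.S_IRUSR | stat.S_IWUSR)
    return stat.S_IMODE(path.stat().st_mode)
```

On Windows, `os.chmod` only sets the read-only flag, so this sketch doesn't restrict access there. File permissions also don't protect the key while the file is in transit.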

> [!WARNING]
>
> Don't set up another device or user account by copying files from the `configLibrary/` directory, for example in a setup script, a disk image, or a profile template. Where the app can use the device's secure storage, the API key in those files is encrypted for the OS user account that saved it. On another device or account, the app then shows the banner **Claude can’t read your saved key** and starts no sessions until the user enters the key and restarts the app. Before Claude Desktop 4.4212.0, the files held the key unencrypted. See [Unreadable saved API keys](/docs/third-party/claude-desktop/data-storage#unreadable-saved-api-keys).
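
A build step can catch an accidental copy before an image or profile template ships. This sketch searches a staging tree for any directory named `configLibrary`; the function names are hypothetical, and the caller supplies the root of the tree.

```python
from pathlib import Path


def find_config_libraries(root: Path) -> list[Path]:
    """Hypothetical helper: return every configLibrary directory under root."""
    return sorted(p for p in root.rglob("configLibrary") if p.is_dir())


def check_template(root: Path) -> None:
    """Hypothetical helper: raise if the staging tree holds a copied configLibrary."""
    found = find_config_libraries(root)
    if found:
        listing = ", ".join(str(p) for p in found)
        raise RuntimeError(f"Remove copied configLibrary directories: {listing}")
```

Matching on the directory name avoids assuming an install path, but it misses files that a setup script copies out of the directory under another name.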