# Installation and setup
Source: https://claude.com/docs/third-party/claude-desktop/installation

Check that your devices can run Claude Desktop on 3P, choose how to deliver the configuration, install the app, and verify the deployment.

Claude Desktop on third-party (3P) is the standard Claude Desktop application plus a managed configuration that activates third-party inference mode. To roll it out, [check your devices](#system-requirements), [choose how to deliver the configuration](#choose-a-configuration-delivery-model), [install the app](#install-the-app), and [verify the deployment](#verifying-the-deployment). To try it first, [set up a single machine](#single-machine-setup).

## System requirements

In a [task](/docs/third-party/claude-desktop/unified-claude#what-users-see-with-unified-claude), Claude works with files and tools on the user's device. To run tasks with all their tools, Claude Desktop on 3P needs a device that meets these requirements:

| Requirement | macOS | Windows | Linux (beta) |
| - | - | - | - |
| Operating system | macOS 14 (Sonoma) or later | Windows 10 build 19041 (version 2004) or later, including Windows 11 | Ubuntu 22.04 or later, or Debian 12 or later |
| CPU architecture | Apple silicon or Intel (x64) | x64 or Arm64 | x64 or Arm64 |
| Installer | `.dmg` or `.pkg` | `.msix` | `.deb` |
| Memory | 8 GB minimum, 16 GB recommended | 8 GB minimum, 16 GB recommended | 8 GB minimum, 16 GB recommended |
| Recommended free disk space | 20 GB or more | 20 GB or more | 25 GB or more |

Claude Desktop runs a virtual machine on the device for tasks, so leave room for it:

* **Memory**: the virtual machine uses up to 4 GB while it runs. On a device with 8 GB or less, the virtual machine can start, but tasks can run slowly.
* **Disk space**: leave the space free on the drive that holds the [application-data directory](/docs/third-party/claude-desktop/data-storage#where-data-lives). With less than about 16 GB free, the app can refuse to download the virtual machine. In Claude Desktop 19.9903.0 and later, [`workspaceVmDiskSizeGB`](/docs/third-party/claude-desktop/configuration#workspacevmdisksizegb) sets the size of the disk that holds each user's working files for tasks, from 10 GB (the default) to 100 GB. Use the key's earlier name, `coworkVmDiskSizeGB`, on a [Claude apps gateway](https://code.claude.com/docs/en/claude-apps-gateway) and in versions before Claude Desktop 19.28495.0. If you raise the size, add the increase to the recommended free disk space.
* **Page file (Windows)**: make sure that memory and the page file together have at least 4 GB free when the virtual machine starts. The [readiness check](#check-device-readiness) warns when less is free. To free more, close other apps or increase the size of the page file.
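As a planning aid, this minimal sketch applies the disk-space arithmetic and the key-name rules above. The function names and platform labels are hypothetical, and the sketch assumes one user per device.

```python
from typing import Optional

# Recommended free disk space in GB, from the requirements table.
BASE_FREE_DISK_GB = {"macos": 20, "windows": 20, "linux": 25}
DEFAULT_VM_DISK_GB = 10
MAX_VM_DISK_GB = 100


def parse_version(version: str) -> tuple:
    """Turn '19.9903.0' into (19, 9903, 0) so versions compare numerically."""
    return tuple(int(part) for part in version.split("."))


def recommended_free_disk_gb(platform: str, vm_disk_gb: int = DEFAULT_VM_DISK_GB) -> int:
    """Hypothetical helper: the base recommendation plus any disk-size increase.

    Assumption: one user per device, so the increase is counted once.
    """
    if not DEFAULT_VM_DISK_GB <= vm_disk_gb <= MAX_VM_DISK_GB:
        raise ValueError("disk size must be between 10 and 100 GB")
    return BASE_FREE_DISK_GB[platform] + (vm_disk_gb - DEFAULT_VM_DISK_GB)


def disk_size_key(version: str, apps_gateway: bool) -> Optional[str]:
    """Hypothetical helper: the key name to set, or None if the version predates it."""
    v = parse_version(version)
    if v < (19, 9903, 0):
        return None
    if apps_gateway or v < (19, 28495, 0):
        return "coworkVmDiskSizeGB"
    return "workspaceVmDiskSizeGB"


print(recommended_free_disk_gb("linux", 40))  # 55
print(disk_size_key("19.10000.0", apps_gateway=False))  # coworkVmDiskSizeGB
```

The sketch compares versions as numbers because, as text, `19.10000.0` would sort before `19.9903.0`.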

The virtual machine also requires working hardware virtualization and, on Windows, the Virtual Machine Platform optional feature. The [readiness check](#check-device-readiness) verifies both, along with the macOS and Windows requirements above.

On Linux, the virtual machine also needs the packages and device access listed under [the Linux requirements](https://code.claude.com/docs/en/desktop-linux#cowork-requirements). The readiness check verifies these and the CPU architecture, but not the distribution or its version.

### Tasks without the virtual machine

In Claude Desktop 20.3155.0 or later, users can also run tasks on a device that can't run Claude's virtual machine. Tasks on such a device have these limits:

* **Shell commands**: Claude can't run shell commands in a task.
* **File formats**: Claude can't create Word, Excel, PowerPoint, or PDF files in a task, and writes Markdown, HTML, or CSV files instead.

In Claude Desktop 20.10192.0 or later, these limits also apply to tasks on a Windows device with the [legacy `.exe` install](#prepare-windows-devices), because that install leaves out the virtual machine. Before Claude Desktop 20.10192.0, a device with that install can't run tasks.

On some Windows devices, the app can't tell that the virtual machine won't run until it fails to start, for example because virtualization is off in the firmware or because a [security policy blocks it](/docs/third-party/claude-desktop/installation-troubleshooting#windows-security-policy-blocks-the-workspace). On these devices, tasks start in every version, but the shell commands that Claude runs in them fail.

On other devices that can't run the virtual machine, no tasks run before Claude Desktop 20.3155.0. In those versions, with [Unified Claude](/docs/third-party/claude-desktop/unified-claude) on, a message sent from the home screen starts a Chat conversation instead. After the device updates to 20.3155.0 or later, [scheduled tasks](/docs/third-party/claude-desktop/scheduled-tasks) that a user already has on it start to run at their next scheduled time. The app skips the runs that the tasks missed before the update, and turns off any one-time task whose time has passed.
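The outcome depends on both the app version and the reason the virtual machine is unavailable. This sketch restates the cases in this section as one lookup. The function name, device labels, and result strings are hypothetical, not values that the app reports.

```python
def task_behavior(version: str, device: str) -> str:
    """Hypothetical summary of how tasks behave for a version and device state."""
    # Compare versions as numbers: 20.10192.0 is later than 20.3155.0.
    v = tuple(int(part) for part in version.split("."))
    if device == "vm_runs":
        return "all tools"
    if device == "vm_fails_at_start":
        # Some Windows devices: the failure only shows up at start time.
        return "tasks start, shell commands fail"
    if device == "legacy_exe":
        # The legacy .exe install leaves out the virtual machine.
        return "limited tasks" if v >= (20, 10192, 0) else "no tasks"
    if device == "no_vm":
        # Any other device that can't run the virtual machine.
        return "limited tasks" if v >= (20, 3155, 0) else "no tasks"
    raise ValueError(f"unknown device state: {device}")


print(task_behavior("20.5000.0", "no_vm"))  # limited tasks
print(task_behavior("20.5000.0", "legacy_exe"))  # no tasks
```

Here, "limited tasks" stands for the shell-command and file-format limits listed in this section.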

### Prepare Windows devices

Check these on Windows devices before rollout:

* **Installer**: to let Claude run shell commands in tasks, install the `.msix` package. An install from the legacy `.exe` installer has no virtual machine, so its tasks have the limits under [Tasks without the virtual machine](#tasks-without-the-virtual-machine). [Move those devices to the `.msix` package](#deploy-to-windows-devices).
* **Apps from outside the Microsoft Store**: make sure Windows policy allows trusted app packages to install from outside the Microsoft Store. If your security baseline configures **Allow all trusted apps to install** (the `ApplicationManagement/AllowAllTrustedApps` policy), set it to enabled. Windows Developer Mode isn't required. If provisioning the `.msix` package fails with error `0x80073CFF`, check this policy.
* **Root certificates**: if Windows policy turns off automatic updates of root certificates, make sure that each device has **DigiCert Trusted Root G4** or **DigiCert Assured ID Root CA** in the computer's (Local Machine) **Trusted Root Certification Authorities** store. On a device that has neither, the installation fails with error `0x800B010A`.
* **Log on as a service**: if your organization assigns this user right through Group Policy or MDM, the policy can stop Claude's virtual machine from starting. See [Windows security policy blocks the workspace](/docs/third-party/claude-desktop/installation-troubleshooting#windows-security-policy-blocks-the-workspace).
* **Hooks**: a [hook](https://code.claude.com/docs/en/hooks) command written for Bash needs Git for Windows on the device. If your Windows devices have hooks in plugins or in Claude Code managed settings, see [Hooks on Windows devices without Git for Windows](/docs/third-party/claude-desktop/hooks#hooks-on-windows-devices-without-git-for-windows).
* **Virtual desktops**: on virtual desktop infrastructure, Windows itself runs in a virtual machine, so Claude's virtual machine starts only where the hosting platform exposes nested virtualization to the virtual machine that runs Windows. Run the [readiness check](#check-device-readiness) on one desktop in each pool. On desktops that reset when users sign out, also [keep each user's Windows profile](/docs/third-party/claude-desktop/data-storage#virtual-desktops).
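If you already collect device inventory, you can screen it against this checklist before rollout. The following is a minimal sketch that assumes your own tooling supplies the values. The `WindowsDevice` record and its field names are hypothetical.

```python
from dataclasses import dataclass, field
from typing import List, Optional, Set

# Either certificate satisfies the root-certificate check.
ACCEPTED_ROOTS = {"DigiCert Trusted Root G4", "DigiCert Assured ID Root CA"}


@dataclass
class WindowsDevice:
    """Hypothetical inventory record, filled in by your own tooling."""

    installer: str = "msix"  # "msix" or "exe"
    allow_all_trusted_apps: Optional[bool] = None  # None means not configured
    root_auto_update: bool = True
    machine_roots: Set[str] = field(default_factory=set)  # Local Machine store
    logon_as_service_managed: bool = False
    bash_hooks: bool = False
    git_for_windows: bool = False
    virtual_desktop: bool = False
    nested_virtualization: bool = False


def preflight(device: WindowsDevice) -> List[str]:
    """Return the checklist items that need attention on this device."""
    findings = []
    if device.installer != "msix":
        findings.append("installer: move to the .msix package")
    if device.allow_all_trusted_apps is False:
        findings.append("trusted apps: enable the policy (0x80073CFF)")
    if not device.root_auto_update and not device.machine_roots & ACCEPTED_ROOTS:
        findings.append("root certificates: add an accepted root (0x800B010A)")
    if device.logon_as_service_managed:
        findings.append("log on as a service: review the policy")
    if device.bash_hooks and not device.git_for_windows:
        findings.append("hooks: Bash hooks need Git for Windows")
    if device.virtual_desktop and not device.nested_virtualization:
        findings.append("virtual desktop: expose nested virtualization")
    return findings


print(preflight(WindowsDevice(root_auto_update=False)))
```

An empty list means only that the recorded values pass this checklist. It doesn't replace the readiness check.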

## Check device readiness

Before installing Claude Desktop, you can confirm that a device can run Claude's virtual machine by running the readiness check: a small standalone program that requires no installation or sign-in.

| Platform | Download |
| - | - |
| macOS | [Readiness check for macOS](https://claude.ai/api/desktop/darwin/universal/cowork-readiness-check/latest/redirect) |
| Windows (Arm) | [Readiness check for Windows arm64](https://claude.ai/api/desktop/win32/arm64/cowork-readiness-check/latest/redirect) |
| Windows (x64) | [Readiness check for Windows x64](https://claude.ai/api/desktop/win32/x64/cowork-readiness-check/latest/redirect) |
| Linux (Arm) | [Readiness check for Linux arm64](https://claude.ai/api/desktop/linux/arm64/cowork-readiness-check/latest/redirect) |
| Linux (x64) | [Readiness check for Linux x64](https://claude.ai/api/desktop/linux/x64/cowork-readiness-check/latest/redirect) |
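The links in this table differ only by operating system and architecture, so a script can pick the right one. This sketch uses a hypothetical helper and assumes that the URL pattern stays as shown in the table.

```python
import platform

# Assumption: the download URLs keep the pattern shown in the table.
URL = "https://claude.ai/api/desktop/{os}/{arch}/cowork-readiness-check/latest/redirect"
OS_NAMES = {"Windows": "win32", "Linux": "linux"}
ARCH_NAMES = {"x86_64": "x64", "amd64": "x64", "arm64": "arm64", "aarch64": "arm64"}


def readiness_check_url(system: str, machine: str) -> str:
    """Hypothetical helper: map platform.system() and platform.machine() to a link."""
    if system == "Darwin":
        # One universal download covers Apple silicon and Intel Macs.
        return URL.format(os="darwin", arch="universal")
    return URL.format(os=OS_NAMES[system], arch=ARCH_NAMES[machine.lower()])


if __name__ == "__main__":
    print(readiness_check_url(platform.system(), platform.machine()))
```

A Python build that runs under emulation might report the emulated architecture, so prefer the architecture from your device inventory when you have it.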

Open the downloaded program to run the check. A ready device reports **This computer is ready for Claude's workspace**.

On Linux, run the downloaded file in your terminal, from the folder that holds it and without `sudo`: `chmod +x cowork-readiness-check && ./cowork-readiness-check`. A ready device prints `Result: SUPPORTED`. Until the [QEMU and UEFI firmware packages](https://code.claude.com/docs/en/desktop-linux#cowork-requirements) are installed, the check prints `Result: NOT SUPPORTED`. `apt install claude-desktop` installs them by default.
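To collect the Linux result from a script, you can wrap the same steps. This minimal sketch uses hypothetical function names and looks for the `Result:` text in the check's output. It reads that text rather than the exit code.

```python
import os
import stat
import subprocess
from pathlib import Path
from typing import Optional


def parse_result(output: str) -> Optional[bool]:
    """True for SUPPORTED, False for NOT SUPPORTED, None if no result is found."""
    if "Result: NOT SUPPORTED" in output:
        return False
    if "Result: SUPPORTED" in output:
        return True
    return None


def run_check(path: Path) -> Optional[bool]:
    """Hypothetical wrapper: make the file executable, then run it without sudo."""
    if os.geteuid() == 0:
        raise PermissionError("run the readiness check without sudo")
    path = path.resolve()
    path.chmod(path.stat().st_mode | stat.S_IXUSR)  # add the owner's execute bit
    proc = subprocess.run([str(path)], cwd=path.parent, capture_output=True, text=True)
    return parse_result(proc.stdout + "\n" + proc.stderr)
```

For example, call `run_check(Path("cowork-readiness-check"))` from the folder that holds the file.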

For fleet deployments, run the check on one device of each hardware model before the broad rollout to identify unsupported models early.
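One way to organize that sampling is to pick a device per model, then hold back every device whose model hasn't passed. The inventory format, device names, and helper names in this sketch are hypothetical.

```python
from typing import Dict, List, Tuple

# Hypothetical inventory rows: (device name, hardware model).
Inventory = List[Tuple[str, str]]


def sample_per_model(inventory: Inventory) -> Dict[str, str]:
    """Pick the first listed device of each model to run the readiness check on."""
    sample: Dict[str, str] = {}
    for device, model in inventory:
        sample.setdefault(model, device)
    return sample


def hold_back(inventory: Inventory, passed: Dict[str, bool]) -> List[str]:
    """List devices whose model failed the check or has no result yet."""
    return [device for device, model in inventory if not passed.get(model, False)]


fleet = [("pc-01", "model-a"), ("pc-02", "model-b"), ("pc-03", "model-a")]
print(sample_per_model(fleet))  # {'model-a': 'pc-01', 'model-b': 'pc-02'}
print(hold_back(fleet, {"model-a": True}))  # ['pc-02']
```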

## Choose a configuration delivery model

Configuration reaches devices in one of three ways:

| | [Enterprise Admin Console](/docs/third-party/claude-desktop/admin-console) | [MDM profile](/docs/third-party/claude-desktop/mdm) | [Bootstrap server](/docs/third-party/claude-desktop/bootstrap) |
| - | - | - | - |
| What you deploy to devices | Only the app, which downloads each user's configuration when they sign in with their work account | The full configuration, exported as a `.mobileconfig` or `.reg` profile, or as the [Linux configuration file](/docs/third-party/claude-desktop/configuration-format#the-linux-configuration-file) | A minimal profile containing only the bootstrap keys (`bootstrapUrl`, optionally `bootstrapOidc` or request headers) |
| Where settings live | In the Enterprise Admin Console, which Anthropic hosts and your administrators edit in a browser | In the profile, identical for every device the profile targets | On an HTTPS endpoint you operate, which returns each user's configuration at sign-in |
| Per-user values | Permission policies per group of users | Separate profiles per device group | The server keys its response to the signed-in user |
| Changing settings | Save the change in the console. Running apps pick it up at their next check and, for most settings, ask the user to relaunch | Export and push an updated profile | Change your server's response; devices pick it up at the next fetch, with no profile push |

Choose the one that fits your organization:

* **Enterprise Admin Console**: you want to manage the configuration centrally without operating MDM profiles or a server, and your users can sign in to Claude Desktop with a Claude account tied to their work email. Anthropic stores your user list and the settings you save. Prompts still go only to your inference provider, and conversations stay on the device. For more of what Anthropic stores, see [Where your data goes](/docs/third-party/claude-desktop/admin-console-data). Contact your Anthropic representative to have an organization provisioned.
* **MDM profile**: one configuration, or a few group-scoped profiles, covers your fleet. A profile that points at your own cloud provider or gateway needs no sign-in to Anthropic.
* **Bootstrap server**: your organization doesn't use MDM, or per-user credentials or frequently changing settings would make per-group profiles unwieldy.
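These criteria can overlap, so this sketch applies them in one possible order. The function, its parameters, and the order of the checks are assumptions for illustration, not a prescribed rule.

```python
def delivery_model(
    *,
    avoid_profiles_and_server: bool,
    work_claude_accounts: bool,
    uses_mdm: bool,
    per_user_credentials: bool,
    settings_change_often: bool,
) -> str:
    """Hypothetical decision aid. Assumption: criteria are checked in this order."""
    # The console requires users who can sign in with a work-email Claude account.
    if avoid_profiles_and_server and work_claude_accounts:
        return "Enterprise Admin Console"
    # Without MDM, or when per-group profiles would be unwieldy, use a server.
    if not uses_mdm or per_user_credentials or settings_change_often:
        return "Bootstrap server"
    # One configuration, or a few group-scoped profiles, covers the fleet.
    return "MDM profile"


print(delivery_model(
    avoid_profiles_and_server=False,
    work_claude_accounts=False,
    uses_mdm=True,
    per_user_credentials=True,
    settings_change_often=False,
))  # Bootstrap server
```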

On a device that has more than one of these sources, see [Which configuration source applies on a device](/docs/third-party/claude-desktop/configuration-format#which-configuration-source-applies-on-a-device) and [Devices with a managed profile](/docs/third-party/claude-desktop/admin-console-migration#devices-with-a-managed-profile).

On the MDM and bootstrap paths, deploy the configuration before the app so that users land directly in the third-party deployment the first time they open Claude. With the Enterprise Admin Console, save a configuration in the console first, then have users install the app and sign in.

## Install the app

Download the installer for your platform:

| Platform | Installer | Download | Notes |
| - | - | - | - |
| macOS | `.dmg` | [claude.com/download](https://claude.com/download) | Drag **Claude.app** to Applications |
| macOS | `.pkg` | [Claude PKG](https://claude.ai/api/desktop/darwin/universal/pkg/latest/redirect) | Deploy with your MDM to [Macs with standard user accounts](/docs/third-party/claude-desktop/updates#update-claude-desktop-on-macs-with-standard-user-accounts) |
| Windows (x64) | `.msix` | [Claude MSIX (x64)](https://claude.ai/api/desktop/win32/x64/msix/latest/redirect) | Supports per-machine provisioning for enterprise deployment |
| Windows (Arm) | `.msix` | [Claude MSIX (arm64)](https://claude.ai/api/desktop/win32/arm64/msix/latest/redirect) | Supports per-machine provisioning for enterprise deployment |
| Linux (beta) | `.deb` | [Claude Desktop on Linux](https://code.claude.com/docs/en/desktop-linux#install) | Install with `apt` from Anthropic's repository |

> [!NOTE]
>
> If your devices can't reach `downloads.claude.ai`, see [Offline installation](/docs/third-party/claude-desktop/offline-installation). To update the offline package on Linux, see [Update the offline package on Linux](/docs/third-party/claude-desktop/offline-installation#update-the-offline-package-on-linux).

If your devices run binary-authorization or EDR software, see [Endpoint security software](/docs/third-party/claude-desktop/installation-troubleshooting#endpoint-security-software) for the programs to allow.

### Deploy to Windows devices

On Windows, installing the `.msix` package requires administrator rights. Provision the package for all users of each device:

* **Intune, with auto-update enabled**: deploy the package as a Win32 app with Anthropic's [install and detection scripts](https://downloads.claude.ai/releases/enterprise/intune/Claude-Intune-README.md), and set the app's **Install behavior** to **System**.
* **Intune, with auto-update disabled** ([`disableAutoUpdates`](/docs/third-party/claude-desktop/configuration#disableautoupdates)): deploy the package as a line-of-business app in device context, assigned to a device group.
* **Other software-distribution tools**: from the system account or an elevated PowerShell session, run `Add-AppxProvisionedPackage -Online -PackagePath <path to .msix> -SkipLicense`.

Users, including standard users, get the app after they next sign in to Windows.
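If your distribution tool launches scripts rather than PowerShell commands, it can wrap the provisioning command. This minimal sketch assumes that Python is available on the device and that the script already runs from the system account or an elevated session. The helper names and the package path are hypothetical.

```python
import subprocess
from typing import List


def provision_command(package_path: str) -> List[str]:
    """Hypothetical helper: build the PowerShell call that provisions the package."""
    # Inside a single-quoted PowerShell string, a literal quote is written twice.
    quoted = "'" + package_path.replace("'", "''") + "'"
    command = f"Add-AppxProvisionedPackage -Online -PackagePath {quoted} -SkipLicense"
    return ["powershell.exe", "-NoProfile", "-Command", command]


def provision(package_path: str) -> None:
    """Run the command. Assumption: the caller is the system account or elevated."""
    subprocess.run(provision_command(package_path), check=True)


# Hypothetical path: prints the command text without running it.
print(provision_command(r"C:\Deploy\Claude.msix")[-1])
```

Single quotes keep PowerShell from splitting the path at spaces or expanding `$` characters in it.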

On claude.com/download, the Windows download of Claude Desktop is Claude Setup (`Claude Setup.exe`), an interactive installer for a single device. On Windows devices that you manage, deploy the `.msix` package or the [offline installer](/docs/third-party/claude-desktop/offline-installation), and tell users not to run Claude Setup. Without an administrator's approval, Claude Setup can offer the legacy `.exe` install, which has no virtual machine and so [limits what Claude can do in tasks](#tasks-without-the-virtual-machine).

### Remove a legacy Windows install

Provisioning the `.msix` package leaves an existing legacy `.exe` install in place, and users who open it get only [tasks without the virtual machine](#tasks-without-the-virtual-machine). Remove it as each affected user, not from the system account or an elevated session:

1. Quit Claude Desktop.
2. In a Command Prompt, run `"%LOCALAPPDATA%\AnthropicClaude\Update.exe" --uninstall -s`.
3. After the command finishes, delete the `%LOCALAPPDATA%\AnthropicClaude` folder and the Start menu shortcut `%APPDATA%\Microsoft\Windows\Start Menu\Programs\Claude.lnk`.
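Steps 2 and 3 can be scripted to run in each user's session. This sketch assumes that Claude Desktop is already closed. The function name is hypothetical.

```python
import os
import shutil
import subprocess
from pathlib import Path


def remove_legacy_install(env=os.environ, run=subprocess.run) -> bool:
    """Hypothetical helper. Run it as the affected user, not elevated.

    Returns False if this user has no legacy install.
    """
    install_dir = Path(env["LOCALAPPDATA"]) / "AnthropicClaude"
    shortcut = (
        Path(env["APPDATA"]) / "Microsoft" / "Windows" / "Start Menu" / "Programs" / "Claude.lnk"
    )
    updater = install_dir / "Update.exe"
    if not updater.exists():
        return False
    # Waits for the uninstall command to finish before the cleanup below runs.
    run([str(updater), "--uninstall", "-s"])
    if install_dir.exists():
        shutil.rmtree(install_dir)
    shortcut.unlink(missing_ok=True)
    return True
```

The paths come from the current user's `LOCALAPPDATA` and `APPDATA` variables, so running the script from the system account would look in the wrong profile.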

## Single-machine setup

Configure a single machine directly in the app for an evaluation or a pilot, or if your organization doesn't use MDM.

1. Install Claude Desktop from [claude.com/download](https://claude.com/download). Don't install it on a device where your organization has already deployed Claude Desktop. On Windows, approve the administrator prompt, or have an administrator approve it. Without that approval, Claude [can't run shell commands in tasks](#tasks-without-the-virtual-machine).
2. Launch the app. **Do not sign in or create an Anthropic account.** From the macOS menu bar (or on Windows and Linux, the application menu ☰ in the top-left of the login screen), go to **Help → Troubleshooting → Enable Developer Mode**, then **Developer → Configure Third-Party Inference…** to open the [in-app configuration window](/docs/third-party/claude-desktop/in-app-configuration).
3. Enter the provider, endpoint, and credential values. Get them from your administrator, or follow the guide for an [LLM gateway](/docs/third-party/claude-desktop/gateway), [Amazon Bedrock](/docs/third-party/claude-desktop/bedrock), [Amazon Bedrock Mantle](/docs/third-party/claude-desktop/mantle), [Claude Platform on AWS](/docs/third-party/claude-desktop/claude-platform-on-aws), [Google Cloud's Agent Platform](/docs/third-party/claude-desktop/vertex), [Claude Models on Google Cloud (Anthropic managed)](/docs/third-party/claude-desktop/google-cloud-anthropic-managed), [Microsoft Foundry](/docs/third-party/claude-desktop/foundry), or the [Claude API](/docs/third-party/claude-desktop/claude-api).
4. Click **Apply Changes**, then click **Save & Restart**. The app relaunches, and the sign-in screen now offers the option to start in Claude Desktop on 3P with the configuration you entered.

The app writes the configuration to its local config file, and it applies only to that device and user account. You can edit it from the same window at any time. To return to standard Claude Desktop, choose the Anthropic sign-in option on the sign-in screen instead.

If your organization runs a [bootstrap server](/docs/third-party/claude-desktop/bootstrap) but doesn't use MDM, your administrator can instead supply a small configuration file containing only the bootstrap keys. Load it with **Import configuration** in the same window; the bootstrap server supplies everything else after you sign in.

When the configuration works on a single machine, roll it out to the fleet with the [delivery model you chose](#choose-a-configuration-delivery-model); on the MDM path, you can export the tested configuration as the profile you deploy.

## Verifying the deployment

On any configured device, open Claude Desktop, go to **Help → Troubleshooting → Generate Diagnostic Report**, and click **Export to file**. In the saved `.zip` file, check these files:

* **`managed-config.txt`**: shows where the configuration was read from and each key's configured or default value, with secret values redacted and anything that the app could not parse listed under `Parse errors`.
* **`provider-status.txt`**: shows whether the provider settings are complete and valid.
* **`deployment-mode.txt`**: shows whether the app is running in third-party mode. If it isn't, see [Troubleshooting](#troubleshooting).
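When you review reports from several devices, a short script can pull out these three files. This sketch matches files by name because their folder inside the `.zip` isn't specified here. The function names and the report file name are hypothetical.

```python
import zipfile
from pathlib import PurePosixPath
from typing import Dict

FILES = ("managed-config.txt", "provider-status.txt", "deployment-mode.txt")


def read_report(report) -> Dict[str, str]:
    """Return the text of each file of interest, wherever it sits in the archive."""
    found = {}
    with zipfile.ZipFile(report) as archive:
        for entry in archive.namelist():
            name = PurePosixPath(entry).name
            if name in FILES:
                found[name] = archive.read(entry).decode(errors="replace")
    return found


def print_report(report) -> None:
    """Print each file under a header, and flag any that are missing."""
    found = read_report(report)
    for name in FILES:
        print(f"=== {name} ===")
        print(found.get(name, "(not found in report)"))
```

For example, `print_report("report.zip")` prints the three files in order for you to review.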

Also confirm that the [in-app configuration window](/docs/third-party/claude-desktop/in-app-configuration) (**Developer → Configure Third-Party Inference…**) opens read-only on a managed device. If your profile deliberately sets only [app-behavior keys](/docs/third-party/claude-desktop/mdm#update-keys-and-managed-precedence), an editable window is expected.

Check for misspelled keys too:

* **macOS**: the app reads managed keys from the profile by name and silently ignores a misspelled key rather than reporting an error. A window that is still editable means no recognized key reached the app, even if your MDM shows the profile as delivered.
* **Windows**: even a misspelled value under `HKLM\SOFTWARE\Policies\Claude` counts as machine policy and locks the window, so compare each key's value in `managed-config.txt` with the value you set.
* **Linux**: a misspelled key appears under `Parse errors` in `managed-config.txt` as an unrecognized key. For what the app then does, see [Keys that an earlier version does not recognize](/docs/third-party/claude-desktop/mdm#keys-that-an-earlier-version-does-not-recognize).
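Because each platform handles a misspelled key differently, it can help to check key names before you deploy. This sketch uses fuzzy matching from Python's `difflib`. The function name is hypothetical, and the key list holds only the keys named on this page, so extend it with the keys you use.

```python
import difflib
from typing import Dict, Iterable, Optional

# Partial list: only the keys named on this page. Extend it for your deployment.
KNOWN_KEYS = [
    "bootstrapUrl",
    "bootstrapOidc",
    "disableAutoUpdates",
    "workspaceVmDiskSizeGB",
    "coworkVmDiskSizeGB",
]


def suspect_keys(keys: Iterable[str]) -> Dict[str, Optional[str]]:
    """Hypothetical check: map each unknown key to its closest known name, if any."""
    suspects = {}
    for key in keys:
        if key not in KNOWN_KEYS:
            matches = difflib.get_close_matches(key, KNOWN_KEYS, n=1)
            suspects[key] = matches[0] if matches else None
    return suspects


print(suspect_keys(["bootstrapUrl", "disableAutoUpdate"]))
# {'disableAutoUpdate': 'disableAutoUpdates'}
```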

## Troubleshooting

If installation or setup fails, find the symptom, or [generate a diagnostic report](/docs/third-party/claude-desktop/installation-troubleshooting#generate-a-diagnostic-report) for your Anthropic representative:

* [The app shows the claude.ai sign-in screen](/docs/third-party/claude-desktop/installation-troubleshooting#the-app-shows-the-claude-ai-sign-in-screen)
* [The app shows a configuration error](/docs/third-party/claude-desktop/installation-troubleshooting#the-app-shows-a-configuration-error)
* [Workspace or Claude CLI fails to download](/docs/third-party/claude-desktop/installation-troubleshooting#workspace-or-claude-cli-fails-to-download)
* [Windows security policy blocks the workspace](/docs/third-party/claude-desktop/installation-troubleshooting#windows-security-policy-blocks-the-workspace)
* [Claude keeps crashing after a new version is installed](/docs/third-party/claude-desktop/installation-troubleshooting#claude-keeps-crashing-after-a-new-version-is-installed)
* [Endpoint security software blocks chats, tasks, and Code sessions](/docs/third-party/claude-desktop/installation-troubleshooting#endpoint-security-software)

## Next steps

Follow the guide for your task:

* [Manage updates](/docs/third-party/claude-desktop/updates), including on [Macs with standard user accounts](/docs/third-party/claude-desktop/updates#update-claude-desktop-on-macs-with-standard-user-accounts)
* [Restart open apps after you install a new version](/docs/third-party/claude-desktop/updates#restart-open-apps-after-you-install-a-new-version)
* On Windows, [back up user data](/docs/third-party/claude-desktop/offline-installation#back-up-user-data-before-a-package-change) before you [replace the standard package with the offline package](/docs/third-party/claude-desktop/offline-installation#replace-the-standard-package-with-the-offline-package-on-windows)
* Use [SSH remote sessions with the offline installer](/docs/third-party/claude-desktop/offline-installation#ssh-remote-sessions-with-the-offline-installer)