# Troubleshoot installation and setup
Source: https://claude.com/docs/third-party/claude-desktop/installation-troubleshooting

Fix configuration, download, and Windows policy problems in Claude Desktop on 3P, allow it in endpoint security software, or generate a diagnostic report.

If Claude Desktop on third-party (3P) doesn't work after you [install it](/docs/third-party/claude-desktop/installation), start with the screen or message that the app shows. If the app opens normally but chats, tasks, and Code sessions fail to start, check for a [failed download](#workspace-or-claude-cli-fails-to-download) and check your [endpoint security software](#endpoint-security-software).

## Generate a diagnostic report

If installation or setup fails, generate a diagnostic report before requesting support:

1. On the affected machine, go to **Help → Troubleshooting → Generate Diagnostic Report**.
2. Click **Export to file** and choose where to save the `.zip` file.
3. Send that file to your Anthropic representative.

If Claude's window is empty, the same menu item opens the save dialog directly.

The report contains the configuration state, application logs, and environment details needed to investigate. Conversations aren't included, but log lines can quote text from a file, a message, or a tool's output, and can name items such as files, folders, chats, and tasks. The app masks details that match known patterns, such as email addresses and common access token formats. Review the files in the `.zip` file before you send it.
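One way to speed up that review is to scan the archive for lines that need a closer look. This is a minimal sketch, assuming the files in the report are UTF-8 text. The `review_report` helper and the email pattern are hypothetical and aren't the app's own masking rules.

```python
import re
import zipfile

# Assumption: a simple email pattern, not the pattern the app uses for masking.
EMAIL = re.compile(r"[\w.+-]+@[\w-]+(?:\.[\w-]+)+")


def review_report(report, terms=()):
    """Hypothetical helper: return (file, line number, line) for lines to review."""
    lowered = [term.lower() for term in terms]
    hits = []
    with zipfile.ZipFile(report) as archive:
        for info in archive.infolist():
            if info.is_dir():
                continue
            # Replace undecodable bytes so a binary file doesn't stop the scan.
            text = archive.read(info).decode("utf-8", errors="replace")
            for number, line in enumerate(text.splitlines(), start=1):
                if EMAIL.search(line) or any(t in line.lower() for t in lowered):
                    hits.append((info.filename, number, line))
    return hits
```

Pass the path of the saved `.zip` file as `report`, and pass project or customer names as `terms`. A scan like this finds only what you search for, so it doesn't replace reading the files.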

## The app shows the claude.ai sign-in screen

If a device with a profile or a local configuration shows the standard claude.ai sign-in screen instead of the home screen, the app didn't read the configuration. Check for these common causes:

* `inferenceProvider` is missing or misspelled, or the local configuration file or Windows policy under `HKCU` sets it to a value the app doesn't recognize.
* The configuration was applied while the app was running. Fully quit and relaunch the app.
* The configuration was written to the local configuration file but you're checking the managed location, or the other way around.
* On macOS, the device has both a user profile and a [machine profile](/docs/third-party/claude-desktop/mdm#4-deploy-the-configuration) for the app. Copy the keys that you still need into the machine profile, then remove the user profile.
* On Windows, the configuration is in `HKCU\SOFTWARE\Policies\Claude`, but the app ignores it because [machine policy is also present](/docs/third-party/claude-desktop/mdm#4-deploy-the-configuration) under `HKLM\SOFTWARE\Policies\Claude`. A `REG_EXPAND_SZ` value under the `HKLM` key counts as machine policy even though the app can't read it. In that case, `reg query` shows the value while the app reports the managed configuration as invalid or absent.
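The Windows causes in this list can be checked with a short script. This is a minimal sketch, assuming that any value under the `HKLM` key counts as machine policy. The `read_policy` and `diagnose` helpers are hypothetical, and they approximate the app's behavior rather than reproduce it.

```python
POLICY_KEY = r"SOFTWARE\Policies\Claude"
REG_EXPAND_SZ = 2  # Same number as winreg.REG_EXPAND_SZ.


def read_policy(hive_name):
    """Hypothetical helper: map each value name under the policy key to its type."""
    import winreg  # Available on Windows only.

    try:
        key = winreg.OpenKey(getattr(winreg, hive_name), POLICY_KEY)
    except FileNotFoundError:
        return {}
    values = {}
    with key:
        # QueryInfoKey returns (subkey count, value count, last write time).
        for index in range(winreg.QueryInfoKey(key)[1]):
            name, _data, value_type = winreg.EnumValue(key, index)
            values[name] = value_type
    return values


def diagnose(machine, user):
    """Hypothetical helper: list likely policy problems from the two value maps."""
    findings = []
    # Assumption: any HKLM value counts as machine policy.
    if machine and user:
        findings.append("HKCU policy is ignored because HKLM policy is present")
    for name, value_type in sorted(machine.items()):
        if value_type == REG_EXPAND_SZ:
            findings.append(f"HKLM value {name} is REG_EXPAND_SZ")
    active = machine or user
    if active and "inferenceProvider" not in active:
        findings.append("inferenceProvider is missing or misspelled")
    return findings
```

On an affected device, signed in as the affected user, call `diagnose(read_policy("HKEY_LOCAL_MACHINE"), read_policy("HKEY_CURRENT_USER"))`. The sketch checks value names and types only, not whether the app recognizes a value.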

> [!NOTE]
>
> With the Enterprise Admin Console, see [Troubleshoot setup](/docs/third-party/claude-desktop/admin-console#troubleshoot-setup).

## The app shows a configuration error

If the app shows a configuration error, it read the configuration but can't use it. For example:

* A required key for the chosen provider is missing or invalid.
* A macOS configuration profile, Windows policy under `HKLM`, or the root-owned policy file on Linux sets [`inferenceProvider`](/docs/third-party/claude-desktop/configuration#inferenceprovider) to a value the app doesn't recognize.

To find the cause, check **Help → Troubleshooting** or the application log:

* **macOS**: `~/Library/Logs/Claude-3p/main.log`
* **Windows**: `%LOCALAPPDATA%\Claude-3p\Logs\main.log`
* **Linux**: `~/.config/Claude-3p/logs/main.log`
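If you support several platforms, a small script can pick the right log path and pull out recent lines that contain a search term. This is a minimal sketch. The `log_path` and `lines_mentioning` helpers are hypothetical.

```python
import os
import sys
from collections import deque
from pathlib import Path


def log_path(platform=sys.platform, env=os.environ, home=None):
    """Hypothetical helper: return the main.log path for a platform."""
    home = Path.home() if home is None else Path(home)
    if platform == "darwin":
        return home / "Library" / "Logs" / "Claude-3p" / "main.log"
    if platform == "win32":
        return Path(env["LOCALAPPDATA"]) / "Claude-3p" / "Logs" / "main.log"
    return home / ".config" / "Claude-3p" / "logs" / "main.log"


def lines_mentioning(path, term, limit=20):
    """Hypothetical helper: return the last `limit` lines that contain `term`."""
    with open(path, encoding="utf-8", errors="replace") as log:
        matches = (line.rstrip("\n") for line in log if term.lower() in line.lower())
        return list(deque(matches, maxlen=limit))
```

For example, `lines_mentioning(log_path(), "inferenceProvider")` returns the most recent lines that name that key, if there are any.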

## Workspace or Claude CLI fails to download

Claude Desktop downloads the VM workspace bundle and the Claude CLI binary (the agent helper described under [Endpoint security software](#endpoint-security-software)) from `downloads.claude.ai` whenever a device does not have the versions the app needs. A failed download has these signs:

* **Workspace**: when the download fails or the downloaded file does not pass verification, the app shows **Couldn't download Claude's workspace** or **Failed to start Claude's workspace**. The download error appears under that message and can begin with, for example, "Claude's workspace download was not the expected file", "Claude's workspace download could not be unpacked on this computer", "Checksum mismatch", "Download failed", or "Request error".
* **Claude CLI binary, no earlier version on the device**: sessions in the Claude tab fail to start with **Couldn't download Claude Code** or **Couldn't install Claude Code**, or with "Host Claude Code binary not available. Check that the download completed."
* **Claude CLI binary, earlier version on the device**: sessions in the Claude tab still run on that version. The first sign of the failure can be a message in the [claude.ai import wizard](/docs/third-party/claude-desktop/import#troubleshoot-an-import-or-export). Don't remove the earlier version, because conversations and tasks need it until the download succeeds. In Claude Desktop 19.28495.1 or later, conversations and tasks run on an earlier version only if it is Claude Code 2.1.308 or later. A successful download in Claude Desktop 3.1623.4 or later puts such a version on the device. If the device has only a version older than 2.1.308, conversations and tasks fail to start as they do when no version is present.

On a Linux device with the offline package, these messages can mean that a file in the package is damaged. See [Repair the offline package on Linux](/docs/third-party/claude-desktop/offline-installation#repair-the-offline-package-on-linux).
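The rule for falling back to an earlier Claude CLI binary can be sketched as a version comparison. This is a minimal sketch, assuming version strings contain only numbers and dots. The `sessions_can_start` helper is hypothetical and isn't the app's code.

```python
def parse(version):
    """Turn a dotted version into a tuple so that parts compare as numbers."""
    # Assumption: versions have no suffix such as a prerelease tag.
    return tuple(int(part) for part in version.split("."))


STRICT_APP_VERSION = parse("19.28495.1")
MINIMUM_CLI_VERSION = parse("2.1.308")


def sessions_can_start(app_version, earlier_cli_version):
    """Hypothetical helper: can sessions start after a failed CLI download?"""
    if earlier_cli_version is None:
        return False  # No earlier version on the device.
    if parse(app_version) >= STRICT_APP_VERSION:
        return parse(earlier_cli_version) >= MINIMUM_CLI_VERSION
    return True  # Older app versions run on the earlier binary.
```

Compare the parts as numbers, not as text. As text, `2.1.99` sorts after `2.1.308`, even though it is the older version.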

### Retry the download

If an earlier attempt was only interrupted, a retry is enough. Have the user do one of these for the download that failed:

* **Workspace**: start or open a task, or click **Retry** on the **Couldn't download Claude's workspace** message. If the Claude tab is on, the app also tries this download after a restart, unless [`disableAutoUpdates`](/docs/third-party/claude-desktop/configuration#disableautoupdates) is `true`.
* **Claude CLI binary**: start a new conversation or task. The app also tries this download after a restart, unless [`isClaudeCodeForDesktopEnabled`](/docs/third-party/claude-desktop/configuration#isclaudecodefordesktopenabled) is `false`, which turns Code off. Claude Desktop 4.23118.0 or later also tries this download when the user clicks **Import** in the import wizard.
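The restart conditions in this list can be written as a small check, which shows whether a restart alone is likely to retry a download. This is a minimal sketch, assuming the configuration is a dictionary of booleans and that a missing key doesn't turn off a retry. The `retried_on_restart` helper is hypothetical.

```python
def retried_on_restart(config, claude_tab_on):
    """Hypothetical helper: list the downloads that a restart should retry."""
    retried = []
    # Assumption: a missing key behaves like a key that doesn't block the retry.
    if claude_tab_on and config.get("disableAutoUpdates") is not True:
        retried.append("workspace")
    if config.get("isClaudeCodeForDesktopEnabled") is not False:
        retried.append("Claude CLI binary")
    return retried
```

If a download is missing from the result, have the user start it by hand as the list describes.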

### Fix a download that keeps failing

When the same message returns on every attempt, the usual cause is a proxy, secure web gateway, or web filter between the device and `downloads.claude.ai`. Such equipment can block the app's requests, cut off the transfer partway (the workspace bundle is more than 1 GB), or return its own page in place of the file. Less often, security software on the device locks or quarantines the downloaded files.

To see whether the app reaches `downloads.claude.ai`, generate the [diagnostic report](#generate-a-diagnostic-report) on the device and open `reachability.txt` in the `.zip` file. The line for `downloads.claude.ai` starts with `✗` when the app's request failed and with `✓` when the app got any answer. A `✓` doesn't show that files arrive complete, because the answer can come from a proxy.
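To check reports from several devices, you can read that line with a script. This is a minimal sketch, assuming `reachability.txt` is UTF-8 text with one host per line. The `host_status` helper and its return values are hypothetical.

```python
import zipfile


def host_status(report, host="downloads.claude.ai"):
    """Hypothetical helper: return "failed", "answered", or "not found"."""
    with zipfile.ZipFile(report) as archive:
        # Match by suffix in case the file sits in a folder inside the archive.
        names = [n for n in archive.namelist() if n.endswith("reachability.txt")]
        if not names:
            return "not found"
        text = archive.read(names[0]).decode("utf-8-sig")
    # Assumption: each host has its own line that starts with the status mark.
    for line in text.splitlines():
        if host in line:
            line = line.lstrip()
            if line.startswith("✗"):
                return "failed"
            if line.startswith("✓"):
                return "answered"
    return "not found"
```

The sketch returns `"answered"` rather than a success value, because the mark doesn't prove that a download would finish.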

Make the change that fits your network:

* Allow Claude Desktop itself, not only browsers, to reach `downloads.claude.ai`, as listed under [Always required hosts](/docs/third-party/claude-desktop/firewall#always-required-hosts). The download follows the app's proxy settings, described under [Network proxy](/docs/third-party/claude-desktop/network-proxy).
* If a proxy or secure web gateway inspects this traffic, make sure files from `downloads.claude.ai` reach the device complete and unchanged.
* On a network that cannot allow these downloads, deploy the [offline installer](/docs/third-party/claude-desktop/offline-installation), which includes both components. On a Windows device that already has the standard package, follow [Replace the standard package with the offline package on Windows](/docs/third-party/claude-desktop/offline-installation#replace-the-standard-package-with-the-offline-package-on-windows). On a Linux device that already has the standard package, follow [Switch between the standard and offline packages on Linux](/docs/third-party/claude-desktop/offline-installation#switch-between-the-standard-and-offline-packages-on-linux).

Once the device can download from `downloads.claude.ai`, have the user restart Claude Desktop and then [retry each download that failed](#retry-the-download). If the messages persist, generate a [diagnostic report](#generate-a-diagnostic-report) and send it to your Anthropic representative. It includes the errors the app logged for these downloads.

## Windows security policy blocks the workspace

On Windows, the app shows **A Windows security policy is blocking Claude's workspace** when a user-rights policy stops Claude's virtual machine from starting. On that device, tasks start, but the shell commands that Claude runs in them fail. [Advanced file analysis](/docs/third-party/claude-desktop/chat#advanced-file-analysis) in Chat, which uses the same virtual machine, fails too. The banner's **Copy details** button copies a description of the error that includes the code `0x80070569`. Standard (non-3P) installs show this banner too.

The virtual machine runs under an account in the built-in `NT VIRTUAL MACHINE\Virtual Machines` group (SID `S-1-5-83-0`), and that group needs the **Log on as a service** user right. A Group Policy that defines **Log on as a service** replaces the list of accounts on each device instead of adding to it. When the policy's list leaves this group out, or a policy lists the group under **Deny log on as a service**, the virtual machine can't start.
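The replace-not-merge behavior is the part that usually surprises administrators, and it can be modeled in a few lines. This is a minimal sketch, assuming each list holds SIDs and ignoring rights that come through membership in another group. The `has_service_logon_right` helper is hypothetical.

```python
VM_GROUP = "S-1-5-83-0"  # NT VIRTUAL MACHINE\Virtual Machines


def has_service_logon_right(local_allow, policy_allow, deny):
    """Hypothetical model of the Log on as a service check for the VM group.

    policy_allow is None when no Group Policy defines the right.
    """
    # A policy that defines the right replaces the local list.
    allow = local_allow if policy_allow is None else policy_allow
    # Assumption: only direct entries count, not nested group membership.
    return VM_GROUP in allow and VM_GROUP not in deny
```

In this model, a device whose local list includes the group still loses the right when a policy defines a list without it.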

### Check the service logon right

Run these checks on an affected device, or before rollout on a device that your policy applies to:

* **Readiness check**: run the [readiness check](/docs/third-party/claude-desktop/installation#check-device-readiness) as an administrator on a device that has Virtual Machine Platform enabled. When the group lacks the right or is denied it, the **VM service logon right** line reads "SeServiceLogonRight not granted to S-1-5-83-0" or "SeDenyServiceLogonRight is set for S-1-5-83-0".
* **Policy that sets the right**: in an elevated Command Prompt, run `gpresult /scope computer /h gpresult.html`, then open `gpresult.html` from the current folder. On an Arm64 device, run `%windir%\SysWOW64\gpresult.exe /scope computer /h "%USERPROFILE%\gpresult.html"` instead, then open `gpresult.html` from the `%USERPROFILE%` folder. Microsoft's [gpresult reference](https://learn.microsoft.com/en-us/windows-server/administration/windows-commands/gpresult) says that on Arm64 versions of Windows, only the copy of `gpresult` in `SysWOW64` works with `/h`. Use the report to find which Group Policy Object sets **Log on as a service** for the device.
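If you script the policy check for a mixed fleet, choose the `gpresult` command by architecture. This is a minimal sketch, assuming `platform.machine()` reports `ARM64` on Arm64 devices, which may not hold for an x64 build of Python that runs under emulation. The helper names are hypothetical.

```python
import ntpath
import os
import platform
import subprocess


def gpresult_command(machine, env):
    """Hypothetical helper: build the gpresult command for an architecture."""
    if machine.upper() == "ARM64":
        # Only the SysWOW64 copy works with /h on Arm64.
        program = ntpath.join(env["WINDIR"], "SysWOW64", "gpresult.exe")
        report = ntpath.join(env["USERPROFILE"], "gpresult.html")
    else:
        program, report = "gpresult", "gpresult.html"
    return [program, "/scope", "computer", "/h", report]


def write_report():
    """Hypothetical helper: run gpresult and return the report's path."""
    # Assumption: platform.machine() names the device's real architecture.
    command = gpresult_command(platform.machine(), os.environ)
    subprocess.run(command, check=True)
    return command[-1]
```

Call `write_report()` from an elevated prompt, then open the path it returns.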

### Grant the service logon right

Group Policy overwrites a change made in a device's local security policy, so change the policy that sets the right:

* **Group Policy**: add `NT VIRTUAL MACHINE\Virtual Machines` to **Log on as a service** in every Group Policy Object that defines that right for these devices, and remove it from **Deny log on as a service** if a policy lists it there.

  Following Microsoft's [Starting or live migrating Hyper-V VMs fails](https://learn.microsoft.com/en-us/troubleshoot/windows-server/virtualization/starting-or-live-migrating-hyper-v-vms-fails), make the edit in the Group Policy Management console on a Windows computer that has Hyper-V enabled. The devices that run Claude Desktop don't need Hyper-V. In **Add User or Group**, type the group's name in full instead of searching for it. A computer that doesn't have Windows virtualization features enabled can't resolve that name.
* **Intune or another MDM**: add the group to the `UserRights/LogOnAsService` setting in Microsoft's [UserRights Policy CSP](https://learn.microsoft.com/en-us/windows/client-management/mdm/policy-csp-userrights). In that setting, write the group as `*S-1-5-83-0`, its SID with a leading asterisk. Microsoft lists the setting for Windows 11, version 22H2 with KB5053657 and later, and for Windows 11, version 24H2 and later.
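If the MDM setting already lists other accounts, keep them when you add the group. This is a minimal sketch, assuming the setting is one string whose entries are separated by the character U+F000. Confirm that separator against Microsoft's UserRights Policy CSP page and your MDM's input format. The `add_vm_group` helper is hypothetical.

```python
# Assumption: the CSP separates list entries with U+F000.
SEPARATOR = "\uf000"
VM_GROUP = "*S-1-5-83-0"  # The group's SID with a leading asterisk.


def add_vm_group(current_value):
    """Hypothetical helper: add the VM group and keep the existing entries."""
    entries = [entry for entry in current_value.split(SEPARATOR) if entry]
    if VM_GROUP not in entries:
        entries.append(VM_GROUP)
    return SEPARATOR.join(entries)
```

Running the helper twice gives the same value, so it doesn't add the group a second time.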

Then apply and check the change:

1. To apply a Group Policy change on a device, run `gpupdate /force` in a Command Prompt or restart the device.
2. When the changed policy has reached the device, run the [readiness check](/docs/third-party/claude-desktop/installation#check-device-readiness) again and confirm that the **VM service logon right** line reads "SeServiceLogonRight granted".
3. Have the user restart Claude Desktop and start a task.

If the banner still appears, generate a [diagnostic report](#generate-a-diagnostic-report) and send it to your Anthropic representative.

## Claude keeps crashing after a new version is installed

On macOS, Claude Desktop can show **Claude keeps crashing** after a new version is installed while the app is open. Have the user click **Restart Claude**, not **Reload**, so that the app reopens on the new version. Try the reinstall or the **Disable Hardware Acceleration** step that the screen suggests only if the screen comes back after the restart. To avoid the screen, see [Restart open apps after you install a new version](/docs/third-party/claude-desktop/updates#restart-open-apps-after-you-install-a-new-version).

## Endpoint security software

Claude Desktop runs chats, tasks, and Code sessions through an agent helper, a signed binary that it keeps under its user-data directory (or, with the Windows [offline installer](/docs/third-party/claude-desktop/offline-installation), inside the installed app package) and launches when a user works in the Claude or Code tab.

If your organization runs binary-authorization or EDR software (such as [Santa](https://santa.dev), CrowdStrike Falcon, or Microsoft Defender ASR) with path-based deny rules, the agent helper may be blocked from launching. The symptom is that Claude Desktop opens normally and reads the managed configuration, but chats, tasks, and Code sessions fail to start.

**Allowlist the helper by signing identity rather than path** so the rule survives version updates. The helper's path includes a `<build-id>` folder, a 12-character name that differs from one build of the helper to the next.

### Allow the agent helper on macOS

On macOS, the agent helper is at this path:

```
~/Library/Application Support/Claude-3p/claude-code/<version>/<build-id>/claude.app/Contents/MacOS/claude
```

The helper is Developer ID signed and notarized:

* Team ID: `Q6L2SF6YDW` (Anthropic PBC)
* Signing ID: `com.anthropic.claude-code`

For Santa, a `TEAMID` allow rule for `Q6L2SF6YDW` covers the helper across version updates. Standard (non-3P) installs use `~/Library/Application Support/Claude/` with the same subpath.
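Before you write the rule, you can confirm that the helper on a device has this identity. This is a minimal sketch, assuming `codesign -dv` prints `Identifier=` and `TeamIdentifier=` lines to standard error. The helper function names are hypothetical.

```python
import subprocess

TEAM_ID = "Q6L2SF6YDW"
SIGNING_ID = "com.anthropic.claude-code"


def read_signature(path):
    """Hypothetical helper (macOS only): verify a signature and return its details."""
    # Raise an error if the signature doesn't verify.
    subprocess.run(["codesign", "--verify", path], check=True)
    result = subprocess.run(
        ["codesign", "-dv", path], capture_output=True, text=True, check=True
    )
    return result.stderr  # Assumption: the details go to standard error.


def matches_helper_identity(details):
    """Hypothetical helper: compare the details with the documented IDs."""
    fields = dict(line.split("=", 1) for line in details.splitlines() if "=" in line)
    return (
        fields.get("TeamIdentifier") == TEAM_ID
        and fields.get("Identifier") == SIGNING_ID
    )
```

Call `matches_helper_identity(read_signature(path))` with the full path of the helper. The verify step comes first because `-dv` only displays a signature.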

A Code session on the Mac can start the helper from a copy at a second path. This path stays the same when the helper updates, so macOS doesn't ask the user to approve screen capture again after each update:

```
~/Library/Application Support/Claude-3p/claude-code-fixed/<a or b>/claude.app/Contents/MacOS/claude
```

The copy has the same Team ID and Signing ID as the helper, so a rule by signing identity covers the copy too. If you allow the helper by path, also allow the whole `claude-code-fixed` folder.

If your security software blocks the copy, one Code session can fail to start. Claude Desktop then starts the helper from the first path until the user restarts the app. If the copy is still blocked the next time Claude Desktop checks it, the app stops using a copy for 90 days, even if you allow the folder during that time.
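To compare a path-based rule with what is on a Mac, list the helper at both locations. This is a minimal sketch, assuming the folder layout matches the two paths in this section. The `find_helpers` function is hypothetical.

```python
from pathlib import Path

SUFFIX = "claude.app/Contents/MacOS/claude"


def find_helpers(data_dir="~/Library/Application Support/Claude-3p"):
    """Hypothetical helper: list versioned helpers and fixed-path copies."""
    root = Path(data_dir).expanduser()
    # Assumption: the two wildcards stand for <version> and <build-id>.
    versioned = sorted(root.glob(f"claude-code/*/*/{SUFFIX}"))
    # One wildcard stands for the <a or b> folder.
    copies = sorted(root.glob(f"claude-code-fixed/*/{SUFFIX}"))
    return {"versioned": versioned, "copies": copies}
```

Expect the `versioned` paths to change after an update, which is why a rule by signing identity needs less upkeep.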

### Allow the agent helper on Windows

With the standard Windows installer, the agent helper is at this path:

```
%LOCALAPPDATA%\Claude-3p\claude-code\<version>\<build-id>\claude.exe
```

The helper is Authenticode-signed with publisher `Anthropic, PBC`.

For Defender ASR, a Microsoft Defender for Endpoint [certificate indicator](https://learn.microsoft.com/en-us/defender-endpoint/indicator-certificates) matches one certificate, not the publisher name. If you use certificate indicators, you need one for each of the following certificates and another whenever Anthropic renews its signing certificate:

* **Issued October 2026**: `60C2D9C51F09822FFF4F194DE9EEDB67451292D1`
* **Issued October 2025**: `0D7581D2C51C59DF686C3000C70BF543F9F6C6CB`

Export the certificates from the signatures on the Claude Desktop installer and the helper your devices run. Check each certificate's SHA-1 thumbprint against the list before you add it.
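A SHA-1 thumbprint is the SHA-1 hash of the certificate's DER encoding, so you can check an exported file with a few lines. This is a minimal sketch, assuming the file holds one certificate in DER or Base64 (PEM) form. The helper names are hypothetical.

```python
import hashlib
import ssl

LISTED_THUMBPRINTS = {
    "60C2D9C51F09822FFF4F194DE9EEDB67451292D1",  # Issued October 2026
    "0D7581D2C51C59DF686C3000C70BF543F9F6C6CB",  # Issued October 2025
}


def thumbprint(data):
    """Hypothetical helper: return the SHA-1 thumbprint of one certificate."""
    # Assumption: the file holds exactly one certificate.
    if data.lstrip().startswith(b"-----BEGIN CERTIFICATE-----"):
        data = ssl.PEM_cert_to_DER_cert(data.decode("ascii").strip())
    return hashlib.sha1(data).hexdigest().upper()


def is_listed(path):
    """Hypothetical helper: check an exported certificate file against the list."""
    with open(path, "rb") as certificate:
        return thumbprint(certificate.read()) in LISTED_THUMBPRINTS
```

The sketch decodes a Base64 export first, because hashing the Base64 text gives a different value.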

For AppLocker, allowlist by publisher rather than path. Publisher rules match the publisher name, and the listed certificates share the name `Anthropic, PBC`.

### Allow other helper programs on Windows

[SSH remote sessions](/docs/third-party/claude-desktop/ssh-windows#allow-the-programs-in-application-control) use three more helper programs, `claude-ssh-askpass.exe`, `claude-ssh-broker.exe`, and `claude-ssh-proxy.exe`, in the installed app's `resources` folder. If your endpoint security software blocks one of them after a Claude Desktop update, have it trust the publisher `Anthropic, PBC`. If it matches certificates instead, export the certificate from the programs' signatures and check its SHA-1 thumbprint against the [listed certificates](#allow-the-agent-helper-on-windows). Don't match by path or file hash, because both change with each update.
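To confirm the publisher of these programs before you trust it, you can ask PowerShell's `Get-AuthenticodeSignature` for each signature. This is a minimal sketch, assuming the certificate's subject contains the publisher name. The helper names and the `resources_dir` parameter are hypothetical.

```python
import json
import subprocess
from pathlib import Path

PROGRAMS = ("claude-ssh-askpass.exe", "claude-ssh-broker.exe", "claude-ssh-proxy.exe")


def signature_command(path):
    """Hypothetical helper: build a PowerShell command that prints JSON."""
    quoted = str(path).replace("'", "''")  # Escape for a single-quoted string.
    script = (
        f"$s = Get-AuthenticodeSignature -LiteralPath '{quoted}'; "
        "@{Status = [string]$s.Status; Subject = $s.SignerCertificate.Subject}"
        " | ConvertTo-Json"
    )
    return ["powershell", "-NoProfile", "-Command", script]


def signed_by_anthropic(output):
    """Hypothetical helper: require a valid signature and the publisher name."""
    signature = json.loads(output)
    # Assumption: the subject contains the publisher name as written here.
    subject = signature.get("Subject") or ""
    return signature.get("Status") == "Valid" and "Anthropic, PBC" in subject


def check_programs(resources_dir):
    """Hypothetical helper (Windows only): check each SSH helper program."""
    results = {}
    for name in PROGRAMS:
        command = signature_command(Path(resources_dir) / name)
        run = subprocess.run(command, capture_output=True, text=True, check=True)
        results[name] = signed_by_anthropic(run.stdout)
    return results
```

Pass the installed app's `resources` folder to `check_programs`. A name match is a loose test, so still compare thumbprints if your software matches certificates.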

Claude Desktop 7.37095.0 or later runs `claude-make-data-folder.exe` to create the [application-data directory](/docs/third-party/claude-desktop/data-storage#where-data-lives) for a user who has no data yet. This applies on Windows 10 version 21H2 or later and on Windows Server 2022, except with the Microsoft Store package. The program is in the installed app's `resources` folder, and its publisher is `Anthropic, PBC`. If your endpoint security software blocks it, the app still opens and keeps that user's data inside the app package, under `%LOCALAPPDATA%\Packages\Claude_pzs8sxrjxfjjc\`. Allowing the program later doesn't move that data.
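To see where a user's data ended up, look in both places. This is a minimal sketch. The data folder is named `Claude-3p` in each location. The `find_data_folders` helper is hypothetical.

```python
from pathlib import Path

DATA_FOLDER = "Claude-3p"  # The folder has this name in both places.
PACKAGE = "Claude_pzs8sxrjxfjjc"


def find_data_folders(local_app_data):
    """Hypothetical helper: list data folders outside and inside the app package."""
    root = Path(local_app_data)
    found = []
    if (root / DATA_FOLDER).is_dir():
        found.append(root / DATA_FOLDER)
    package = root / "Packages" / PACKAGE
    if package.is_dir():
        # Search the whole package folder instead of guessing the subpath.
        found.extend(sorted(p for p in package.rglob(DATA_FOLDER) if p.is_dir()))
    return found
```

Pass the user's `%LOCALAPPDATA%` folder. A result under `Packages` doesn't prove that the program was blocked, because data that was already in the `Packages` folder stays there.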