# Legal and compliance
Source: https://claude.com/docs/third-party/claude-desktop/legal

Legal agreements, compliance, and security information for Claude Desktop on 3P

## Legal agreements

### License

Your use of the Claude Desktop application, including in third-party (3P) mode (Claude Desktop on 3P), is subject to Anthropic's [Commercial Terms of Service](https://www.anthropic.com/legal/commercial-terms).

### Commercial agreements

Claude Desktop on 3P routes model inference through the provider you configure (Google Cloud's Agent Platform, Amazon Bedrock, Microsoft Foundry, Claude Platform on AWS, Claude Models on Google Cloud (Anthropic managed), a compatible gateway, or the Anthropic API directly). Inference usage is billed by, and subject to your agreement with, that provider.

* When you configure the Anthropic API as your provider, inference billing and data terms fall under your Anthropic agreement.
* When you configure Claude Platform on AWS, AWS bills the usage, and Anthropic's Commercial Terms of Service govern the conversations.
* When you configure Claude Models on Google Cloud (Anthropic managed), Google Cloud bills the usage, and Anthropic's Commercial Terms of Service govern the conversations.

Your existing commercial agreement with Anthropic continues to apply to your use of the Claude Desktop application, unless we've mutually agreed otherwise.
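
These terms can be read as one general rule plus three provider-specific cases. The following is a minimal sketch of that reading as a lookup, for example for an internal deployment inventory. The names `InferenceTerms`, `SPECIFIC_TERMS`, `GENERAL_RULE_PROVIDERS`, and `inference_terms` are hypothetical, and the provider strings are labels taken from the text above, not Claude Desktop configuration values.

```python
from dataclasses import dataclass


# Hypothetical type, for illustration only.
@dataclass(frozen=True)
class InferenceTerms:
    billed_by: str    # who bills inference usage
    governed_by: str  # which agreement covers that usage or the conversations


COMMERCIAL_TERMS = "Anthropic's Commercial Terms of Service"

# Hypothetical table: the three providers with their own stated terms.
SPECIFIC_TERMS = {
    "Anthropic API": InferenceTerms("Anthropic", "your Anthropic agreement"),
    "Claude Platform on AWS": InferenceTerms("AWS", COMMERCIAL_TERMS),
    "Claude Models on Google Cloud (Anthropic managed)": InferenceTerms(
        "Google Cloud", COMMERCIAL_TERMS
    ),
}

# Hypothetical set: providers that follow the general rule.
GENERAL_RULE_PROVIDERS = {
    "Google Cloud's Agent Platform",
    "Amazon Bedrock",
    "Microsoft Foundry",
    "compatible gateway",
}


def inference_terms(provider: str) -> InferenceTerms:
    """Hypothetical helper: look up billing and governing terms for a provider."""
    if provider in SPECIFIC_TERMS:
        return SPECIFIC_TERMS[provider]
    if provider in GENERAL_RULE_PROVIDERS:
        # General rule: the provider bills, and your agreement with it applies.
        return InferenceTerms(provider, "your agreement with that provider")
    # Fail on unlisted providers rather than guessing which terms apply.
    raise ValueError(f"unknown provider: {provider}")
```

The sketch covers inference usage only. It leaves out the terms for the Claude Desktop application itself and the data-handling terms in the Compliance section, such as Anthropic's data use terms for Microsoft Foundry.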

### Enterprise Admin Console for Desktop 3P

If your organization manages Claude Desktop on 3P from the [Enterprise Admin Console for Desktop 3P](/docs/third-party/claude-desktop/admin-console) (**Organization settings** on claude.ai), rather than authoring the configuration in MDM or hosting your own bootstrap server, Anthropic hosts that console. Your use of the Enterprise Admin Console for Desktop 3P is subject to Anthropic's [Commercial Terms of Service](https://www.anthropic.com/legal/commercial-terms). When you access Claude through a third-party provider (Google Cloud's Agent Platform, Amazon Bedrock, Microsoft Foundry, or a compatible gateway), the Commercial Terms apply only to your use of the Enterprise Admin Console, unless we've mutually agreed otherwise. When you use Claude Platform on AWS or Claude Models on Google Cloud (Anthropic managed), the Commercial Terms also govern your users' conversations.

## Compliance

When you use Google Cloud's Agent Platform or Amazon Bedrock, the app sends conversation content only to your configured inference endpoint and stores it on the local device. Data handling at the endpoint is governed by [Google Cloud](https://cloud.google.com/vertex-ai/generative-ai/docs/data-governance) or [Amazon Bedrock](https://docs.aws.amazon.com/bedrock/latest/userguide/data-protection.html), respectively. Your inference provider and the device environment you control determine the compliance posture of your deployment.

When you use Microsoft Foundry, the app likewise sends conversation content only to your configured inference endpoint and stores it on the local device.

Microsoft Foundry offers Claude models in two hosting options, Hosted on Azure and Hosted on Anthropic, and you choose one when you configure the model deployment in Microsoft Foundry. Under both options, Anthropic operates the Claude models and handles conversation data as an independent processor for Microsoft. Your use of Claude through Microsoft Foundry is subject to Anthropic's data use terms.

* Deployments hosted on Azure run inference in an Anthropic-operated service on Azure infrastructure, not in your Azure tenant. For these deployments, Anthropic processes prompts and completions on Azure infrastructure and stores retained content there. Retained content includes content that Anthropic's safety systems flag for Anthropic to review. Operational data that contains no prompts or completions, such as safety classifier scores, identifiers, and usage and billing data, is stored on Anthropic's systems outside Azure.
* Deployments hosted on Anthropic send prompts and completions to Anthropic's own infrastructure for inference.

See [hosting options for Claude in Microsoft Foundry](https://platform.claude.com/docs/en/build-with-claude/claude-in-microsoft-foundry#hosting-options) for details.

When you use Claude Platform on AWS or Claude Models on Google Cloud (Anthropic managed), conversations are sent to Anthropic and governed by Anthropic's [Commercial Terms of Service](https://www.anthropic.com/legal/commercial-terms).

When you use the [Claude API](/docs/third-party/claude-desktop/claude-api), Anthropic processes conversation data under your Anthropic agreement.

See the [Overview](/docs/third-party/claude-desktop/overview) for the architecture and [Data handling by provider](/docs/third-party/claude-desktop/overview#data-handling-by-provider) for each provider's data path.

For Anthropic's certifications and compliance reports, see the [Anthropic Trust Center](https://trust.anthropic.com).

For HIPAA information, see the [HIPAA](/docs/third-party/claude-desktop/overview#hipaa) section of the Overview page.

## Usage policy

Use of Claude models, including via Claude Desktop on 3P, is subject to the [Anthropic Usage Policy](https://www.anthropic.com/legal/aup).

## Privacy and telemetry

The Claude Desktop application sends operational telemetry (crash reports and product analytics) to Anthropic by default. This telemetry contains no prompt or response content. You can fully disable it through managed configuration or, if your organization is managed from the [Enterprise Admin Console](/docs/third-party/claude-desktop/admin-console), from that console. See [Telemetry and connections to Anthropic](/docs/third-party/claude-desktop/telemetry) for what each category contains and how to disable it.

An organization managed from the Enterprise Admin Console can also turn on usage analytics. Users' apps then report session, token, and estimated-cost counts to Anthropic, and the organization's administrators can see each user's sessions, tokens, and estimated cost. The reports contain no prompt, response, or file content. While usage analytics is on, Anthropic also records settings downloads made by Claude Code outside Claude Desktop. Each download record includes the user's Claude account ID, the time, and the Claude Code version. [Usage analytics](/docs/third-party/claude-desktop/admin-console-analytics#usage-analytics) lists who can see the counts and exactly what each report and each download record contains.

Anthropic's [Privacy Policy](https://www.anthropic.com/legal/privacy) describes how Anthropic handles data it receives.

## Security and trust

Security architecture, threat-model, and data-flow documentation for Claude Desktop and Claude Desktop on 3P is available on the [Anthropic Trust Center](https://trust.anthropic.com).

### Security vulnerability reporting

Anthropic manages its security program through HackerOne. [Use this form to report vulnerabilities](https://hackerone.com/4f1f16ba-10d3-4d09-9ecc-c721aad90f24/embedded_submissions/new).

***

© Anthropic PBC. All rights reserved. Use is subject to applicable Anthropic Terms of Service.