# Desktop and filesystem access
Source: https://claude.com/docs/third-party/claude-desktop/local-access

How Claude Desktop on 3P reads and writes files on the user's machine, and how to constrain it

Like [standard Claude Desktop](/docs/cowork/overview), Claude Desktop on third-party (3P) works directly with files on the user's computer. Users attach one or more **workspace folders** to a session; the agent can then read, create, and modify files inside those folders, and run code against them inside the sandbox VM.

## Workspace folder allowlist

Set [`allowedWorkspaceFolders`](/docs/third-party/claude-desktop/configuration#allowedworkspacefolders) in the managed configuration to restrict which paths users may attach as workspace folders.

| Value | Behavior |
| - | - |
| Unset | Users can attach folders that they have OS-level access to, as in standard Claude Desktop. The Claude tab refuses protected folders, such as `~/.ssh` and the app's own data folder. |
| `["~/Documents/Claude", "/Volumes/Shared/Projects"]` | Users may attach only folders **inside** one of the listed roots. |
| `[]` | No folders may be attached, and Code sessions don't start. The agent can still create files in its own sandbox scratch space and work with the files that Claude Desktop keeps for the user, such as skills, live artifacts, and memory notes. The agent cannot read or write the rest of the user's filesystem, except through programs that run as the user, such as local MCP servers, [plugin hooks](/docs/third-party/claude-desktop/hooks), and [mods](/docs/third-party/claude-desktop/code-mods). |
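
The three cases in the table can be sketched as a path check. This is a minimal model, not the app's implementation. The `may_attach` helper is hypothetical. It assumes that paths are already absolute and resolved, and that a listed root counts as inside itself. It doesn't model OS permissions or protected folders.

```python
from pathlib import PurePosixPath
from typing import List, Optional


def may_attach(folder: str, allowed_roots: Optional[List[str]]) -> bool:
    """Hypothetical helper: does the allowlist permit attaching `folder`?"""
    if allowed_roots is None:
        # Unset: the allowlist itself adds no restriction.
        return True
    target = PurePosixPath(folder)
    # Assumption: a root counts as inside itself. An empty list matches nothing.
    return any(
        target == root or root in target.parents
        for root in map(PurePosixPath, allowed_roots)
    )


roots = ["/Users/ada/Documents/Claude", "/Volumes/Shared/Projects"]  # example paths
print(may_attach("/Volumes/Shared/Projects/site", roots))  # True
print(may_attach("/Volumes/Shared/ProjectsOld", roots))    # False
print(may_attach("/Volumes/Shared/Projects/site", []))     # False
```

The sketch compares whole path components rather than string prefixes, so `/Volumes/Shared/ProjectsOld` doesn't count as inside `/Volumes/Shared/Projects`.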

A leading `~` expands to the user's home directory, so a single profile can express per-user roots like `~/Documents/Claude` across the fleet. A path may also reference one of a fixed set of environment-variable tokens, such as `%OneDrive%` or `%USERNAME%`, listed in the [configuration reference](/docs/third-party/claude-desktop/configuration#allowedworkspacefolders). An entry that references any other `%VAR%`, or a variable that is unset on the device, adds no folder.
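
These expansion rules can be sketched as follows. The `expand_entry` helper is hypothetical. It allows the tokens that the configuration reference lists.

```python
import re
from typing import Mapping, Optional

# The tokens listed in the configuration reference.
ALLOWED_TOKENS = {
    "OneDrive",
    "OneDriveCommercial",
    "OneDriveConsumer",
    "APPDATA",
    "LOCALAPPDATA",
    "USERNAME",
    "XDG_DOCUMENTS_DIR",
}
TOKEN = re.compile(r"%([^%]+)%")


def expand_entry(path: str, home: str, env: Mapping[str, str]) -> Optional[str]:
    """Hypothetical helper: return the expanded path, or None if the entry adds no folder."""
    for name in TOKEN.findall(path):
        if name not in ALLOWED_TOKENS or name not in env:
            return None  # unsupported token, or variable unset on this device
    path = TOKEN.sub(lambda match: env[match.group(1)], path)
    if path == "~" or path.startswith(("~/", "~\\")):
        path = home + path[1:]  # only a leading ~ expands
    return path


env = {"USERNAME": "ada"}  # example device where OneDrive is unset
print(expand_entry("~/Documents/Claude", "/Users/ada", {}))       # /Users/ada/Documents/Claude
print(expand_entry(r"D:\Work\%USERNAME%", r"C:\Users\ada", env))  # D:\Work\ada
print(expand_entry(r"%OneDrive%\Claude", r"C:\Users\ada", env))   # None
```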

Each entry is either a plain path string or an object with these fields:

| Field | Description |
| - | - |
| `path` | The folder path (required). Subfolders are included. |
| `mode` | `rw` (the default) or `ro`. In a task in the Claude tab, the agent can view and search a read-only folder but cannot modify it. In Code sessions other than SSH remote sessions, read-only applies only to Claude's file tools and isn't enforced for shell commands. For SSH remote sessions, see [Read-only folders on the remote host](/docs/third-party/claude-desktop/ssh-policy#read-only-folders-on-the-remote-host). |
| `isDefaultSelected` | When `true`, the folder appears already selected on the new-task page and skips the trust prompt. Users can remove it. |

For example, `[{"path": "~/Documents/Claude"}, {"path": "/Volumes/Shared/Reference", "mode": "ro"}]` lets users work in their own folder and consult the shared reference folder without changing it.
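
One way to see how the two entry forms relate is to fill in the default `mode`. In this sketch, the `normalize` helper is hypothetical.

```python
import json


def normalize(entry):
    """Hypothetical helper: turn a string or object entry into an object with a mode."""
    if isinstance(entry, str):
        entry = {"path": entry}  # a plain string sets only the path
    mode = entry.get("mode", "rw")  # rw is the documented default
    return {
        **entry,
        "path": entry["path"],  # required
        "mode": mode,
    }


value = json.loads(
    '["~/Documents/Claude", {"path": "/Volumes/Shared/Reference", "mode": "ro"}]'
)
entries = [normalize(entry) for entry in value]
print([entry["mode"] for entry in entries])  # ['rw', 'ro']
```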

In Claude Desktop 20.24353.0 or later, if the list leaves out `~/Claude/Projects`, the app keeps [the files that users add to a project](/docs/third-party/claude-desktop/chat#project-folders-in-chat) in `Claude/Projects` inside a listed folder that is in the user's home folder. For example, if you list `~/Documents` or `~/Documents/Claude`, the files are in `~/Documents/Claude/Projects`. If a user shares that listed folder with other people, those people can read the project's files. When choosing this location, the app skips some folders, such as code repositories and Dropbox folders. If the list has no folder that the app can use, users can't add files to a project.

> [!WARNING]
>
> List the folders that users work in, such as `~/Documents/Claude`, rather than the home folder or a folder that contains it, such as `/Users`. The home folder holds credentials and shell startup files, and Claude can read every listed folder, whatever `mode` the entry sets. Setting `mode` to `ro` on a home folder keeps Claude from changing it in tasks in the Claude tab, but not in Code sessions.
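
Before you deploy a profile, you could check it for entries that are the home folder or contain it. This is a minimal sketch: `too_broad` is a hypothetical helper, it assumes macOS-style paths, and it doesn't expand `%VAR%` tokens or resolve symlinks.

```python
from pathlib import PurePosixPath


def too_broad(listed, home):
    """Hypothetical helper: return entries that are the home folder or contain it."""
    home_path = PurePosixPath(home)
    flagged = []
    for entry in listed:
        path = entry if isinstance(entry, str) else entry["path"]
        # Expand a leading ~. The mode is ignored because ro entries are still readable.
        is_home_relative = path == "~" or path.startswith("~/")
        expanded = PurePosixPath(home + path[1:] if is_home_relative else path)
        if expanded == home_path or expanded in home_path.parents:
            flagged.append(path)
    return flagged


profile = ["~/Documents/Claude", {"path": "~", "mode": "ro"}, "/Users"]  # example value
print(too_broad(profile, "/Users/ada"))  # ['~', '/Users']
```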

> [!NOTE]
>
> The allowlist controls what users can **attach**. In a task in the Claude tab, Claude can also read the listed folders without the user attaching them. In [**Auto**](/docs/third-party/claude-desktop/configuration#automodeenabled) mode, it can change files in those folders too, unless the entry's `mode` is `ro`. The allowlist doesn't limit [local MCP servers](/docs/third-party/claude-desktop/extensions#user-extensions), which run as the user.
>
> * **Within an attached read/write folder**: the agent can read and write the files that the user's OS account can reach. In the Claude tab, Claude Desktop blocks a set of protected locations, such as `~/.ssh`. That set doesn't include every file that holds credentials.
> * **Outside the allowed roots**: folders can't be attached in the Claude tab. In Code sessions, Claude's file tools can't open files outside the allowed roots, apart from [plugin files](/docs/third-party/claude-desktop/code-sandbox#plugin-files-under-allowedworkspacefolders) and, in a local session, Claude Code's own plan files.
>
> A Code session's shell commands are confined only by the sandbox described under [Code](/docs/third-party/claude-desktop/code#applied-as-managed-policy). Where the sandbox applies, shell commands can't change most files outside the roots. They can still read files outside the roots, except in the locations that [`blockReadsOutsideWorkingDirectories`](/docs/third-party/claude-desktop/configuration#blockreadsoutsideworkingdirectories) hides if you set it. Where the sandbox does not apply (Windows devices and hosts without the sandbox dependencies), the allowlist does not confine shell commands. On those devices, `blockReadsOutsideWorkingDirectories` hides no files from shell commands, and [only some commands need approval](/docs/third-party/claude-desktop/code-sandbox#reads-outside-the-working-directories).
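
Two of the rules in this note can be summarized as a small model. Both functions and their parameters are hypothetical. The sketch covers an unattached listed folder in **Auto** mode only, and it ignores protected locations and approval prompts.

```python
from typing import Set


def unattached_access(mode: str) -> Set[str]:
    """Hypothetical: access to a listed but unattached folder in a Claude tab task in Auto mode."""
    if mode != "ro":
        return {"read", "write"}
    return {"read"}


def hidden_from_shell(sandbox_applies: bool, block_reads_set: bool, covered: bool) -> bool:
    """Hypothetical: is a file outside the roots hidden from Code session shell commands?

    `covered` means the file is in a location that
    blockReadsOutsideWorkingDirectories hides.
    """
    # Without the sandbox, the setting hides nothing from shell commands.
    return sandbox_applies and block_reads_set and covered


print(sorted(unattached_access("rw")))  # ['read', 'write']
print(sorted(unattached_access("ro")))  # ['read']
print(hidden_from_shell(sandbox_applies=False, block_reads_set=True, covered=True))  # False
```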

## Network drives on Windows

Users can attach a mapped network drive (for example, `Z:\`) as a workspace folder through the folder picker. Raw UNC paths (`\\server\share`) are not supported; map the share to a drive letter first.
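
One way to map a share is the Windows `net use` command. In this sketch, the helper names are hypothetical, `\\server\share` is a placeholder, and the drive letter is assumed to be free. The user would run it on Windows, outside the sandbox.

```python
import subprocess
from typing import List


def map_drive_command(letter: str, unc_path: str) -> List[str]:
    """Hypothetical helper: build a `net use` command that maps a share to a drive letter."""
    # /persistent:yes restores the mapping at the next sign-in.
    return ["net", "use", f"{letter}:", unc_path, "/persistent:yes"]


def map_drive(letter: str, unc_path: str) -> None:
    """Hypothetical helper: run the command. Windows only; raises if it fails."""
    subprocess.run(map_drive_command(letter, unc_path), check=True)


# Placeholder share. This prints the command without running it.
print(" ".join(map_drive_command("Z", r"\\server\share")))
# net use Z: \\server\share /persistent:yes
```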

What the agent can do on the network drive depends on whether the drive was mapped and reachable when the sandbox started:

* **Mapped and reachable at sandbox start:** the sandbox mounts the attached folder alongside local folders. File tools and shell commands both work.
* **Mapped later, or unreachable at sandbox start:** file tools still work, but shell commands cannot reach the drive. Copy the relevant files to a local folder before running a script or build against them.

The sandbox can stay running between sessions, so a drive that the user maps while the sandbox is already running falls into the second case until the sandbox next restarts. An attached folder below a Distributed File System (DFS) link always falls into the second case.
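
The two cases and the DFS exception can be sketched as a short decision. The `AttachedDrive` class, its fields, and `available_tools` are hypothetical names used only for illustration.

```python
from dataclasses import dataclass
from typing import Set


@dataclass
class AttachedDrive:
    """Hypothetical description of an attached folder on a network drive."""
    mapped_at_sandbox_start: bool
    reachable_at_sandbox_start: bool
    below_dfs_link: bool = False


def available_tools(drive: AttachedDrive) -> Set[str]:
    """Hypothetical helper: which tools can reach the folder."""
    tools = {"file tools"}  # file tools work in both cases
    mounted = (
        drive.mapped_at_sandbox_start
        and drive.reachable_at_sandbox_start
        and not drive.below_dfs_link
    )
    if mounted:
        tools.add("shell commands")  # the shell needs the sandbox mount
    return tools


print(sorted(available_tools(AttachedDrive(True, True))))   # ['file tools', 'shell commands']
print(sorted(available_tools(AttachedDrive(False, True))))  # ['file tools']
```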

> [!WARNING]
>
> For tasks, tell users not to attach a network folder that Windows keeps available offline through Offline Files, such as a redirected Documents folder. In that kind of folder, a shell command that the agent runs to rename or save a file can instead delete the file from both the user's computer and the file server. The command can delete the file even if the user never approved deleting files.
>
> Have users work in a folder on the computer's `C:` drive and copy the results to the network folder themselves. To keep users from attaching any network folder, list only local folders in [`allowedWorkspaceFolders`](#workspace-folder-allowlist).
>
> If a file goes missing during a task, look in the same folder for a new file with an unfamiliar name. If no such file appears, turn on **Hidden items** under **View** in File Explorer. The new file may hold the missing file's latest contents, and the user can copy it back to the original name.
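
In a large folder, a script can help find a file with an unfamiliar name. This minimal sketch only reads the folder. The `unfamiliar_files` helper is hypothetical, and it assumes that the user can supply the file names they expect to be there.

```python
import os
from typing import List, Set


def unfamiliar_files(folder: str, known_names: Set[str]) -> List[str]:
    """Hypothetical helper: list unexpected files, most recently modified first."""
    # os.scandir also returns hidden files. Nothing is renamed or written.
    with os.scandir(folder) as entries:
        found = [
            (entry.stat().st_mtime, entry.name)
            for entry in entries
            if entry.is_file() and entry.name not in known_names
        ]
    return [name for _, name in sorted(found, reverse=True)]
```

For example, a user could call `unfamiliar_files(r"Z:\Reports", {"budget.xlsx"})` on Windows, outside the sandbox, where the folder and file name are placeholders.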

The agent cannot attach a network-drive path on its own. Only the user can attach one, either in the folder picker or by clicking **Allow** if Claude Desktop asks whether the agent may access that folder. This restriction is a security boundary.

On macOS, network mounts under `/Volumes/` are treated as local folders.

## Removable drives on Windows

Users can attach a folder on a removable drive, such as a USB stick or an SD card, and file tools work there. The sandbox does not mount removable drives, so shell commands cannot reach them. Copy the relevant files to a local folder before running a script or build against them.
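
The copy step might look like this sketch, which the user would run outside the sandbox because shell commands in the sandbox can't reach the drive. The `stage_locally` helper is hypothetical.

```python
import shutil
from pathlib import Path


def stage_locally(source: str, local_root: str) -> Path:
    """Hypothetical helper: copy a folder into a local folder and return the new path."""
    destination = Path(local_root) / Path(source).name
    # copytree raises FileExistsError if the destination exists, so nothing is overwritten.
    shutil.copytree(source, destination)
    return destination
```

For example, `stage_locally(r"E:\data", r"C:\Users\ada\Documents\Claude")` on Windows copies the folder to `C:\Users\ada\Documents\Claude\data`. Both paths are placeholders.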

## WSL

You do not need Windows Subsystem for Linux (WSL) to run Claude Desktop, and there is no installation path inside WSL. Run the Windows app. Its sandbox for tasks uses the operating system's built-in virtualization, which the [readiness check](/docs/third-party/claude-desktop/installation#check-device-readiness) verifies.

To attach files that live inside WSL as a workspace folder, map the distribution's UNC path (`\\wsl$\<distro>` or `\\wsl.localhost\<distro>`) to a drive letter and attach the [mapped drive](#network-drives-on-windows), or copy the files to a local Windows folder.
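
This sketch shows which UNC path to map and where a Linux folder would then appear in the folder picker. The helper names, the `Ubuntu` distribution, the `W:` drive letter, and the folder are hypothetical examples. It assumes that the distribution's root is what gets mapped.

```python
from pathlib import PurePosixPath, PureWindowsPath


def wsl_share(distro: str) -> str:
    """Hypothetical helper: the UNC path to map for a distribution."""
    return "\\\\wsl.localhost\\" + distro


def mapped_path(letter: str, linux_path: str) -> str:
    """Hypothetical helper: where an absolute Linux path appears on the mapped drive."""
    # Assumption: the distribution's root (/) is mapped to the drive root.
    parts = PurePosixPath(linux_path).parts[1:]  # drop the leading "/"
    return str(PureWindowsPath(letter + ":\\", *parts))


print(wsl_share("Ubuntu"))                 # \\wsl.localhost\Ubuntu
print(mapped_path("W", "/home/ada/site"))  # W:\home\ada\site
```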