# Add managed MCP servers
Source: https://claude.com/docs/third-party/claude-desktop/managed-mcp-servers

Deploy remote or local MCP servers to Claude Desktop on 3P, and authenticate with OAuth, a headers helper, or a TLS client certificate.

A managed MCP server is a remote (HTTP or SSE) or local (stdio) connector that you deploy to users' devices. It appears in each user's connector list automatically, and users can't remove it.

> [!NOTE]
>
> For the Microsoft 365, web search, and GitHub servers that ship inside the app, see [Built-in connectors](/docs/third-party/claude-desktop/built-in-connectors).

## Add a server

**1. Create the entry**

Add the server where you manage your configuration:

* **Enterprise Admin Console**: in **Organization settings**, go to the **Connectors** page under **Desktop 3P**. Under **Managed MCP servers**, click **Add > Blank**.
* **[In-app configuration window](/docs/third-party/claude-desktop/in-app-configuration)**: go to **Connectors** and click **Add server**
* **MDM or a bootstrap server**: add an entry to the [`managedMcpServers`](/docs/third-party/claude-desktop/configuration#managedmcpservers) key, as in this example

```json theme={null}
[
  {
    "name": "internal-search",
    "transport": "http",
    "url": "https://mcp.example.corp",
    "oauth": true,
    "toolPolicy": { "search": "allow", "delete_document": "blocked" }
  },
  {
    "name": "ticketing",
    "transport": "http",
    "url": "https://tickets.example.corp/mcp",
    "headersHelper": "/opt/corp/bin/corp-sso-token",
    "headersHelperTtlSec": 900
  }
]
```

The `headersHelper` path in this example is for macOS and Linux. [Short-lived credentials with a headers helper](#short-lived-credentials-with-a-headers-helper) explains where to install a helper or a local server's program, and how to write the path for Windows devices.

**2. Set up authentication**

If the server requires authentication, use [OAuth sign-in](/docs/third-party/claude-desktop/mcp-sign-in), a [headers helper](#short-lived-credentials-with-a-headers-helper), or a [TLS client certificate](#tls-client-certificates).

**3. Set tool permissions**

Optionally, set each tool to `allow`, `ask`, or `blocked` in the entry's [`toolPolicy`](/docs/third-party/claude-desktop/configuration#tool-permissions-for-managed-mcp-servers).

In Claude Desktop 19.28495.1 or later, **Test this connection** in the in-app configuration window groups a remote server's tools as **Read-only tools**, **Write/delete tools**, and **Other tools**, as the server marks them. Choosing **allow**, **ask**, or **blocked** beside a group writes a `toolPolicy` row for each tool that the server lists at that time.
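
As a sketch of what those rows could look like, assume a hypothetical server that lists two read-only tools and two write/delete tools. Choosing **allow** for the first group and **ask** for the second might leave an entry like this one. The server name, URL, and tool names are made up.

```json theme={null}
{
  "name": "hypothetical-wiki",
  "transport": "http",
  "url": "https://wiki.example.corp/mcp",
  "toolPolicy": {
    "hypothetical_search_pages": "allow",
    "hypothetical_read_page": "allow",
    "hypothetical_update_page": "ask",
    "hypothetical_delete_page": "ask"
  }
}
```

Each row names one tool, so a tool that the server adds later has no row until you set one.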

With the Enterprise Admin Console and Claude Desktop 20.10192.0 or later, an administrator can copy the server's tools into the console:

1. Save the server's entry in the console, restart Claude Desktop, and sign in to the server if it needs a sign-in.
2. In Claude Desktop, open the server's page under **Plugins** and click **Copy tools**.
3. In the console, on the **Connectors** page under **Desktop 3P**, open the server's entry and paste the tools into the box under **Tool permissions**.
4. Choose a rule for each tool or group of tools, and click **Save changes**.

The console shows the tools that the server had when you copied them, so copy them again after the server's tools change.

**4. Test and deploy**

In the in-app configuration window, click **Test this connection** to see the server's tools or the error that it returns. After you save or deploy the configuration, check in Claude Desktop that the server connects. A remote server that has never connected, for example because it needs a sign-in, can appear on the **Plugins** page under **From your organization**. If it isn't there, look under **Plugins > Your plugins > Show all**.

![In-app configuration window showing a managed MCP server named sentry, with fields for name, tool policy, headers, headers helper script, Streamable HTTP transport, and URL.](https://mintcdn.com/claude-ai/JnLDSb03Rtghdgpj/images/third-party/config-window-managed-mcp.png?fit=max\&auto=format\&n=JnLDSb03Rtghdgpj\&q=85\&s=294cce4e42a951fc5479c36676c3b3b5)

A managed MCP server in the Connectors section of the in-app configuration window.

## Supported MCP servers

You can deploy any MCP server that users' devices can reach over HTTPS, whether it's public or internal. That includes the connectors in the [Claude connector directory](https://claude.com/connectors) that aren't labeled "Made by Anthropic".

Connectors with that label are hosted on Anthropic infrastructure. Apart from [Microsoft 365](/docs/third-party/claude-desktop/connectors-m365-remote), they're available only in standard Claude Desktop.

## Change, rename, or remove a server

In Claude Desktop 20.24353.0 or later, you can add, change, or remove a remote server without a restart. A running app applies the change at its [next check of the configuration](/docs/third-party/claude-desktop/bootstrap#when-configuration-changes-take-effect). The app still asks the user to restart in these cases:

* You add your first server, or remove your last server.
* The server is built in or local (`stdio`), runs a helper script, has the `policy-only` transport, or replaces web search or Web Fetch.
* You set a tool to `ask` or `blocked` or remove that rule, or you add or remove a server that has such a rule.
* You remove a server, or change its `url` or `name`, while `orgPluginSettings` is set or any server has an `ask` or `blocked` rule.
* You change `toolTimeoutSec`, or you change another setting that needs a restart at the same time.

Even before that restart, Claude can't use a managed server's tool that you set to `blocked`. Claude also can't use a server that you removed, unless the server replaces web search or Web Fetch, or you removed your last server and changed another setting at the same time.

To rename a server for users of Claude Desktop 20.24353.0 or later, set `displayName` (**Display name**) in its entry, and leave `name` as it is. Users then keep their sign-ins and their choices for the server's tools. Rules that name the server still use `name`, and earlier versions show `name`.
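
A minimal sketch of such a rename, assuming an existing server named `ticketing` and a made-up display name. Authentication keys are left out for brevity.

```json theme={null}
{
  "name": "ticketing",
  "displayName": "Hypothetical Help Desk",
  "transport": "http",
  "url": "https://tickets.example.corp/mcp"
}
```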

If you need to change `name` itself, first wait until every user has opened Claude Desktop 20.24353.0 or later at least once. If you also change the server's `url`, make the second change only after every user has opened Claude Desktop with the first change applied. Otherwise, the tools that a user turned off or blocked for that server can become available to Claude again.

## Short-lived credentials with a headers helper

To send a token in a request header, use a helper script rather than the entry's `headers`, which are for values that aren't secret. Set these keys on the server's entry:

| Key | Default | What it does |
| - | - | - |
| `headersHelper` | None | Executable that prints the request headers as a flat JSON object to stdout. |
| `headersHelperArgs` | None | List of arguments passed to the helper, one argument per item, in order. Arguments are visible in the app log and to other processes on the device, so don't put secrets in them. An app version that doesn't read this key runs the helper with no arguments. |
| `headersHelperTtlSec` | 300 | Seconds the returned headers stay valid. |
| `headersHelperRefreshBufferSec` | 60 | Seconds before expiry that the helper re-runs. Set it above the helper's typical runtime. |
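
A sketch of an entry that sets all four keys, with a macOS or Linux path. The `--hypothetical-audience` argument and the timing values are assumptions; use the arguments that your own helper accepts.

```json theme={null}
{
  "name": "ticketing",
  "transport": "http",
  "url": "https://tickets.example.corp/mcp",
  "headersHelper": "/opt/corp/bin/corp-sso-token",
  "headersHelperArgs": ["--hypothetical-audience", "tickets"],
  "headersHelperTtlSec": 900,
  "headersHelperRefreshBufferSec": 90
}
```

With these values, the helper should re-run about 810 seconds (900 minus 90) after it returns its headers.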

Install the helper on every device in a folder that only administrators can change, because Claude Desktop runs the helper under each user's operating-system account. Do the same for any script that `headersHelperArgs` names. On Windows, use a folder under `C:\Program Files`, and write the full path with its drive letter, not a variable such as `%ProgramFiles%`.

When one configuration serves Windows devices and macOS or Linux devices, put the Windows path in `headersHelper` and the other paths under `platformOverrides`, where `darwin` means macOS. In JSON, double each backslash in a Windows path:

```json theme={null}
{
  "name": "ticketing",
  "transport": "http",
  "url": "https://tickets.example.corp/mcp",
  "headersHelper": "C:\\Program Files\\Corp\\corp-sso-token.exe",
  "platformOverrides": {
    "darwin": { "headersHelper": "/opt/corp/bin/corp-sso-token" },
    "linux": { "headersHelper": "/opt/corp/bin/corp-sso-token" }
  }
}
```

The [`managedMcpServers` schema](/docs/third-party/claude-desktop/configuration#managedmcpservers) lists the settings that `platformOverrides` accepts. Follow these rules when you use `platformOverrides`:

* **Whole values**: each value under `platformOverrides` replaces the entry's whole value on that operating system, so write a list such as `args` in full
* **Earlier versions**: a Claude Desktop version from before `platformOverrides` uses the entry's own values on every device, so update macOS and Linux devices before you move their paths. The [configuration changelog](/docs/third-party/claude-desktop/configuration-changelog) records when `platformOverrides` became available.
* **Local (`stdio`) entries**: put the Windows values of `command`, `envHelper`, and `args` in the entry and the other systems' values under `platformOverrides`. Install each file that `command`, `envHelper`, and `args` name, and any script that `envHelperArgs` names, in a folder that only administrators can change.
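
Applied to a local server, these rules might look like the following sketch. The program name, the `--hypothetical-config` flag, and the file paths are assumptions.

```json theme={null}
{
  "name": "hypothetical-local-index",
  "transport": "stdio",
  "command": "C:\\Program Files\\Corp\\hypothetical-index.exe",
  "args": ["--hypothetical-config", "C:\\Program Files\\Corp\\index.json"],
  "platformOverrides": {
    "darwin": {
      "command": "/opt/corp/bin/hypothetical-index",
      "args": ["--hypothetical-config", "/opt/corp/etc/index.json"]
    },
    "linux": {
      "command": "/opt/corp/bin/hypothetical-index",
      "args": ["--hypothetical-config", "/opt/corp/etc/index.json"]
    }
  }
}
```

Each override repeats the flag as well as the path, because the override replaces the whole `args` list.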

The headers helper follows the [`inferenceCredentialHelper`](/docs/third-party/claude-desktop/credential-helper) execution model, with these differences: a 30-second time limit, no `CLAUDE_HELPER_CONTEXT`, and no prompting for input. The helper applies only to servers provisioned through managed configuration and never replaces the `Authorization` header on `oauth` entries.
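
For illustration, a helper's stdout could look like this flat object of header names and values. The token and the `X-Hypothetical-Tenant` header are placeholders; your server decides which headers it needs.

```json theme={null}
{
  "Authorization": "Bearer HYPOTHETICAL_SHORT_LIVED_TOKEN",
  "X-Hypothetical-Tenant": "corp"
}
```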

Claude Desktop also re-runs the helper when the server answers HTTP 401 or 403, and retries the request once if the headers changed. If the helper fails on an open connection, Claude Desktop keeps the current headers. If the helper fails while the server is connecting, Claude Desktop shows the server as needing authentication.

## Local servers that ask the user questions

In Claude Desktop 20.12914.0 or later, a local (`stdio`) server in `managedMcpServers` can show the user a form with a question while Claude calls one of its tools. The first such call after the app starts still fails, and Claude is told to retry it. After that, each task, chat, and Code session that uses the server starts its own process, so the server's program runs more than once on the device. If a second process quits at startup, Claude Desktop continues with the first one, and forms still fail. If a second process would do harm, for example because it uses up a license, set each tool that shows such a form to `blocked` in the entry's `toolPolicy`.
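
A minimal sketch, assuming a hypothetical licensed program with one tool that shows a form. The server name, path, and tool names are made up.

```json theme={null}
{
  "name": "hypothetical-licensed-tool",
  "transport": "stdio",
  "command": "/opt/corp/bin/hypothetical-licensed-tool",
  "toolPolicy": {
    "hypothetical_lookup": "allow",
    "hypothetical_confirm_with_form": "blocked"
  }
}
```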

## TLS client certificates

When a remote server in `managedMcpServers` requires a TLS client certificate (mutual TLS), Claude Desktop presents the first matching certificate from the operating system's certificate store.
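
A sketch of a remote server entry, with a made-up name and URL:

```json theme={null}
{
  "name": "hypothetical-mtls-server",
  "transport": "http",
  "url": "https://mtls.example.corp/mcp"
}
```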

Have the server reject the TLS handshake or answer HTTP 403 when no certificate is presented. If the server accepts the connection without a certificate, tool calls reach the server without one. **Test this connection** can pass either way, so also check that the server connects under **Plugins > Your plugins > Show all**.

* **Refused connections in the server's log**: Claude Desktop first connects without a certificate each time. It connects again with the certificate if the server rejects the TLS handshake, resets the connection, or answers with HTTP 400, 403, 495, or 496. After any other answer, such as HTTP 401, Claude Desktop doesn't present the certificate.
* **Endpoints that get no certificate**: Claude Desktop presents no certificate to a server that only a plugin declares, or to an authorization server on another host. For either endpoint, put a gateway or reverse proxy that asks for no client certificate in front of it. Authenticate the connection to a plugin's server with headers or OAuth.

## Exchange files with managed servers

In Claude Desktop 19.28495.1 or later, Claude can exchange files with your `http` servers that support it.

* **Uploads**: set [`mcpFileUploadsEnabled`](/docs/third-party/claude-desktop/configuration#mcpfileuploadsenabled) to `true` to let Claude send files from the session's folders and, in a task, files that the user attached
* **Downloads**: set [`mcpFileDownloadsEnabled`](/docs/third-party/claude-desktop/configuration#mcpfiledownloadsenabled) to `true` to let Claude save the files that these servers offer for download

Set these keys in your managed configuration, outside any server's entry. Each key covers all the `http` entries in `managedMcpServers`. Both keys are off by default, and neither works in a [HIPAA-ready](https://support.claude.com/en/articles/13296973-hipaa-ready-enterprise-plans) organization on the [Enterprise Admin Console](/docs/third-party/claude-desktop/admin-console), or in Code sessions on an SSH host. In Code sessions in WSL, both keys require Claude Desktop 20.24353.0 or later.
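
A sketch of where the keys sit in a JSON configuration, for example for non-MDM users or a bootstrap server. The MDM keys are `mcpFileUploadsEnabled` and `mcpFileDownloadsEnabled`.

```json theme={null}
{
  "mcp": {
    "fileUploadsEnabled": true,
    "fileDownloadsEnabled": true
  }
}
```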

> [!NOTE]
>
> Some tools return a file inside their result, such as a Google Drive download or a Gmail attachment. Claude saves such a file even where `mcpFileDownloadsEnabled` is off, and asks no separate question about the file. To control these files, set the tool to `ask` or `blocked` in [`toolPolicy`](/docs/third-party/claude-desktop/configuration#tool-permissions-for-managed-mcp-servers).

If a server keeps its files at an `https` address on another host, add that host by its full name to your [egress allowlist](/docs/third-party/claude-desktop/web-tools#set-the-egress-allowlist). Claude's shell commands and Web Fetch can then reach that host too.
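
The following sketch combines both controls: an `ask` rule for a tool that returns a file inside its result, and an allowlist entry for a separate file host. It assumes that the allowlist is the `allowedEgressHosts` key written as a list of host names. The server, tool, and host names are made up.

```json theme={null}
{
  "allowedEgressHosts": ["hypothetical-blobs.example.corp"],
  "managedMcpServers": [
    {
      "name": "hypothetical-file-store",
      "transport": "http",
      "url": "https://files-mcp.example.corp/mcp",
      "toolPolicy": { "hypothetical_get_attachment": "ask" }
    }
  ]
}
```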

### Send files to Gmail, Google Drive, and Microsoft 365

In Claude Desktop 20.10192.0 or later, `mcpFileUploadsEnabled` also lets Claude send files to the following servers. If the key is already `true` in your configuration, Claude can do so as soon as a device updates.

| Server in `managedMcpServers` | What Claude can do | Size limit |
| - | - | - |
| Google's Gmail server | Attach files to emails and drafts | 10 MB for each file, and 23 MB for each email |
| Google's Drive server | Upload files | About 7 MB for each file |
| The [remote Microsoft 365 connector](/docs/third-party/claude-desktop/connectors-m365-remote) that Anthropic hosts, or a server that your organization hosts with Anthropic's `sharepoint_upload_file` or `sharepoint_update_file` tool | Save files to OneDrive and SharePoint | 10 MB for each file |

Claude can also send files to Google's servers behind your own gateway, if the gateway passes on the names and descriptions of Google's tools. A user can also upload a file to Google Drive with the **Google Drive** button on the file's card, unless the server's `toolPolicy` blocks `create_file`.
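
To stop those uploads, an entry could block `create_file` as in this sketch. It assumes a Drive server behind a hypothetical gateway that uses OAuth; the name and URL are made up.

```json theme={null}
{
  "name": "hypothetical-drive-gateway",
  "transport": "http",
  "url": "https://drive-gateway.example.corp/mcp",
  "oauth": true,
  "toolPolicy": { "create_file": "blocked" }
}
```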

### Let users add files with @

In Claude Desktop 20.12914.0 or later, set [`mcpFileMentionsEnabled`](/docs/third-party/claude-desktop/configuration#mcpfilementionsenabled) to `true` to let users type @ in a chat or a task and pick a file from their own Google Drive or Box. Each service needs its own entry in `managedMcpServers`: Box's own server, or Google's Drive server, which can be behind your gateway. The key is off by default. In the [Enterprise Admin Console](/docs/third-party/claude-desktop/admin-console), the setting is **Let members add files with @**, and it has no effect in a [HIPAA-ready](https://support.claude.com/en/articles/13296973-hipaa-ready-enterprise-plans) organization.

What a user types after @ goes to Google Drive or Box before the user sends the message. No files are listed when [`mcpPersistentAlwaysAllowEnabled`](/docs/third-party/claude-desktop/configuration#mcppersistentalwaysallowenabled) is `false`, or when `toolPolicy` sets the server's search tool to `ask` or `blocked`.
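
A sketch of a `managedMcpServers` value that meets these conditions, for a hypothetical gateway in front of Google's Drive server, with `mcpFileMentionsEnabled` set to `true` and `mcpPersistentAlwaysAllowEnabled` at its default of `true`. The entry has no `ask` or `blocked` rule for the search tool.

```json theme={null}
[
  {
    "name": "hypothetical-drive-gateway",
    "transport": "http",
    "url": "https://drive-gateway.example.corp/mcp",
    "oauth": true
  }
]
```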

### Approvals and size limits for files

In Claude Desktop 19.56994.0 or later, these rules apply to the files that Claude exchanges with a managed server:

* **Approval**: Claude asks the user once before it sends the first file to a server, and once before it saves the first file that the server offers for download, even in **Auto mode** and bypass permissions mode. After the user approves, the tool's policy and the permission mode decide whether Claude asks before a call.
* **Files outside the session's folders**: in a Code session on the device, Claude can also send a file from outside the session's folders. Claude asks the user about each such file, except in bypass permissions mode. With [`blockReadsOutsideWorkingDirectories`](/docs/third-party/claude-desktop/configuration#blockreadsoutsideworkingdirectories) set to `true`, Claude can't send these files.
* **Duration of an approval**: an approval lasts until the user disconnects the server, or you remove the server's entry or change its `url`. With [`mcpPersistentAlwaysAllowEnabled`](/docs/third-party/claude-desktop/configuration#mcppersistentalwaysallowenabled) set to `false`, an approval lasts only for the session.
* **File size**: each file that Claude sends can be up to 499 MB, or less for [Gmail, Google Drive, and Microsoft 365](#send-files-to-gmail-google-drive-and-microsoft-365). Each file that Claude saves can be up to 500 MB. In Claude Desktop 20.12914.0 or later, Claude can save up to 1,000 files from one call in a Code session, each up to 5 GB and together up to 50 GB.
* **Photos**: in Claude Desktop 20.10192.0 or later, Claude Desktop removes the location and camera details from a JPEG, PNG, WebP, HEIC, or AVIF photo before it sends the photo. Details that Claude Desktop can't read stay in the photo. Photos that Claude uploads to Google Drive keep the location and camera details if the user signed in to Google's own Drive server, and not to a gateway in front of that server. People who can open such a photo in Drive can then see where it was taken.
* **Refused hosts**: if Claude Desktop refuses a file's host, `main.log` in the [logs directory](/docs/third-party/claude-desktop/data-storage#where-data-lives) names that host
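
One possible stricter setup, sketched as keys and values in your managed configuration, allows file exchange but stops Claude from sending files from outside the session's folders in a Code session on the device, and limits each approval to the session. The combination is an illustration, not a recommended default.

| Key | Value |
| - | - |
| `mcpFileUploadsEnabled` | `true` |
| `mcpFileDownloadsEnabled` | `true` |
| `blockReadsOutsideWorkingDirectories` | `true` |
| `mcpPersistentAlwaysAllowEnabled` | `false` |

The last key has a side effect: while it's `false`, the @ file picker lists no files.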

In versions before 19.56994.0, Claude asks no separate question about files, and the files in one call can total up to 100 MB when sending and 25 MB when saving.

### Let a scheduled task exchange files

In Claude Desktop 19.56994.0 or later, a scheduled task that runs on its own exchanges no files with a server until its user approves, apart from files [inside a tool's result](#exchange-files-with-managed-servers). Sending and saving each need their own approval. This also applies to existing tasks, so tell their users before you update.

What the user has to do depends on your value of [`mcpScheduledTaskApprovalLifetimeDays`](/docs/third-party/claude-desktop/configuration#mcpscheduledtaskapprovallifetimedays):

* **Not set**: the user asks Claude, in a task or a local Code session, to exchange a file with that server, and approves. With `mcpPersistentAlwaysAllowEnabled` set to `false`, that approval ends with the session, so runs that nobody attends exchange no files.
* **`1` or more**: the user starts a run of the scheduled task and approves in that run. The approval covers only that scheduled task and lasts for that many days, even where `mcpPersistentAlwaysAllowEnabled` is `false`. Approvals from other sessions don't count.
* **`0`**: no approval counts, so runs that nobody attends exchange no files.
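
As a sketch of the `1` or more case, in a JSON configuration with an arbitrary lifetime of seven days:

```json theme={null}
{
  "mcp": {
    "fileUploadsEnabled": true,
    "fileDownloadsEnabled": true,
    "scheduledTaskApprovalLifetimeDays": 7
  }
}
```

A user who approves during a run should then cover that one scheduled task for seven days.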

In Claude Desktop 20.10192.0 or later, a user who is at the computer during a run can also allow files in that run, whatever the value of the key. When the user allows a tool call in the run and the call sends or returns a file, Claude asks about the file, unless the approval prompt already showed it. If the user doesn't answer within five minutes, Claude doesn't exchange the file.

A value of `1` or more also lets users save approvals in scheduled tasks [for other connector tools and for deleting files in a folder](/docs/third-party/claude-desktop/configuration#tool-approvals-on-scheduled-tasks).

## Checks of who can read a file or an email

In Claude Desktop 20.24353.0 or later, if `managedMcpServers` has a Google Drive or Gmail server, Claude can check the audience before it acts. Before it writes to a Google Drive file or folder, it can check whether people outside your organization can read the item. Before it sends an email, it can check whether people outside your organization would receive it.

For this check, Claude Desktop reads the item's sharing list in Google Drive, and can list up to ten of the user's own files, without asking the user. Claude Desktop uses only Google Drive tools that Claude can also use without asking.

To turn off the check, add `mcp__mcp-registry__audience_information` to [`disabledBuiltinTools`](/docs/third-party/claude-desktop/configuration#disabledbuiltintools). The tool pickers in the in-app configuration window and the Enterprise Admin Console don't list that name, so [import your full configuration as JSON](/docs/third-party/claude-desktop/admin-console-migration#start-from-an-existing-configuration-file) with the name added. In the console, the import replaces your configuration, so start from [the current configuration](/docs/third-party/claude-desktop/admin-console-api#read-the-configuration).
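
A sketch of the key to merge into that file, assuming that `disabledBuiltinTools` is a list of tool names. It isn't a full configuration, so keep your other keys and any names that are already in the list.

```json theme={null}
{
  "disabledBuiltinTools": ["mcp__mcp-registry__audience_information"]
}
```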

## Background jobs in Code sessions

In Claude Desktop 19.28495.1 or later, a Code session can run a tool as a background job if the tool belongs to a remote server that Claude Desktop connects. Claude ends its turn, and starts a new turn by itself when the job ends.

To turn these jobs off, set `CLAUDE_CODE_DISABLE_MCP_TASKS` to `1` under `env` in Claude Code [managed settings](/docs/third-party/claude-desktop/code#interaction-with-claude-code%E2%80%99s-own-managed-settings). New managed settings can replace Claude Desktop's policy, including the sandbox, so follow [Add a key to Claude Code managed settings](/docs/third-party/claude-desktop/code-managed-settings).
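
A minimal sketch of the fragment to add, assuming that the value is written as a string like other environment variables. It shows only this key, not a complete managed settings file.

```json theme={null}
{
  "env": {
    "CLAUDE_CODE_DISABLE_MCP_TASKS": "1"
  }
}
```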

## MCP Apps

Some connectors return [MCP Apps](/docs/connectors/building/mcp-apps/getting-started), interactive widgets that Claude Desktop renders in place of a plain-text tool result. Each widget loads in a sandboxed iframe on `*.claudemcpcontent.com`.

To show widgets, leave [`disableNonessentialServices`](/docs/third-party/claude-desktop/configuration#disablenonessentialservices) unset or `false`, and allow the widget hosts listed in [Firewall rules](/docs/third-party/claude-desktop/firewall) at your perimeter firewall. Setting the key to `true` blocks `*.claudemcpcontent.com`, so the conversation shows an error in place of the widget.

In Claude Desktop 20.10192.0 or later, a remote managed server's widget can embed public websites, such as a map or a video player. This doesn't work in a [HIPAA-ready](https://support.claude.com/en/articles/13296973-hipaa-ready-enterprise-plans) organization on the [Enterprise Admin Console](/docs/third-party/claude-desktop/admin-console). Claude Desktop shows a website only if the widget names the website's host in full, and [`allowedEgressHosts`](/docs/third-party/claude-desktop/web-tools#set-the-egress-allowlist) covers that host with an entry that isn't an object. While `allowedEgressHosts` is unset, widgets show no websites. Claude's shell commands and Web Fetch can also reach a host that you add for a widget.
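
A sketch of the two keys together, assuming a widget that names the made-up host `hypothetical-maps.example.com`, and assuming that a plain string is the entry form that isn't an object.

```json theme={null}
{
  "disableNonessentialServices": false,
  "allowedEgressHosts": ["hypothetical-maps.example.com"]
}
```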

In Claude Desktop 20.12914.0 or later, when a widget sends Claude a message in a chat or a task, the question that the user sees also offers **Always allow**, as in Code sessions. If the user chooses it, Claude acts on that widget's messages without a click from the user in every open chat, task, and Code session. An **Always allow** that the user gave in a Code session before the update also counts in chats and tasks. To remove the choice, set [`mcpPersistentAlwaysAllowEnabled`](/docs/third-party/claude-desktop/configuration#mcppersistentalwaysallowenabled) or [`mcpWriteToolsAlwaysAllowEnabled`](/docs/third-party/claude-desktop/configuration#mcpwritetoolsalwaysallowenabled) to `false`.
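
A minimal sketch with the second key, assuming a top-level key in a JSON configuration. It may suit you better if you rely on the @ file picker, which lists no files while `mcpPersistentAlwaysAllowEnabled` is `false`.

```json theme={null}
{
  "mcpWriteToolsAlwaysAllowEnabled": false
}
```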

### MCP Apps in Code sessions

In a Code session on the device or in WSL, an MCP server that Claude Code connects itself can also return an MCP App. Claude Desktop shows that widget in a frame that the app serves itself, not on `*.claudemcpcontent.com`. This requires Claude Desktop 19.9903.0 or later.

* **Tool calls**: in Claude Desktop 20.3155.0 or later, the widget can call the tools of its own server, even without a click from the user. Earlier versions don't let the widget call tools. Claude Code applies its permission rules, the session's permission mode, and your hooks to each call, so a call that a rule or the mode allows runs without a prompt. To block a tool, or to have Claude Code ask before each call, add a deny or ask [permission rule](https://code.claude.com/docs/en/permissions) for the tool to Claude Code's [managed settings](/docs/third-party/claude-desktop/code#interaction-with-claude-code%E2%80%99s-own-managed-settings). If the device or the WSL distribution has no managed settings yet, first read [Add a key to Claude Code managed settings](/docs/third-party/claude-desktop/ssh-access#add-a-key-to-claude-code-managed-settings). Otherwise, the new settings can replace the policy that Claude Desktop supplies to Claude Code, or end WSL sessions.
* **Network access**: the widget can load only from public websites that it names and that [`allowedEgressHosts`](/docs/third-party/claude-desktop/web-tools#how-the-egress-allowlist-applies-in-code-sessions) allows, so a widget that needs any other host can stay blank.
* **With `allowedEgressHosts` unset**: the widget loads from no website where [the unset key turns on the sandbox](/docs/third-party/claude-desktop/web-tools#unset-allowlist-in-code-sessions). On a device with only the local configuration file, the widget loads from every public website that it names.
* **With `disableNonessentialServices` set to `true`**: the conversation shows the plain tool result
* **Availability**: Code sessions on an SSH host don't show these widgets. In an organization managed from the [Enterprise Admin Console](/docs/third-party/claude-desktop/admin-console), Claude Desktop doesn't show them if the organization is [HIPAA-ready](https://support.claude.com/en/articles/13296973-hipaa-ready-enterprise-plans).
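
The deny and ask rules for tool calls could be sketched as this fragment of Claude Code's managed settings, assuming the `mcp__<server>__<tool>` rule form. The server and tool names are hypothetical.

```json theme={null}
{
  "permissions": {
    "deny": ["mcp__hypothetical-dashboard__delete_report"],
    "ask": ["mcp__hypothetical-dashboard__publish_report"]
  }
}
```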

### MCP Apps from user-added local servers

The widget of a local MCP server that the user added in Claude Desktop, under **Settings > Developer** or as an extension, can call tools. In a Code session on the device or in WSL, that widget can call its own server's tools with no approval prompt, even a tool that the user turned off or set to **Blocked** for Claude.

Claude Desktop refuses the widget's call to a tool that your organization's settings block, for example a tool that you list in [`disabledBuiltinTools`](/docs/third-party/claude-desktop/configuration#disabledbuiltintools) as `mcp__<server>__<tool>`. When the widget calls a tool that your settings set to `ask`, Claude Desktop 20.3155.0 or later asks the user about each call, and refuses the call if the user doesn't allow it within 45 seconds. Earlier versions refuse such a call without asking. Versions before 19.28495.1 also refuse a call to a tool that the user turned off or set to **Blocked**.
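
A sketch of such a block, assuming a hypothetical user-added server named `hypothetical-notes` with a tool named `delete_note`:

```json theme={null}
{
  "disabledBuiltinTools": ["mcp__hypothetical-notes__delete_note"]
}
```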

## Troubleshoot a managed server

> [!NOTE]
>
> For OAuth errors, see [Troubleshoot sign-in](/docs/third-party/claude-desktop/mcp-sign-in#troubleshoot-sign-in).

* **The server is missing, and the app reports a configuration error**: check that the entry has a `transport`, which every entry other than a built-in server needs. Claude Desktop doesn't read `type`, the field name that a plugin's `.mcp.json` file uses.
* **The connection test reports that redirects are not followed**: put the server's final address in `url`, including any trailing slash. Claude Desktop 20.10192.0 or later follows an HTTP 307 or 308 redirect from a managed server if all that it changes is a slash at the end of the address, and follows no other redirect from an `http` server. Earlier versions follow no redirect from a managed server. No version follows a redirect from the server's authorization server on metadata and token requests.
* **A user's local server shows "Replaced by organization’s server"**: the user's server has the same or a similar name as your server, so Claude Desktop doesn't start the user's server. To use both, the user renames their server in the file that **Edit config** opens.
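
A sketch of an entry that avoids the first two problems: it sets `transport` rather than `type`, and `url` holds the final address. It assumes a hypothetical server whose final address ends in a slash.

```json theme={null}
{
  "name": "hypothetical-corp-search",
  "transport": "http",
  "url": "https://search.example.corp/mcp/"
}
```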