# Deploy Claude Desktop on 3P with Amazon Bedrock Mantle
Source: https://claude.com/docs/third-party/claude-desktop/mantle

Configure Claude Desktop on 3P to use Claude models through Amazon Bedrock Mantle's Anthropic-native API surface

Amazon Bedrock Mantle is Amazon Bedrock's Anthropic-native API surface. Unlike the standard [Amazon Bedrock provider](/docs/third-party/claude-desktop/bedrock), Mantle speaks the Anthropic Messages API directly and authenticates with a bearer token rather than the AWS SigV4 credential chain, so no AWS CLI, named profile, or IAM Identity Center setup is needed on the device.

## Choose an authentication approach

Mantle supports a bearer token only. There is no in-app AWS sign-in or named-profile support for this provider; if you need per-user IAM Identity Center authentication, use the standard [Amazon Bedrock provider](/docs/third-party/claude-desktop/bedrock) instead.

| Scenario | Use | Notes |
| - | - | - |
| Any Mantle deployment | [Bearer token](#bearer-token) (`inferenceBedrockBearerToken`) | A long-lived token distributed in the managed profile. |
| Token must not be stored statically | [Credential helper](/docs/third-party/claude-desktop/configuration#inferencecredentialhelper) (`inferenceCredentialHelper`) | An executable that prints the bearer token to stdout at runtime. |
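
A minimal sketch of a credential helper for macOS, assuming the token was saved in the user's Keychain ahead of time. The service name `example-mantle-token` is hypothetical.

```python
#!/usr/bin/env python3
"""Example credential helper: print the Mantle bearer token to stdout."""
import subprocess
import sys

# Assumption: the token is a Keychain generic password stored under this
# hypothetical service name. The -w flag prints only the password.
KEYCHAIN_COMMAND = [
    "security", "find-generic-password", "-s", "example-mantle-token", "-w",
]


def fetch_token(command: list) -> str:
    """Run a secret-lookup command and return its trimmed output."""
    result = subprocess.run(command, capture_output=True, text=True, check=True)
    token = result.stdout.strip()
    if not token:
        raise ValueError("the lookup command returned an empty token")
    return token


def main() -> int:
    try:
        # stdout carries the token and nothing else.
        print(fetch_token(KEYCHAIN_COMMAND))
    except (OSError, subprocess.CalledProcessError, ValueError) as exc:
        # Diagnostics go to stderr so they are never mistaken for a token.
        print(f"credential helper failed: {exc}", file=sys.stderr)
        return 1
    return 0


# The `security` tool exists only on macOS.
if __name__ == "__main__" and sys.platform == "darwin":
    sys.exit(main())
```

To use a different secret store, replace `KEYCHAIN_COMMAND` with that store's lookup command.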

## Set up AWS

1. Enable Claude models in your AWS account, as described in the first step of [Set up AWS](/docs/third-party/claude-desktop/bedrock#set-up-aws) on the Amazon Bedrock page. Skip the IAM Identity Center steps on that page.
2. In the Amazon Bedrock console for that account, go to [**API keys**](https://console.aws.amazon.com/bedrock/home#/api-keys) and generate a key. This Amazon Bedrock API key is your Mantle bearer token. To choose between a long-term and a short-term key, see [API keys](https://docs.aws.amazon.com/bedrock/latest/userguide/api-keys.html) in the AWS documentation.

## Prepare devices

### Bearer token

No per-device preparation is required. Place the Mantle bearer token in the managed configuration as `inferenceBedrockBearerToken`.

The app reaches `bedrock-mantle.<region>.api.aws` (or the host in `inferenceBedrockBaseUrl` if you set one). This host is included automatically in the **Egress** section of the in-app configuration window. The `.api.aws` zone has no FIPS endpoint variant.
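
If you build firewall allowlists from your configuration values, the host rule can be sketched as follows. The function name and the `gateway.example.com` URL are hypothetical, and the **Egress** section remains the authoritative list.

```python
from typing import Optional
from urllib.parse import urlsplit


def mantle_egress_host(region: str, base_url: Optional[str] = None) -> str:
    """Return the inference host to allow (hypothetical helper)."""
    if base_url:
        # inferenceBedrockBaseUrl replaces the default host.
        host = urlsplit(base_url).hostname
        if host is None:
            raise ValueError("base URL must include https:// and a host")
        return host
    # Default Mantle host for the configured region.
    return f"bedrock-mantle.{region}.api.aws"


print(mantle_egress_host("us-east-1"))
# bedrock-mantle.us-east-1.api.aws

# Hypothetical gateway URL.
print(mantle_egress_host("us-east-1", "https://gateway.example.com/anthropic"))
# gateway.example.com
```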

## Configure the app

1. On an evaluation device, open the [in-app configuration window](/docs/third-party/claude-desktop/in-app-configuration#open-the-configuration-window) (**Developer > Configure Third-Party Inference…**).
2. In the **Connection** section, set **Inference provider** to **Bedrock Mantle**.
3. In the credentials card, fill in the [connection fields](#connection-fields).
4. Under **Models**, add at least one **Model list** entry. Mantle has no model-list endpoint, so model discovery is not available and `inferenceModels` is required.
5. Click **Export** to produce a `.mobileconfig` (macOS) or `.reg` (Windows) file, and [deploy the file with MDM](/docs/third-party/claude-desktop/mdm).

### Connection fields

Enter the values for the authentication approach that you chose:

| Field | Value |
| - | - |
| Credential kind | **Static API key**, or **Helper script** for a [credential helper](/docs/third-party/claude-desktop/configuration#inferencecredentialhelper) |
| AWS region | For example, `us-east-1` |
| AWS bearer token | Your Mantle bearer token, when **Credential kind** is **Static API key** |
| Bedrock base URL | *Optional* |

If you set **Bedrock base URL**, provide the full SDK base URL including the `/anthropic` path (for example `https://bedrock-mantle.us-east-1.api.aws/anthropic`); it replaces the default `bedrock-mantle.<region>.api.aws/anthropic` endpoint.
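
To try a base URL and token before you export the profile, you could send one small request. This sketch uses the standard Python SDK client, with `base_url` set to the Mantle base URL and the bearer token passed as `api_key`. The `MANTLE_TOKEN` and `MANTLE_MODEL` environment variables are hypothetical.

```python
import os

from anthropic import Anthropic


def build_client(base_url: str, token: str) -> Anthropic:
    """Build a client for the Mantle base URL without sending a request."""
    return Anthropic(base_url=base_url, api_key=token)


# Hypothetical variables: the request is sent only when both are set.
token = os.environ.get("MANTLE_TOKEN")
model = os.environ.get("MANTLE_MODEL")
if token and model:
    client = build_client(
        "https://bedrock-mantle.us-east-1.api.aws/anthropic", token
    )
    message = client.messages.create(
        model=model,
        max_tokens=16,
        messages=[{"role": "user", "content": "ping"}],
    )
    print(message.stop_reason)
```

Set `MANTLE_MODEL` to one of the IDs that you plan to add to **Model list**, because Mantle can't list models for you.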

### Configuration keys

Mantle reuses the `inferenceBedrock*` key names. Only `inferenceBedrockRegion`, `inferenceBedrockBearerToken`, and `inferenceBedrockBaseUrl` apply; the other keys below (`inferenceBedrockProfile`, `inferenceBedrockSso*`, `inferenceBedrockAwsDir`, `inferenceBedrockAwsCliPath`, `inferenceBedrockServiceTier`) are ignored for this provider.
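
When you adapt a profile from the standard Amazon Bedrock provider, a quick check can flag leftover keys and missing values. This is a sketch, assuming you have already loaded the configuration into a flat dictionary. The `lint_mantle_config` helper and the sample values are hypothetical.

```python
IGNORED_KEYS = {
    "inferenceBedrockProfile",
    "inferenceBedrockAwsDir",
    "inferenceBedrockAwsCliPath",
    "inferenceBedrockServiceTier",
}
IGNORED_PREFIX = "inferenceBedrockSso"


def lint_mantle_config(config: dict) -> list:
    """Return warnings for a Mantle configuration (hypothetical helper)."""
    warnings = [
        f"{key} is ignored for Mantle"
        for key in sorted(config)
        if key in IGNORED_KEYS or key.startswith(IGNORED_PREFIX)
    ]
    # Mantle has no model-list endpoint, so models must be listed explicitly.
    if not config.get("inferenceModels"):
        warnings.append("inferenceModels is required")
    # The token comes from a static value or from a credential helper.
    if not (
        config.get("inferenceBedrockBearerToken")
        or config.get("inferenceCredentialHelper")
    ):
        warnings.append("set a bearer token or a credential helper")
    return warnings


# Hypothetical sample: a profile copied from the standard Bedrock provider.
sample = {
    "inferenceBedrockRegion": "us-east-1",
    "inferenceBedrockBearerToken": "placeholder",
    "inferenceBedrockProfile": "default",
}
for warning in lint_mantle_config(sample):
    print(warning)
# inferenceBedrockProfile is ignored for Mantle
# inferenceModels is required
```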

For what each label means, see [Entry labels](/docs/third-party/claude-desktop/configuration#entry-labels).

#### `inferenceBedrockRegion`

string

Since 1.2581.0

**AWS region.** AWS region for the Bedrock runtime endpoint.

***

#### `inferenceBedrockBaseUrl`

string

Consent required (A value that a bootstrap server delivers applies only after the user approves it, unless machine-scoped device management set that server's address. The `trustBootstrapDelivery` key overrides that default. A value set in an MDM profile, the local configuration file, or the Enterprise Admin Console needs no approval.)

Origin-pinned (A URL that a bootstrap server delivers must share the origin of `bootstrapUrl`, or Claude Desktop drops it. The limit is lifted when `bootstrapOidc` is set, and it does not apply to a value set in an MDM profile, the local configuration file, or the Enterprise Admin Console.)

Since 1.2581.0

**Bedrock base URL.** For VPC endpoints or gateway proxies. Enter `https://` and the host, plus any path it needs. Amazon’s Bedrock Mantle hosts need `/anthropic`.
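
The origin-pinned rule for bootstrap-delivered values can be sketched as follows, assuming "origin" has its usual web meaning of scheme, host, and port. The helper names and the `example.com` URLs are hypothetical, and this is not Claude Desktop's own check.

```python
from urllib.parse import urlsplit

DEFAULT_PORTS = {"http": 80, "https": 443}


def origin(url: str) -> tuple:
    """Assumption: an origin is (scheme, host, port); the path is ignored."""
    parts = urlsplit(url)
    return (parts.scheme, parts.hostname, parts.port or DEFAULT_PORTS.get(parts.scheme))


def delivered_url_is_kept(base_url: str, bootstrap_url: str, oidc_is_set: bool) -> bool:
    """Model the rule for a URL that a bootstrap server delivers."""
    # Setting bootstrapOidc lifts the same-origin limit.
    return oidc_is_set or origin(base_url) == origin(bootstrap_url)


BOOTSTRAP = "https://config.example.com/bootstrap"  # hypothetical bootstrapUrl
MANTLE = "https://bedrock-mantle.us-east-1.api.aws/anthropic"

print(delivered_url_is_kept("https://config.example.com/anthropic", BOOTSTRAP, False))  # True
print(delivered_url_is_kept(MANTLE, BOOTSTRAP, False))  # False
print(delivered_url_is_kept(MANTLE, BOOTSTRAP, True))  # True
```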

***

#### `inferenceBedrockServiceTier`

enum

Since 1.5186.0

**Bedrock service tier.** Sent as the `X-Amzn-Bedrock-Service-Tier` header. Leave unset for on-demand.

One of: `flex`, `priority`

***

#### `inferenceBedrockBearerToken`

string

Since 1.2581.0

**AWS bearer token.** Static bearer token for inference. For providers that support profile or helper-script credentials, prefer those.

***

#### `inferenceBedrockSsoStartUrl`

string

Consent required

Since 1.6259.0

**AWS SSO start URL.** Enables in-app AWS sign-in (no AWS CLI needed). Set with the three SSO fields below.

***

#### `inferenceBedrockSsoRegion`

string

Consent required

Since 1.6259.0

**AWS SSO region.** IAM Identity Center home region.

***

#### `inferenceBedrockSsoAccountId`

string

Consent required

Since 1.6259.0

**AWS SSO account ID.** 12-digit AWS account ID assigned to users in IAM Identity Center.

***

#### `inferenceBedrockSsoRoleName`

string

Consent required

Since 1.6259.0

**AWS SSO role name.** IAM Identity Center permission set that lets users run Claude in the account above.

> **More detail**
>
> The permission set needs:
>
> * **Bedrock:** `bedrock:InvokeModel*`
> * **Claude Platform on AWS:** `aws-external-anthropic:CreateInference`, `sts:GetWebIdentityToken` and `sts:TagGetWebIdentityToken`
>
> Code sessions over SSH to a Linux or macOS host sign in with an AWS profile on that host that uses this account and role. Each user sets one up on the host with `aws configure sso --use-device-code`, which needs no browser there.

***

#### `inferenceBedrockProfile`

string

Consent required

Since 1.2581.0

**AWS profile name.** AWS named profile to use for inference credentials.

> **More detail**
>
> Code sessions over SSH to a Linux or macOS host sign in with that host's profile of this name.
>
> * **Set up:** each user needs the profile on each host.
> * **Permissions:** give it inference access only. Claude's `aws` commands there use it too.
> * **Launcher:** with `claudeCodeProcessWrapperEnabled` on, the host's launcher takes precedence.
> * **Unset, or files outside the home:** see `inferenceBedrockAwsDir`.

***

#### `inferenceBedrockAwsDir`

string

Consent required

Since 1.2581.0

**AWS config directory.** Folder with AWS config/credentials. Defaults to `~/.aws` when no bearer token is set.

> **More detail**
>
> Code sessions over SSH read the AWS files from the same folder under the user's home folder on the host. If this folder is not inside the home folder on this computer, those sessions need a launcher. With `inferenceBedrockProfile` unset, the `default` profile is used, but never from `~/.aws`; that case also needs a launcher. Use regular files, not links, in a folder of their own. Keep any `credential_process` program in a location that the user cannot write to.

***

#### `inferenceBedrockAwsCliPath`

string

Consent required

Since 1.13576.0

**AWS CLI path.** Absolute path to the `aws` executable. Leave unset to find it on `PATH`.

***

As with the standard Amazon Bedrock provider, server-side Web Search is not supported.

### Keep Auto mode working after the built-in safety check ends

In [**Auto mode**](/docs/third-party/claude-desktop/configuration#automodeenabled), a safety check reviews Claude's actions and blocks the ones it judges risky. Sessions ask your model provider for the review. Each request that asks for the review describes the session to the provider, with details such as folder paths and a user name.

Claude Code, which runs Claude Desktop's sessions, has a built-in safety check that reviews actions when your provider doesn't. The built-in safety check ends on February 16, 2027, at 10 AM Pacific Time (18:00 UTC), for all organizations. In announcements about this change, "client-side checks" means the built-in safety check, and "server-side checks" means the provider's review.

After the built-in safety check ends, sessions that get the provider's review work as before. An action that needs a review and doesn't get one [waits for a user's approval or doesn't run](/docs/third-party/claude-desktop/gateway-auto-mode#what-users-see-after-the-built-in-safety-check-ends). To keep Auto mode working, do the following before the check ends:

1. **Confirm that your provider reviews actions.** For each model that your users can select, follow [Test Auto mode checks on one device](/docs/third-party/claude-desktop/gateway-auto-mode#test-auto-mode-checks-on-one-device), starting at the step **Start a Code session in Auto mode**. Skip any instruction about the **Server-side Auto mode checks** setting, which has no effect with this provider. The test passes when the diagnostic report shows a `verdict` line and doesn't show a `no_verdict` line.

   Where the [results table](/docs/third-party/claude-desktop/gateway-auto-mode#auto-mode-check-results-in-the-diagnostic-report) tells you to check a gateway, check the proxy that you set with a base URL key, if you use one.

2. **Update Claude Desktop to 19.9903.1 or later on every device.** After the check ends, turns in Auto mode can fail on earlier versions. If you install Claude Code on SSH hosts yourself, [update those hosts first](/docs/third-party/claude-desktop/ssh-remote-sessions#install-new-versions-before-devices-update).
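
The version condition in step 2 can be sketched as a small check. The helper name and device inventory are hypothetical.

```python
MINIMUM_VERSION = (19, 9903, 1)


def version_is_ready(version: str) -> bool:
    """Compare numerically; a string comparison ranks 19.39161.1 below 19.9903.1."""
    return tuple(int(part) for part in version.split(".")) >= MINIMUM_VERSION


# Hypothetical inventory of device names and installed versions.
inventory = {"laptop-a": "19.39161.1", "laptop-b": "19.9903.0"}
outdated = [name for name, version in inventory.items() if not version_is_ready(version)]
print(outdated)  # ['laptop-b']
```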

If, by the time the built-in safety check ends, your provider doesn't review actions for a model that your users need, turn off **Allow Auto mode** ([`autoModeEnabled`](/docs/third-party/claude-desktop/configuration#automodeenabled)). This removes Auto mode from the Claude tab and the Code tab once each user [quits and reopens Claude Desktop](/docs/third-party/claude-desktop/configuration-format#when-a-configuration-change-on-a-device-takes-effect).

After the built-in safety check ends, sessions ask your provider for the review even if the `CLAUDE_CODE_AUTO_MODE_SERVER` variable is `0`. If you rely on that variable to stop Code sessions from sending session details to your provider, turn off **Allow Auto mode** before the check ends.

### Review of shell commands in Manual mode

In Claude Desktop 19.39161.1 or later, a session in the Claude tab in **Manual** mode asks your inference provider to review Claude's shell commands and the sub-agents that Claude starts, even where [`autoModeEnabled`](/docs/third-party/claude-desktop/configuration#automodeenabled) is `false`. That includes a scheduled task's runs, and a chat where [advanced file analysis](/docs/third-party/claude-desktop/chat#advanced-file-analysis) is on. No Claude Desktop setting turns this review off.

* **What the provider receives**: each request from such a session describes the session, with details such as folder paths and a user name.
* **If the review flags a command**: the command doesn't run, and Claude doesn't ask the user.
* **If a command gets no verdict**: your [`builtinToolPolicy`](/docs/third-party/claude-desktop/configuration#builtintoolpolicy) decides. By default, the command runs, but Claude can refuse it if the request's content prevented the review, for example because the request was too long. With `Bash` set to `"ask"`, Claude asks the user first.
* **If you send requests through your own proxy**: have the proxy pass each request through unchanged. If the proxy refuses requests that ask for the review, turns in the Claude tab can fail.

On an earlier model, Claude's main conversation doesn't ask for the review and sends no session details for it, so your `builtinToolPolicy` decides on every command. The earlier models are the Claude 3 models (including 3.5 and 3.7), Claude Opus 4 and 4.1, and Claude Sonnet 4 and 4.5.
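
These rules can be summarized as a rough decision model, not Claude Desktop's actual logic. All names in it are hypothetical, and it models only the default policy and `Bash` set to `"ask"`.

```python
from enum import Enum


class Review(Enum):
    """Hypothetical labels for the provider's review of one command."""
    FLAGGED = "flagged"
    NO_VERDICT = "no verdict"
    NOT_REQUESTED = "not requested"  # earlier models skip the review


def manual_mode_outcome(
    review: Review, bash_is_ask: bool, content_prevented_review: bool = False
) -> str:
    """Return what happens to a shell command in Manual mode."""
    if review is Review.FLAGGED:
        # A flagged command never runs, and the user is not asked.
        return "blocked"
    # With no verdict, or on an earlier model, builtinToolPolicy decides.
    if bash_is_ask:
        return "ask user"
    if review is Review.NO_VERDICT and content_prevented_review:
        # For example, the request was too long to review.
        return "runs unless Claude refuses"
    return "runs"


print(manual_mode_outcome(Review.FLAGGED, bash_is_ask=True))  # blocked
print(manual_mode_outcome(Review.NO_VERDICT, bash_is_ask=True))  # ask user
print(manual_mode_outcome(Review.NO_VERDICT, bash_is_ask=False))  # runs
```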

## What users experience

On first launch, the app shows a welcome screen, and the user clicks its button to continue. Users are never prompted to sign in; re-authentication happens only when you rotate the bearer token in the managed profile.

## Troubleshoot

To check each key's value and whether the provider settings are valid, see [Verifying the deployment](/docs/third-party/claude-desktop/installation#verifying-the-deployment). To find out why the app doesn't enter 3P mode, see [Troubleshoot installation and setup](/docs/third-party/claude-desktop/installation-troubleshooting#the-app-shows-the-claude-ai-sign-in-screen). Application log locations are listed in [User identity and local data](/docs/third-party/claude-desktop/data-storage#where-data-lives).