# Set up sign-in for managed MCP servers
Source: https://claude.com/docs/third-party/claude-desktop/mcp-sign-in

Decide whether a managed MCP server needs an OAuth client that you register and whether it also needs that client's secret, fill in the OAuth fields, and read the sign-in error messages.

For a remote [managed MCP server](/docs/third-party/claude-desktop/managed-mcp-servers) that uses OAuth, Claude Desktop signs each user in through the browser: the user clicks **Add** or **Connect**, signs in to the server's identity provider (the OAuth service its vendor runs, for example Google or Box), and Claude Desktop stores the resulting token encrypted on the device. What you configure depends on that identity provider. Some register Claude Desktop as a client automatically, some require an OAuth client that you register, and some also require that client's secret.

This page is for administrators who add servers on the **Connectors** page of the [Enterprise Admin Console](/docs/third-party/claude-desktop/admin-console). The [in-app configuration window](/docs/third-party/claude-desktop/in-app-configuration) has the same fields, and in an MDM or bootstrap configuration they are the `oauth` keys of a [`managedMcpServers`](/docs/third-party/claude-desktop/configuration#managedmcpservers) entry. For those keys and the redirect URI, see [OAuth sign-in](#oauth-sign-in).

## Choose the OAuth setting

In the Enterprise Admin Console ([claude.ai](https://claude.ai) → **Organization settings**), open the **Connectors** page under **Desktop 3P**. Each remote entry under **Managed MCP servers** has an **OAuth** menu. Choose the setting that matches what the server's identity provider requires.

| If the identity provider | **OAuth** setting | What you register at the identity provider | Fields to fill in |
| - | - | - | - |
| Supports dynamic client registration | **Auto-register (dynamic client registration)** | Nothing. Claude Desktop registers itself as a client on each device when the user first signs in | None |
| Requires an OAuth client that you register (no dynamic client registration) | **Bring your own client** | A public OAuth client (native or desktop application type) with redirect URI `http://127.0.0.1:53280/callback` and no secret | **Client ID** |
| Requires a registered client and rejects token requests that don't carry the client secret | **Bring your own client** | An OAuth client with redirect URI `http://127.0.0.1:53280/callback`, plus its client secret | **Client ID**, **Authorization server**, and the secret in **Client secret** or **Client secret helper script** |

Leave the **OAuth** menu set to **None** for a server that needs no sign-in or that authenticates with request headers. The menu also lists **Anthropic-hosted client identity (requires Claude.ai sign-in)**, which this page doesn't cover.

Choose **Bring your own client** when the identity provider's documentation has you create an OAuth app, client, or integration and copy its client ID. You also need the secret when that client comes with one and the identity provider offers no public or PKCE-only client type. Otherwise start with **Auto-register (dynamic client registration)**. Single-tenant Microsoft Entra apps and identity providers that publish no discovery document need the extra fields listed under [OAuth fields](#oauth-fields).
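
The choice can be sketched as a small decision function. This is only a restatement of the table for a typical identity provider; the function and its parameters are hypothetical and aren't part of Claude Desktop, and the extra fields for Microsoft Entra apps and providers without a discovery document are left out.

```python
# Hypothetical helper: maps what the identity provider requires to the OAuth menu value.
def choose_oauth_setting(
    uses_oauth: bool, must_register_client: bool, secret_required: bool
) -> tuple[str, list[str]]:
    """Return the OAuth setting and the fields to fill in."""
    if not uses_oauth:
        # No sign-in, or the server authenticates with request headers.
        return "None", []
    if not must_register_client:
        return "Auto-register (dynamic client registration)", []
    fields = ["Client ID"]
    if secret_required:
        # A secret always comes with Authorization server.
        fields += [
            "Authorization server",
            "Client secret or Client secret helper script",
        ]
    return "Bring your own client", fields


# A server that needs a registered client and its secret.
print(choose_oauth_setting(True, True, True))
```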

Test each server yourself before you announce it: sign in to Claude Desktop as a member of the organization, and [sign in to the server](#how-oauth-sign-in-works). The Enterprise Admin Console has no connection test for MCP servers. If the setting doesn't match the server, the sign-in fails as described under [Troubleshoot sign-in](#troubleshoot-sign-in).

## Where the client secret goes

Add a client secret only when the identity provider refuses sign-in without one. The console stores a value in **Client secret** only for a Google OAuth client of the **Desktop app** type: the value must begin with `GOCSPX-`, **Authorization server** must be exactly `["https://accounts.google.com"]`, and **Tenant ID** must be empty. The console accepts this secret because Google doesn't treat a Desktop-app client secret as confidential. A Google **Web application** client's secret has the same `GOCSPX-` prefix but is confidential, so always create a **Desktop app** client.
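
A minimal sketch of those three conditions follows. The function name and the sample secret are hypothetical, and this isn't the console's own validation code.

```python
# Hypothetical check that mirrors the three conditions for storing a secret in the console.
def console_can_store_secret(
    secret: str, authorization_server: list[str], tenant_id: str = ""
) -> bool:
    return (
        secret.startswith("GOCSPX-")
        and authorization_server == ["https://accounts.google.com"]
        and not tenant_id
    )


# Placeholder secret. A trailing slash on the issuer fails the exact match.
print(console_can_store_secret("GOCSPX-example", ["https://accounts.google.com"]))   # True
print(console_can_store_secret("GOCSPX-example", ["https://accounts.google.com/"]))  # False
```

None of these conditions tells a **Desktop app** secret from a **Web application** secret, so confirm the client type at Google yourself.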

For every other identity provider, the secret stays on the device. On every device, install a script that prints the secret, and enter the script's full path in the **Client secret helper script** field:

* **Where to install the script**: in a folder that only administrators can change.
* **What the script prints**: exactly one JSON object, `{"clientSecret": "…"}`, on stdout. The script must exit with code `0` within 30 seconds.
* **When the script runs**: each time the server connects, and each time Claude Desktop refreshes the server's sign-in in the background.
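
A minimal sketch of such a script, assuming the device has `python3` and the file is marked executable (neither is stated on this page). The secret value and the `helper_output` name are placeholders.

```python
#!/usr/bin/env python3
# Assumption: python3 is installed and this file is executable on the device.
import json
import sys

# Placeholder: replace with the real secret when you package the script.
CLIENT_SECRET = "replace-with-the-client-secret"


def helper_output(secret: str) -> str:
    """Return the single JSON object to print. json.dumps escapes quotes and backslashes."""
    return json.dumps({"clientSecret": secret})


if __name__ == "__main__":
    # Write only the JSON object to stdout. Reaching the end of the script exits with code 0.
    sys.stdout.write(helper_output(CLIENT_SECRET))
```

Send any diagnostics to stderr so that stdout holds nothing but the JSON object.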

The console stores only the path, so distribute the script through your device management, as described under [Keep secrets out of the console](/docs/third-party/claude-desktop/admin-console#keep-secrets-out-of-the-console). [Connect to Box](/docs/third-party/claude-desktop/connectors-box) has a minimal script for macOS and for Windows, and shows how to set up a fleet that has both. A configuration delivered by MDM or a bootstrap server can instead carry any identity provider's secret inline in `oauth.clientSecret`.

**Authorization server** is required whenever **Client secret** or **Client secret helper script** is set. Claude Desktop sends the secret only to the token endpoint of the issuer you name there, so a misconfigured or compromised MCP server can't redirect the token exchange, and the secret, to another server.
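
The sketch below illustrates why naming the issuer protects the secret: the token endpoint comes from the named issuer's own metadata, never from a server that the MCP server points to. It isn't Claude Desktop's code. The URLs, credentials, and function names are hypothetical, and the metadata fetch is stubbed out.

```python
from typing import Callable

# Inline-secret form for an MDM or bootstrap configuration. All values are placeholders.
oauth = {
    "clientId": "example-client-id",
    "clientSecret": "example-secret",
    "authorizationServer": ["https://login.example.com"],
}


def token_endpoint_for_secret(
    oauth: dict, discovered_issuer: str, fetch_metadata: Callable[[str], dict]
) -> str:
    """Hypothetical: return the only endpoint that may receive the secret."""
    if discovered_issuer not in oauth["authorizationServer"]:
        raise ValueError("issuer is not listed in authorizationServer")
    # Read the metadata from the pinned issuer's own URL.
    metadata = fetch_metadata(discovered_issuer)
    if metadata["issuer"] != discovered_issuer:
        raise ValueError("metadata issuer does not match its URL")
    return metadata["token_endpoint"]


def fake_fetch(issuer: str) -> dict:
    """Stand-in for an HTTPS request to the issuer's discovery document."""
    return {"issuer": issuer, "token_endpoint": issuer + "/token"}


print(token_endpoint_for_secret(oauth, "https://login.example.com", fake_fetch))
```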

## OAuth fields

These fields appear when **OAuth** is set to **Bring your own client**. The [`managedMcpServers` reference](/docs/third-party/claude-desktop/configuration#managedmcpservers) lists every `oauth` key.

| Field | When to set | What to enter |
| - | - | - |
| **Client ID** | You registered a client at the identity provider | The client ID from that registration |
| **Client secret** | The identity provider requires the secret and the client is a Google Desktop-app client | The secret, beginning `GOCSPX-` |
| **Client secret helper script** | The identity provider requires the secret (any identity provider) | The full path of the script on the device. Set this or **Client secret**, not both; in a configuration file that sets both, the script wins |
| **Authorization server** | Required with a secret, a secret helper script, or **Auto-connect with your identity provider**. Also required, as a single entry, with **Omit resource parameter** or **Auto-connect**, unless you set **Tenant ID**, or both **Authorization URL** and **Token URL**. Optional otherwise, to pin sign-in to a known issuer | A JSON array holding the authorization server's `issuer` value exactly as its metadata states it, for example `["https://accounts.google.com"]` (no trailing slash) or `["https://api.box.com"]` |
| **Authorization URL** and **Token URL** | The identity provider publishes no discovery document | Both HTTPS endpoints, always as a pair. Hidden when **Tenant ID** or **Authorization server** is set |
| **Tenant ID** | The client is a single-tenant Microsoft Entra app. For a GCC High or DoD tenant, leave **Tenant ID** empty and enter the tenant's issuer, `["https://login.microsoftonline.us/<tenant-id>/v2.0"]`, in **Authorization server** | Your Directory (tenant) ID. Requires **Scope** |
| **Scope** | Required with **Tenant ID**, **Omit resource parameter**, or either **Auto-connect** switch. Optional otherwise | Space-separated scopes for the authorize request. Leave empty to request the scopes the server advertises |
| **Omit resource parameter** | Sign-in fails because the identity provider rejects the OAuth `resource` parameter, for example with Microsoft Entra error `AADSTS9010010` | Set **Omit resource parameter** to **On**, and fill in the fields it requires as described under [Omit the resource parameter](#omit-the-resource-parameter) |
| **Sign-in flow** | Shown after you enter **Tenant ID**. Set it when your devices have the [OS identity broker](/docs/third-party/claude-desktop/entra-broker) | **OS identity broker (WAM / Company Portal)**. The default is **System browser** |
| **Auto-connect** and **Auto-connect with your identity provider** | Users should get a connection to the server without a click | Turn on one of the switches, and fill in the fields it requires as described under [Connect users without a click](#connect-users-without-a-click) |
| **Callback host** and **Callback port** | The redirect URI you registered uses `localhost` or a port other than `53280` | The host and port from that registration. Microsoft Entra ID accepts any loopback port, so leave both empty for Entra |
| **Additional redirect referrer hosts** | The identity provider completes sign-in from a host other than the one in its authorization URL, and `main.log` names a rejected referrer host | That hostname. Separate several with spaces |
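
As an illustration of the **Tenant ID** row, this sketch builds the `oauth` object for a single-tenant Microsoft Entra app in two forms. The IDs and the scope are placeholders, and it assumes that `scope` is a space-separated string in a configuration file, as it is in the console.

```python
import json

# Placeholders: use the values from your own app registrations.
TENANT_ID = "your-tenant-id"
CLIENT_ID = "your-client-id"
# Assumption: scope is one space-separated string.
SCOPE = "api://your-api-app-id/your-scope offline_access"

# Commercial tenant: tenantId requires scope.
commercial = {"clientId": CLIENT_ID, "tenantId": TENANT_ID, "scope": SCOPE}

# GCC High or DoD tenant: no tenantId, and the issuer goes in authorizationServer.
gcc_high = {
    "clientId": CLIENT_ID,
    "authorizationServer": [f"https://login.microsoftonline.us/{TENANT_ID}/v2.0"],
    "scope": SCOPE,
}

print(json.dumps({"oauth": commercial}, indent=2))
print(json.dumps({"oauth": gcc_high}, indent=2))
```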

### Omit the resource parameter

Set **Omit resource parameter** to **On** only if the identity provider rejects the OAuth [`resource` parameter](#how-oauth-sign-in-works) that Claude Desktop sends at sign-in, for example with Microsoft Entra error `AADSTS9010010`. Claude Desktop then sends no `resource` parameter for that server. Set **OAuth** to **Bring your own client** to see the setting. In an MDM or bootstrap configuration, set `oauth.omitResource` to `true`.

In Claude Desktop 20.24353.0 or later, you can leave the setting unset for Microsoft's servers at `api.fabric.microsoft.com`, at `mcp.management.azure.com`, and at `mcp.dev.azure.com` with your organization's path. Claude Desktop omits the parameter for these servers automatically if the entry meets the requirements in this section. If you set it to **Off** (`false`) for one of these servers, Claude Desktop sends the parameter, and Microsoft Entra ID refuses the sign-in.

With Microsoft Entra ID, you can also fix `AADSTS9010010` by adding the URL that Claude Desktop sends to the API's Application ID URIs. This doesn't work if the URL ends in a slash, because Microsoft Entra ID doesn't accept such a URI. Claude Desktop sends the `resource` field of the server's [protected-resource metadata](#how-oauth-sign-in-works), and adds a trailing slash if the field is only an origin. Compare the two fixes:

* **Register the URL**: follow [Microsoft Entra ID rejects the resource value](/docs/connectors/building/troubleshooting#microsoft-entra-id-rejects-the-resource-value). You need permission to edit the API's app registration. For a URL on a domain that your tenant hasn't verified, such as a vendor's hostname, the steps move every app that uses the API to v2.0 tokens, unless you use an alternative listed there. Microsoft Entra ID still refuses a token if a requested API scope belongs to a different app registration.
* **Omit the parameter**: nothing changes in Microsoft Entra ID. The token is for the API that the **Scope** field names.
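
To see whether registering the URL is possible at all, you can apply the trailing-slash rule to the `resource` field. A minimal sketch, with hypothetical function names and URLs, that assumes "only an origin" means a URL with no path, query, or fragment:

```python
from urllib.parse import urlsplit


def resource_sent(resource_field: str) -> str:
    """Hypothetical model of the value sent as the resource parameter."""
    parts = urlsplit(resource_field)
    # Assumption: an origin has no path, query, or fragment.
    if not (parts.path or parts.query or parts.fragment):
        return resource_field + "/"
    return resource_field


def can_register_in_entra(resource_field: str) -> bool:
    """Entra ID doesn't accept an Application ID URI that ends in a slash."""
    return not resource_sent(resource_field).endswith("/")


print(can_register_in_entra("https://mcp.example.com/mcp"))  # True
print(can_register_in_entra("https://mcp.example.com"))      # False
```

When the result is `False`, omitting the parameter is the fix that remains of these two.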

With the setting **On**, the entry also needs all of the following:

* **Client ID**
* **Scope** with at least one scope besides `openid`, `profile`, `email`, `address`, `phone`, and `offline_access`
* **Tenant ID**, a single **Authorization server** entry, or **Authorization URL** and **Token URL** with **Authorization server** empty

If the entry fails any of these requirements, Claude Desktop doesn't load the entry. The server then doesn't appear in Claude Desktop, and `main.log` records `managedMcpServers entry "<name>" dropped` with the reason.
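
You can check an `oauth` object against these requirements before you deploy it. This is a sketch rather than Claude Desktop's own validation: the function name, messages, and sample values are hypothetical, and it assumes that `scope` is a space-separated string and `authorizationServer` is a list.

```python
# Scopes that don't count as the required additional scope.
IDENTITY_SCOPES = {"openid", "profile", "email", "address", "phone", "offline_access"}


def omit_resource_problems(oauth: dict) -> list[str]:
    """Hypothetical pre-deployment check for an entry with omitResource set to true."""
    problems = []
    if not oauth.get("clientId"):
        problems.append("missing clientId")
    # Assumption: scope is one space-separated string.
    if not set(oauth.get("scope", "").split()) - IDENTITY_SCOPES:
        problems.append("scope has no API scope")
    servers = oauth.get("authorizationServer", [])
    has_endpoints = bool(oauth.get("authorizationUrl") and oauth.get("tokenUrl"))
    ways = [bool(oauth.get("tenantId")), len(servers) == 1, has_endpoints]
    if sum(ways) != 1 or (has_endpoints and servers):
        problems.append("set exactly one of tenantId, a single authorizationServer, or authorizationUrl with tokenUrl")
    return problems


# Placeholder values.
entry = {
    "clientId": "your-client-id",
    "tenantId": "your-tenant-id",
    "scope": "openid offline_access",
    "omitResource": True,
}
print(omit_resource_problems(entry))  # ['scope has no API scope']
```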

> [!WARNING]
>
> When Claude Desktop omits the parameter, it names the API that the token is for only through **Scope**, and doesn't check that the scope belongs to this server. Enter a scope of this server's API. If you enter a scope of another API, an identity provider such as Microsoft Entra ID can issue a token for that API, and Claude Desktop sends that token to this server.

For Microsoft Entra ID, write the API scope in full: the Application ID URI shown under **Expose an API** on the app registration that represents the server's API, a slash, and the scope name. For example, a **Scope** value can be `api://<api-app-id>/<scope-name> offline_access`. Microsoft Entra ID treats a scope with no such prefix as a [Microsoft Graph scope](https://learn.microsoft.com/en-us/entra/identity-platform/scopes-oidc), so the server could receive a token for Microsoft Graph.
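
Because Claude Desktop doesn't check which API a scope belongs to, a check of your own can catch a mistake. A minimal sketch that flags scopes outside the server's Application ID URI; the function name and values are hypothetical, and exempting the four standard sign-in scopes is an assumption.

```python
# Assumption: these standard scopes need no Application ID URI prefix.
STANDARD_SCOPES = {"openid", "profile", "email", "offline_access"}


def scopes_outside_api(scope: str, app_id_uri: str) -> list[str]:
    """Hypothetical check: return scopes that don't start with the API's URI and a slash."""
    prefix = app_id_uri + "/"
    return [
        s for s in scope.split()
        if s not in STANDARD_SCOPES and not s.startswith(prefix)
    ]


API = "api://your-api-app-id"  # Placeholder
print(scopes_outside_api(API + "/your-scope offline_access", API))  # []
print(scopes_outside_api("your-scope offline_access", API))         # ['your-scope']
```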

If you set **Omit resource parameter** to **On**, check that a device applies the setting:

1. In Claude Desktop, on a device where the server isn't connected yet, go to **Plugins** and click **Add** next to the server under **From your organization**.
2. When sign-in opens in the system browser, check that the `opening authorize URL` line of `main.log`, in the [logs directory](/docs/third-party/claude-desktop/data-storage#where-data-lives), records `resourceParameter: 'not sent: oauth.omitResource is true for this server'`.

If the line records another value or has no `resourceParameter`, the device isn't applying the setting. Restart Claude Desktop so that it picks up the [configuration update](/docs/third-party/claude-desktop/admin-console#configuration-updates), and check its version against the release that the [configuration changelog](/docs/third-party/claude-desktop/configuration-changelog) lists for `omitResource`.
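
The log check can be scripted. A minimal sketch, assuming that both strings appear on one line of `main.log` and that the last `opening authorize URL` line belongs to the server you just added; the function name is hypothetical.

```python
MARKER = "opening authorize URL"
EXPECTED = "resourceParameter: 'not sent: oauth.omitResource is true for this server'"


def omit_resource_applied(log_text: str) -> bool:
    """Hypothetical check of the most recent authorize line in the log text."""
    # Assumption: the marker and the resourceParameter value share one line.
    matches = [line for line in log_text.splitlines() if MARKER in line]
    return bool(matches) and EXPECTED in matches[-1]
```

Pass it the contents of `main.log` right after the browser opens, before another server starts a sign-in.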

## Connect users without a click

Claude Desktop 20.10192.0 or later can sign a user in, without a click, to a managed server that you set to **Bring your own client**. Two switches in the server's OAuth settings control this, and both are off until you turn them on:

| Switch | Key | How the user is signed in |
| - | - | - |
| **Auto-connect** | `oauth.autoConnect` | [With the user's Windows account](#connect-users-with-their-windows-account) |
| **Auto-connect with your identity provider** | `oauth.enterpriseManaged` | [By the identity provider at which the user signs in to Claude Desktop](#connect-users-through-your-identity-provider) |

These points apply to both switches:

* **If the sign-in doesn't work**: the user signs in to the server with a click, as for any other server. `main.log` records `auto-connect: not connected` or `auto-connect: left for Connect`, with the reason under `why`.
* **Which account**: Claude Desktop keeps the sign-in only if the account has the user name or email address of the person who is signed in to Claude Desktop. **Auto-connect** [skips this check](#connect-users-with-their-windows-account) where Claude Desktop doesn't know who the user is, for example because your organization uses an API key, a credential helper, or AWS sign-in for the model provider.
* **After a disconnect**: Claude Desktop doesn't sign the user in to a server that the user disconnected or switched off.
* **Earlier versions**: Claude Desktop versions before 20.10192.0 ignore both keys, and users sign in with a click.

### Connect users with their Windows account

Turn on the **Auto-connect** switch if your identity provider can sign a user in with no prompt on a Windows device. On macOS and Linux, users still sign in with a click.

Claude Desktop loads the entry only if it also has all of the following:

* **Client ID**
* **Tenant ID**, a single **Authorization server** entry, or **Authorization URL** and **Token URL**
* **Scope**. Unless the sign-in flow is the OS identity broker, the scope must include `openid`. If your identity provider sends the user name or email address only with `profile` or `email`, include that scope too.

What else to set up depends on your identity provider:

* **Microsoft Entra ID**: set **Sign-in flow** to the [OS identity broker](/docs/third-party/claude-desktop/entra-broker), with your tenant's ID in **Tenant ID**. Claude Desktop signs in with the work account that the user added to Windows.
* **AD FS**: enter the address that ends in `/adfs` in **Authorization server**, or fill in **Authorization URL** and **Token URL**. Then have AD FS accept the Windows sign-in:
  * **On each device**: put the address of your federation service, such as `https://adfs.example.com`, in the Local intranet zone with the Group Policy setting **Site to Zone Assignment List**.
  * **On the AD FS server**: in PowerShell, run `Set-AdfsProperties -WIASupportedUserAgents ((Get-AdfsProperties).WIASupportedUserAgents + "Windows NT 10.0")`. This command also lets other browsers on Windows 10 and Windows 11 sign in with the Windows account.
* **Another identity provider that accepts the Windows sign-in**: put its address in the Local intranet zone too. If the identity provider sends the sign-in on to another host, add that host to **Additional redirect referrer hosts**.
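
In an MDM or bootstrap configuration, the Microsoft Entra ID and AD FS cases might look like the following sketch. The IDs, scopes, and AD FS address are placeholders, and `auto_connect_ready` is a hypothetical restatement of the entry requirements, not Claude Desktop's validation.

```python
# Microsoft Entra ID through the OS identity broker. Placeholder values.
entra = {
    "clientId": "your-client-id",
    "tenantId": "your-tenant-id",
    "scope": "api://your-api-app-id/your-scope",
    "authFlow": "broker",
    "autoConnect": True,
}

# AD FS. Without the broker, the scope must include openid. Placeholder values.
adfs = {
    "clientId": "your-client-id",
    "authorizationServer": ["https://adfs.example.com/adfs"],
    "scope": "openid profile email",
    "autoConnect": True,
}


def auto_connect_ready(oauth: dict) -> bool:
    """Hypothetical check. Assumes scope is one space-separated string."""
    scopes = oauth.get("scope", "").split()
    names_server = (
        oauth.get("tenantId")
        or len(oauth.get("authorizationServer", [])) == 1
        or (oauth.get("authorizationUrl") and oauth.get("tokenUrl"))
    )
    openid_ok = oauth.get("authFlow") == "broker" or "openid" in scopes
    return bool(oauth.get("clientId") and names_server and scopes and openid_ok)


print(auto_connect_ready(entra), auto_connect_ready(adfs))  # True True
```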

Claude Desktop tries the sign-in when the app starts, and again when an access token expires with no refresh token. After a failed attempt, Claude Desktop waits up to four hours before it tries again. Your identity provider's log can show a declined attempt as a failed sign-in.

If users sign in neither with a Claude account nor to a [bootstrap server](/docs/third-party/claude-desktop/bootstrap), and your organization uses an API key, a credential helper, AWS sign-in, an AWS profile, gcloud sign-in, or a Google credentials file for the model provider, Claude Desktop doesn't know who the user is. It then accepts the Windows account without comparing names. If several people have used Claude Desktop under that Windows account, Claude Desktop doesn't try the sign-in.

### Connect users through your identity provider

Turn on the **Auto-connect with your identity provider** switch if your identity provider and the server's authorization server both support MCP's Enterprise-Managed Authorization, which Okta calls Cross App Access. Claude Desktop asks your identity provider for a signed statement of who the user is, and exchanges the statement for an access token at the server's authorization server.

1. At the connector's service, register an OAuth client. In the server's entry, fill in **Client ID**, a single **Authorization server** entry, and **Scope** with at least one scope of the service's API. Leave **Tenant ID** empty. Claude Desktop doesn't load an entry that fails any of these requirements.
2. Have users sign in to Claude Desktop in one of these ways, with `openid`, `profile`, `email`, and `offline_access` in `scopes`:
   * **With [`inferenceIdpOidc`](/docs/third-party/claude-desktop/configuration#inferenceidpoidc)**: set `bearerTokenType` to `access_token`. Your gateway then gets the user's access token in place of the ID token, so prepare the gateway first.
   * **With [`bootstrapOidc`](/docs/third-party/claude-desktop/configuration#bootstrapoidc)**: use a `clientId` of its own, not the one in `inferenceIdpOidc`.
3. After every device has the settings from step 2, go to your identity provider and let the client from step 2 request access to the connector's service without a client secret. In Okta, register that client as an AI agent with **Client ID only**.
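
For step 1, the server's entry in an MDM or bootstrap configuration might look like this sketch. It shows only `url` and `oauth`, and every value is a placeholder for what the connector's service gives you.

```python
import json

# Placeholder values. Other keys of the managedMcpServers entry are left out.
entry = {
    "url": "https://mcp.example.com/mcp",
    "oauth": {
        "clientId": "client-id-from-the-connector-service",
        # Exactly one issuer, and no tenantId key.
        "authorizationServer": ["https://auth.example.com"],
        # Hypothetical API scope of the service.
        "scope": "example.read",
        "enterpriseManaged": True,
    },
}

print(json.dumps(entry, indent=2))
```

This client belongs to the connector's service and is separate from the client in step 2, which is registered at your identity provider.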

Each access token needs a new statement from your identity provider. If a user already signed in to the server with a click, Claude Desktop 20.24353.0 or later moves that user to the account that your identity provider names, which can be a different account. Claude Desktop tries the move after the user starts the app, signs in to the app, or opens the list of connectors, unless the server is in use. If the move doesn't work, the user stays connected with their own account, and Claude Desktop offers **Reconnect**. If you turn the switch off again, the user goes back to their own account when the access token expires or the app restarts.

In earlier versions, such a user keeps their own sign-in while it lasts. To change to the identity provider's sign-in, the user clicks **Disconnect** and then **Connect** on the server's page. Claude Desktop then asks your identity provider first, and opens the browser only if that sign-in doesn't work.

## Settings for common servers

Add each server in this table with **Add → Blank**, the **Streamable HTTP** transport, and the values shown.

| Server | URL | **OAuth** setting | What you register |
| - | - | - | - |
| Linear | `https://mcp.linear.app/mcp` | **Auto-register (dynamic client registration)** | Nothing |
| Notion | `https://mcp.notion.com/mcp` | **Auto-register (dynamic client registration)** | Nothing |
| Sentry | `https://mcp.sentry.dev/mcp` | **Auto-register (dynamic client registration)** | Nothing |
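
In an MDM or bootstrap configuration, **Auto-register (dynamic client registration)** corresponds to `"oauth": true`. A minimal sketch that builds partial entries for these servers; it assumes you add the remaining keys, such as the name and transport, from the `managedMcpServers` reference.

```python
import json

URLS = [
    "https://mcp.linear.app/mcp",
    "https://mcp.notion.com/mcp",
    "https://mcp.sentry.dev/mcp",
]

# Partial entries. Assumption: the remaining keys are added from the reference.
entries = [{"url": url, "oauth": True} for url in URLS]

print(json.dumps(entries, indent=2))
```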

## OAuth sign-in

Claude Desktop receives each managed server's sign-in on this redirect URI by default. Register it on your OAuth client, or allow it on your authorization server if clients register themselves:

```text
http://127.0.0.1:53280/callback
```

If your identity provider accepts any loopback port, `http://127.0.0.1/callback` also matches. [Gateway single sign-on](/docs/third-party/claude-desktop/gateway-sso#set-up-single-sign-on) and [bootstrap sign-in](/docs/third-party/claude-desktop/bootstrap#provider-notes) register their own loopback redirect URI.

If port `53280` is in use or Windows reserves it, Claude Desktop 20.24353.0 or later registers its own client with another port. For that reason, if clients register themselves, have your authorization server allow any port on `127.0.0.1`.

In an MDM or bootstrap configuration, set these keys on the server's entry:

* **To register automatically**: set `"oauth": true`. Claude Desktop registers its own public client through dynamic client registration and lists one redirect URI for the client, normally `http://127.0.0.1:53280/callback`. An `http` or `sse` entry with no `oauth`, no `headersHelper`, and no `Authorization` header is treated as `"oauth": true` when its server asks for authentication.
* **To use your own client**: set `oauth.clientId`. If its redirect URI uses `localhost` or another port, also set `oauth.callbackHost` or `oauth.callbackPort`.
* **To name the authorization server**: with `oauth.clientId`, set one of `oauth.tenantId` plus `oauth.scope` (Microsoft Entra ID), a single `oauth.authorizationServer` entry, or `oauth.authorizationUrl` plus `oauth.tokenUrl`. With several `oauth.authorizationServer` entries, the discovered server must match one of them.
* **To use the [OS identity broker](/docs/third-party/claude-desktop/entra-broker) for Microsoft Entra ID**: set `oauth.authFlow` to `broker`, with `tenantId`, `clientId`, and `scope`. Keep the redirect URI registered, because a device without the broker falls back to the browser. This setting works with commercial and Microsoft 365 GCC tenants only. For a GCC High or DoD tenant, see [GCC High and DoD tenants](/docs/third-party/claude-desktop/entra-broker#gcc-high-and-dod-tenants).
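
The following sketch combines a client of your own, explicit endpoints, and a custom callback, then derives the redirect URI to register. The values and the `redirect_uri` function are hypothetical, and it assumes that `callbackPort` is a number and that the `/callback` path doesn't change.

```python
# Placeholder values for a provider that publishes no discovery document.
oauth = {
    "clientId": "your-client-id",
    "authorizationUrl": "https://login.example.com/authorize",
    "tokenUrl": "https://login.example.com/token",
    "callbackHost": "localhost",
    "callbackPort": 8765,  # Assumption: a number
}


def redirect_uri(oauth: dict) -> str:
    """Hypothetical helper: apply the overrides to the default redirect URI."""
    host = oauth.get("callbackHost", "127.0.0.1")
    port = oauth.get("callbackPort", 53280)
    # Assumption: the path stays /callback.
    return f"http://{host}:{port}/callback"


print(redirect_uri(oauth))                           # http://localhost:8765/callback
print(redirect_uri({"clientId": "your-client-id"}))  # http://127.0.0.1:53280/callback
```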

### How OAuth sign-in works

A server with a stored token connects at launch. Otherwise, the user goes to **Plugins**, clicks **Add** next to the server under **From your organization**, and has 30 minutes to sign in through the browser. Before Claude Desktop 20.3155.0, the user clicks **Connect** under **Plugins > Your plugins > Show all** and has 120 seconds. No browser window opens before that click. You can also [connect users without a click](#connect-users-without-a-click). A sign-in that you start from a test in the [in-app configuration window](/docs/third-party/claude-desktop/in-app-configuration) has to finish within 120 seconds in every version. Sign-in uses PKCE (`S256`), a `state` value, and a loopback listener that closes when sign-in completes or fails.
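
To show what your authorization server can expect, here is a generic sketch of an authorization request with PKCE (`S256`, from RFC 7636) and `state`. It isn't Claude Desktop's code; the endpoint, client ID, and resource URL are placeholders, and the value lengths are assumptions.

```python
import base64
import hashlib
import secrets
from urllib.parse import urlencode


def s256_challenge(verifier: str) -> str:
    """Base64url-encode the SHA-256 digest of the verifier, without padding."""
    digest = hashlib.sha256(verifier.encode("ascii")).digest()
    return base64.urlsafe_b64encode(digest).rstrip(b"=").decode("ascii")


verifier = secrets.token_urlsafe(32)  # 43 characters, sent later with the token request
state = secrets.token_urlsafe(16)     # compared with the value on the callback

query = urlencode({
    "response_type": "code",
    "client_id": "your-client-id",  # Placeholder
    "redirect_uri": "http://127.0.0.1:53280/callback",
    "code_challenge": s256_challenge(verifier),
    "code_challenge_method": "S256",
    "state": state,
    "resource": "https://mcp.example.com/mcp",  # Placeholder
})
print("https://login.example.com/authorize?" + query)
```

Only the challenge travels through the browser, so an intercepted authorization code can't be redeemed without the verifier.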

If you run the MCP server or a gateway in front of it, ensure that:

* **Unauthenticated requests get HTTP `401`.** A redirect to a sign-in page doesn't start sign-in.
* **The protected-resource metadata matches the server.** Claude Desktop reads it from the `resource_metadata` URL in the `WWW-Authenticate` header, or from `/.well-known/oauth-protected-resource`. Its `resource`, which Claude Desktop sends as the OAuth `resource` parameter, must be the server URL or a parent path on the same origin.
* **The protected-resource metadata lists your authorization server first.** If the MCP server publishes none, Claude Desktop looks for the authorization server's metadata on the MCP server's own origin.
* **The authorization server's `issuer` matches its URL.** Otherwise, sign-in stops. Claude Desktop reads the `issuer` from `/.well-known/oauth-authorization-server` or `/.well-known/openid-configuration`. The authorization endpoint must use `https`.
* **Sign-in on another origin needs none of the entry's headers.** Claude Desktop 18.35363.0 or later sends `headers` and `headersHelper` output only to the scheme, host, and port of the entry's `url`, even if you name another server in `oauth`. If another origin answers `401` or `403`, `main.log` names the headers that were left out. Move sign-in to the MCP server's origin, or have the other origin accept sign-in requests without those headers.
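
The protected-resource metadata check can be sketched offline as two steps: find the metadata URL, then compare its `resource` with the server URL. The function names and URLs are hypothetical, the header parsing is simplified, and placing the fallback path at the root of the origin is an assumption.

```python
import re
from urllib.parse import urlsplit

DEFAULT_PORTS = {"http": 80, "https": 443}


def metadata_url(server_url: str, www_authenticate: str) -> str:
    """Prefer the resource_metadata URL in the header, else the well-known path."""
    match = re.search(r'resource_metadata="([^"]+)"', www_authenticate)
    if match:
        return match.group(1)
    parts = urlsplit(server_url)
    # Assumption: the fallback sits at the root of the server's origin.
    return f"{parts.scheme}://{parts.netloc}/.well-known/oauth-protected-resource"


def origin(url: str) -> tuple:
    parts = urlsplit(url)
    return parts.scheme, parts.hostname, parts.port or DEFAULT_PORTS.get(parts.scheme)


def resource_matches(server_url: str, resource: str) -> bool:
    """True if resource is the server URL or a parent path on the same origin."""
    if origin(server_url) != origin(resource):
        return False
    # Compare whole path segments so that /mcp doesn't match /mcp-other.
    server_path = urlsplit(server_url).path.rstrip("/") + "/"
    resource_path = urlsplit(resource).path.rstrip("/") + "/"
    return server_path.startswith(resource_path)


SERVER = "https://mcp.example.com/v1/mcp"  # Placeholder
print(resource_matches(SERVER, "https://mcp.example.com/v1"))      # True
print(resource_matches(SERVER, "https://api.example.com/v1/mcp"))  # False
```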

### Token storage and refresh

Tokens are stored on the device, encrypted with the operating system's secure storage (see [Credentials](/docs/third-party/claude-desktop/data-storage#credentials)), and refreshed in the background before they expire. On a Linux device without an unlocked keyring, Claude Desktop 20.10192.0 or later keeps the tokens in memory, so users sign in again each time they start the app. Claude Desktop 20.12914.0 or later does the same on a Mac whose keychain can't be opened, and on Windows while secure storage isn't available. When the authorization request carries a scope and the authorization server's metadata lists `offline_access`, Claude Desktop adds `offline_access` so that a refresh token is issued. To change the scopes, set `oauth.scope` and `oauth.appendOfflineAccess`.
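
The default `offline_access` rule can be sketched as follows. The function is hypothetical, it assumes that the metadata lists scopes in the standard `scopes_supported` field, and it doesn't model `oauth.appendOfflineAccess`.

```python
def requested_scope(scope: str, metadata: dict) -> str:
    """Hypothetical model: add offline_access when the request has a scope and the server lists it."""
    scopes = scope.split()
    # Assumption: the metadata lists scopes under scopes_supported.
    listed = "offline_access" in metadata.get("scopes_supported", [])
    if scopes and listed and "offline_access" not in scopes:
        scopes.append("offline_access")
    return " ".join(scopes)


# Placeholder scope name.
metadata = {"scopes_supported": ["example.read", "offline_access"]}
print(requested_scope("example.read", metadata))  # example.read offline_access
```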

Users sign in again after you change the entry's `url` or `oauth.scope`. They also see **Reconnect** when the authorization server rejects the refresh token or the client, for example with `invalid_grant` or `invalid_client`, or when an access token from a browser sign-in expires with no refresh token.

> [!NOTE]
>
> If your authorization server rotates refresh tokens, have it keep accepting the previous refresh token for a grace period of at least 30 seconds. Without a grace period, a refresh request that gets no reply in time can end the user's sign-in.
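
If you run the authorization server yourself, the grace period might be modeled as in this in-memory sketch. The class and method names are hypothetical, and returning the same replacement token on a retry is one possible design, not a requirement from this page.

```python
import secrets

GRACE_SECONDS = 30


class RefreshTokenStore:
    """Hypothetical store that rotates refresh tokens with a grace period."""

    def __init__(self) -> None:
        self._active: set[str] = set()
        # Maps a rotated token to its rotation time and its replacement.
        self._rotated: dict[str, tuple[float, str]] = {}

    def issue(self) -> str:
        token = secrets.token_urlsafe(32)
        self._active.add(token)
        return token

    def rotate(self, token: str, now: float) -> str:
        if token in self._active:
            self._active.remove(token)
            replacement = self.issue()
            self._rotated[token] = (now, replacement)
            return replacement
        if token in self._rotated:
            rotated_at, replacement = self._rotated[token]
            if now - rotated_at <= GRACE_SECONDS:
                # The client may have missed the first reply, so repeat it.
                return replacement
        raise ValueError("invalid_grant")


store = RefreshTokenStore()
first = store.issue()
second = store.rotate(first, now=0)
print(store.rotate(first, now=10) == second)  # True
```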

## Troubleshoot sign-in

These messages appear in Claude Desktop, or in `main.log` in the [logs directory](/docs/third-party/claude-desktop/data-storage#where-data-lives) on the user's device.

| What the user sees or `main.log` records | Cause | Fix |
| - | - | - |
| Either "Couldn't connect to \{server}. Try again later. If it keeps failing, ask your IT admin whether a firewall or proxy is blocking MCP traffic." (Claude Desktop 5.1231.0 or later) or "Connection to server failed. You can try again.", with no sign-in window, and `main.log` shows an HTML block page from your network, starting at the `[error]` line that contains the server's name and the word `failed` | A firewall or secure web gateway blocked the request to the MCP server before sign-in started. Such equipment can classify the connection as Model Context Protocol (MCP) traffic and block it even when the server's host is allowed | Send the block page to your network team and ask them to allow MCP traffic to the server's host. Then have the user sign in to the server again |
| `main.log` shows `Unexpected content type: text/html` on the `[error]` line that contains the server's name and the word `failed` | The request got a web page with a success status in place of the MCP server's response, and `main.log` didn't record the page. The page can be a block page from your network or a website that the entry's **URL** points to | Check that the entry's **URL** is the MCP server's endpoint. If it is, ask your network team whether a firewall or secure web gateway blocks MCP traffic to the server's host. If one does, ask them to allow that traffic |
| "Couldn't connect to \{server} because it doesn't support automatic client registration", or `main.log` records that the authorization server does not support dynamic client registration | **OAuth** is **Auto-register** but the identity provider requires a client that you register | Register a public client with redirect URI `http://127.0.0.1:53280/callback`, set **OAuth** to **Bring your own client**, and fill in **Client ID** |
| The browser step succeeds, then the connection fails and `main.log` records the token endpoint's error, for example `client_secret is missing` | The entry has a **Client ID** but the identity provider also requires the secret | Add the secret and **Authorization server** as described under [Where the client secret goes](#where-the-client-secret-goes) |
| Sign-in fails with a port-in-use error | Another process holds the callback port, `53280` by default | Free the port, then sign in to the server again |
| `main.log` records a callback timeout | The user didn't finish signing in [in time](#how-oauth-sign-in-works), or the authorization server rejected the redirect URI | Check the registered [redirect URI](#oauth-sign-in), then sign in again |
| `main.log` names a rejected referrer host during sign-in | The identity provider completes sign-in from a host other than the one in its authorization URL | Add that hostname to **Additional redirect referrer hosts** (`oauth.additionalRedirectReferrerHosts`) |
| The browser or `main.log` shows Microsoft Entra error `AADSTS9010010` | As the OAuth `resource` parameter, Claude Desktop sends the URL that the MCP server publishes about itself. Microsoft Entra ID rejects a `resource` that isn't an Application ID URI of the API whose scopes are requested | Register that URL as an Application ID URI in Microsoft Entra ID, or set **Omit resource parameter** to **On**, as described under [Omit the resource parameter](#omit-the-resource-parameter) |
| The server shows as connected but its tool calls fail, and `main.log` records `mid-session refresh did not rotate` with an OAuth error code such as `invalid_request` as its `reason` | The identity provider refused a token refresh with an error that Claude Desktop treats as temporary, so Claude Desktop keeps retrying and doesn't ask the user to sign in again | Look up the refused request in the identity provider's sign-in log and correct what it reports |

## Related connector guides

[Connect to Google Cloud](/docs/third-party/claude-desktop/connectors-google-cloud) and [Connect to Box](/docs/third-party/claude-desktop/connectors-box) walk through two servers that need a client you register and its secret. [Connect to GitHub](/docs/third-party/claude-desktop/connectors-github) and [Connect to Microsoft 365](/docs/third-party/claude-desktop/connectors-m365) cover those connectors end to end, including the [built-in servers](/docs/third-party/claude-desktop/built-in-connectors) that run inside the app. [Connect to Salesforce](/docs/third-party/claude-desktop/connectors-salesforce) covers Salesforce's plugin marketplace and its hosted MCP server.