# Deploy with MDM
Source: https://claude.com/docs/third-party/claude-desktop/mdm

Author a full configuration in the app, export it as a profile, and deploy it fleet-wide with Jamf, Intune, Group Policy, or any MDM

On the MDM delivery model, the profile you deploy carries your organization's full configuration, and every device the profile targets gets the same settings.

Before you start, install Claude Desktop on an admin workstation; see [Installation and setup](/docs/third-party/claude-desktop/installation). If you deliver configuration from a [bootstrap server](/docs/third-party/claude-desktop/bootstrap) instead, follow that page. Your profile then carries only the bootstrap keys, but you export and deploy it as described here.

## 1. Build a configuration in the app

Launch Claude Desktop. **Do not sign in or create an Anthropic account**; stay on the sign-in screen. From the macOS menu bar (or on Windows and Linux, the application menu ☰ in the top-left of the sign-in screen), go to **Help → Troubleshooting → Enable Developer Mode**, then **Developer → Configure Third-Party Inference…** to open the [in-app configuration window](/docs/third-party/claude-desktop/in-app-configuration).

The window is organized into sections in the left sidebar. Work through them in order; each maps to a group of [configuration keys](/docs/third-party/claude-desktop/configuration), and the window validates values as you enter them. For sample sets of values, see [Recommended security profiles](/docs/third-party/claude-desktop/security-profiles).

[Unified Claude](/docs/third-party/claude-desktop/unified-claude#enabling-unified-claude) is on by default in current versions of Claude Desktop, even if your profile sets `chatTabEnabled`, `chatAdvancedFileAnalysisEnabled`, or `coworkTabEnabled` to `false`.

## 2. Export the profile

To test the configuration on your own machine, click **Apply Changes**, which writes it to your Claude settings and relaunches the app. Once it works, click **Export** and choose one of the formats under [Apply locally or export for a fleet](/docs/third-party/claude-desktop/in-app-configuration#apply-locally-or-export-for-a-fleet). **Export** leaves your local settings untouched.

### Export a configuration template

A configuration template lists the settings that your device management tool can set for Claude Desktop, and holds no values. Export one when you plan to enter values in your management console or profile editor instead of building a configuration in the app.

From the macOS menu bar (or on Windows and Linux, the application menu ☰ in the top-left of the sign-in screen), go to **Help → Troubleshooting → Enable Developer Mode**, then **Developer → Export Configuration Template…**. Every checkbox is selected when the window opens. Clear what you don't need, then export and pick where to save the file:

* **Settings to include**: **Standard Claude Desktop** is for devices that use Anthropic's models through claude.ai, and **Third-party inference** is for devices that use your organization's inference provider. Keep both for a fleet with both kinds of device, so that one template covers them all. A setting's help text says when the setting applies in one mode only, or when setting it opens Claude Desktop in third-party mode.
* **Format**: **Group Policy template (ADMX)** saves `Claude-ADMX.zip`, which holds `Claude.admx` and `en-US/Claude.adml`. **Profile Manifest (.plist)** saves `com.anthropic.claudefordesktop.plist`. With both selected, you get `Claude-Configuration-Templates.zip`, which holds all three files.

A template shows each setting under a display name. In the ADMX template, the setting's help text gives its key.

The configuration window's **Export** menu offers the same ADMX template and Profile Manifest with third-party settings only.

Profiles and Group Policy Objects built on an earlier Claude template keep working. To use a setting that only a new ADMX template lists, replace the earlier template:

* **Group Policy central store**: overwrite `Claude.admx` and `en-US\Claude.adml`.
* **Intune**: note the values and assignments in the profiles that use the earlier import, delete those profiles, delete that import, import the new files, then create the profiles again, as in Microsoft's [Replace existing ADMX files](https://learn.microsoft.com/mem/intune/configuration/administrative-templates-import-custom). Until the new profiles reach a device, Intune doesn't enforce your Claude settings there.
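
The central store update can be scripted. The following is a minimal sketch, assuming both files sit in `Claude-ADMX.zip` under exactly the names given earlier and that `store_dir` points at your central store folder. The function name is hypothetical.

```python
import zipfile
from pathlib import Path

# Assumption: the archive stores its members under exactly these names.
TEMPLATE_FILES = ("Claude.admx", "en-US/Claude.adml")


def update_central_store(zip_path, store_dir):
    """Hypothetical helper: copy both template files, overwriting older copies."""
    # Read both files first, so a missing member fails before anything is overwritten.
    with zipfile.ZipFile(zip_path) as archive:
        contents = {name: archive.read(name) for name in TEMPLATE_FILES}

    written = []
    for name, data in contents.items():
        target = Path(store_dir).joinpath(*name.split("/"))
        target.parent.mkdir(parents=True, exist_ok=True)  # creates en-US if needed
        target.write_bytes(data)
        written.append(target)
    return written
```

Reading both files before writing either means that an incomplete archive leaves the store unchanged.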

### Creating profiles for multiple user groups

Many organizations deploy distinct configurations to different populations: for example, a permissive profile for an engineering pilot group and a restricted profile for the broader rollout, or per-region profiles that point at different inference endpoints.

The configuration window can hold several named configurations. Use the picker in the top-right of the window to create, duplicate, and switch between them. **Apply Changes** and **Export** act on the selected configuration. To use a configuration on another device, click **Export**. Don't copy the app's own saved configuration files to another device or user account (see [Unreadable saved API keys](/docs/third-party/claude-desktop/data-storage#unreadable-saved-api-keys)).

In your MDM, scope each exported profile to the corresponding device or user group.

> [!NOTE]
>
> On macOS, give each Mac one machine profile with every key in it. To vary configuration between groups, scope machine profiles to device groups, or serve per-user configuration from a [bootstrap server](/docs/third-party/claude-desktop/bootstrap).
>
> On Windows, the app ignores user policy (`HKCU`) when machine policy (`HKLM`) is present. To vary configuration per user group, deliver every profile through user policy and keep `HKLM\SOFTWARE\Policies\Claude` empty, or serve per-user configuration from a [bootstrap server](/docs/third-party/claude-desktop/bootstrap). In an exported `.reg` file that you deliver through user policy, make sure the registry path starts with `HKEY_CURRENT_USER`, not `HKEY_LOCAL_MACHINE`.
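
One way to retarget an exported `.reg` file at user policy is to rewrite its key header. This is a minimal sketch that works on text you have already decoded. It assumes the export uses a standard `[HKEY_LOCAL_MACHINE\SOFTWARE\Policies\Claude]` header line, and the function name is hypothetical.

```python
import re

# Matches the Claude policy key header, including the "[-...]" form that deletes a key.
MACHINE_HEADER = re.compile(
    r"^\[(-?)HKEY_LOCAL_MACHINE\\(SOFTWARE\\Policies\\Claude)\]",
    re.IGNORECASE | re.MULTILINE,
)


def to_user_policy(reg_text):
    """Hypothetical helper: point Claude policy headers at HKEY_CURRENT_USER."""
    return MACHINE_HEADER.sub(
        lambda m: "[" + m.group(1) + "HKEY_CURRENT_USER\\" + m.group(2) + "]",
        reg_text,
    )
```

Check the file's encoding before you read it, and write it back in the same encoding. Value lines and unrelated keys pass through unchanged.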

## 3. Allow required network egress

The hosts that the app needs depend on the configuration you built. Before rolling out to devices, export the allowlist from the **Egress** section of the configuration window, and open those hosts on your perimeter firewall. For the features that you turn on, also open the [hosts that the list can leave out](/docs/third-party/claude-desktop/firewall#hosts-that-the-egress-list-can-leave-out).

Whatever your configuration, the app requires `downloads.claude.ai`, except on devices that you install with the [offline installer variant](/docs/third-party/claude-desktop/offline-installation). See [Firewall rules](/docs/third-party/claude-desktop/firewall) for each host and the setting that controls it, and for the distinction between the perimeter firewall and the in-app sandbox allowlist.
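
To assemble the full host list and spot-check it from a pilot device, you might use something like the sketch below. It assumes you have already parsed the exported allowlist into entries with no wildcards. Each entry is a hostname, or `host:port` when a URL that you configure names another port. The check connects directly to each host and uses TCP port 443 when the entry names no port. Both function names are hypothetical.

```python
import socket

ALWAYS_REQUIRED = "downloads.claude.ai"


def hosts_to_open(exported, extra=(), offline_install=False):
    """Hypothetical helper: merge exported and extra hosts into one sorted list."""
    hosts = {h.strip().lower() for h in [*exported, *extra] if h.strip()}
    if not offline_install:
        # Required on every device except offline-installer devices.
        hosts.add(ALWAYS_REQUIRED)
    return sorted(hosts)


def unreachable(hosts, default_port=443, timeout=5.0):
    """Hypothetical helper: return entries that fail a direct TCP connection."""
    failed = []
    for entry in hosts:
        # The exported list shows an entry on another port as host:port.
        host, _, port = entry.partition(":")
        address = (host, int(port) if port else default_port)
        try:
            # This check connects directly, without a proxy.
            with socket.create_connection(address, timeout=timeout):
                pass
        except OSError:  # covers DNS failures, refusals, and timeouts
            failed.append(entry)
    return failed
```

A successful TCP connection shows only that the firewall allows the connection. On a network that requires a proxy, this check can report a host as unreachable even when the app can reach it.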

## 4. Deploy the configuration

Push the exported configuration through your MDM. On macOS and Windows, put all of a device's managed keys in one location, preferably the machine location. To vary configuration per user group, see [Creating profiles for multiple user groups](#creating-profiles-for-multiple-user-groups). The app reads from these locations:

> [tab] macOS
>
> | Source | Path | Precedence |
> | - | - | - |
> | Machine profile | `/Library/Managed Preferences/com.anthropic.claudefordesktop.plist` | Highest |
> | User profile | `/Library/Managed Preferences/<user>/com.anthropic.claudefordesktop.plist` | |
> | Local (user) | `~/Library/Application Support/Claude-3p/configLibrary/` | Lowest |
>
> A `.mobileconfig` profile delivered by MDM lands in the Managed Preferences locations automatically. A profile that your MDM installs for the whole computer is a machine profile, and a profile that it installs for one user account is a user profile. Some MDMs call these computer level and user level.
>
> * **Deploy one machine profile to each Mac**: put the complete configuration in it. If a Mac also has a user profile for the app, copy the keys that you still need into the machine profile, then remove the user profile. Before you upload an exported `.mobileconfig` file, check that its `PayloadScope` is `System`, and change it if it isn't.
> * **Give Claude Desktop its own payload**: if you write the profile yourself, put `com.anthropic.claudefordesktop` in a separate payload from other preference domains, including Claude Code's. When one `com.apple.ManagedClient.preferences` payload lists several domains, macOS can apply one and drop the others without an error.
> * **Leave profile installation to your MDM**: set Apple's [`allowUIConfigurationProfileInstallation`](https://developer.apple.com/documentation/devicemanagement/restrictions) restriction to `false`. The restriction applies on macOS 13 and later, and also stops users from installing certificates themselves.

> [tab] Windows
>
> | Source | Path | Precedence |
> | - | - | - |
> | Machine policy | `HKLM\SOFTWARE\Policies\Claude` | Highest |
> | User policy | `HKCU\SOFTWARE\Policies\Claude` | |
> | Local (user) | `%LOCALAPPDATA%\Claude-3p\configLibrary\` | Lowest |
>
> A Group Policy Object or Intune configuration profile writes to the registry policy paths. The hives are not merged: when machine policy is present, the app ignores `HKCU\SOFTWARE\Policies\Claude` entirely. Machine policy counts as present when any `REG_SZ`, `REG_EXPAND_SZ`, or `REG_DWORD` value, including an empty string, sits directly under `HKLM\SOFTWARE\Policies\Claude`, or when the key's unnamed default value is set.
>
> > [!WARNING]
> >
> > Values must sit directly under `HKLM\SOFTWARE\Policies\Claude` or `HKCU\SOFTWARE\Policies\Claude`. The app never reads values nested in a subkey, which is where some ADMX-based and Policy CSP tooling writes them. Write values in the [registry value types that the app reads](/docs/third-party/claude-desktop/configuration-format#value-types-in-a-profile-or-registry-policy). The app's log and `managed-config.txt` in the [diagnostic report](/docs/third-party/claude-desktop/installation#verifying-the-deployment) warn about each configuration key written as `REG_QWORD`, `REG_MULTI_SZ`, or `REG_BINARY`. Avoid `REG_EXPAND_SZ`: a single value of that type under `HKLM` disables user policy without supplying any configuration.

> [tab] Linux
>
> The managed location is `/etc/claude-desktop/managed-settings.json`. Set its ownership and permissions as described under [The Linux configuration file](/docs/third-party/claude-desktop/configuration-format#the-linux-configuration-file).
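
Two of the macOS checks, the `PayloadScope` value and the separate payload, can run before you upload a profile. This is a minimal sketch, assuming an unsigned XML `.mobileconfig` file in which a `com.apple.ManagedClient.preferences` payload keys its `PayloadContent` by preference domain. The function name is hypothetical.

```python
import plistlib

CLAUDE_DOMAIN = "com.anthropic.claudefordesktop"
MANAGED_PREFS = "com.apple.ManagedClient.preferences"


def check_mobileconfig(data):
    """Hypothetical helper: return (profile bytes, list of findings)."""
    # Assumption: the profile is unsigned, so it parses as a plain plist.
    profile = plistlib.loads(data)
    findings = []

    # A machine profile needs System scope, so fix it in place.
    if profile.get("PayloadScope") != "System":
        profile["PayloadScope"] = "System"
        findings.append("changed PayloadScope to System")

    # Report, but don't split, a payload that Claude shares with other domains.
    for payload in profile.get("PayloadContent", []):
        if payload.get("PayloadType") != MANAGED_PREFS:
            continue
        domains = payload.get("PayloadContent", {})
        if CLAUDE_DOMAIN in domains and len(domains) > 1:
            others = sorted(set(domains) - {CLAUDE_DOMAIN})
            findings.append("shared payload with " + ", ".join(others))

    return plistlib.dumps(profile), findings
```

The sketch leaves a shared payload for you to split by hand, because each new payload needs its own identifier and UUID.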

When a managed source sets any key other than [app-behavior keys](#update-keys-and-managed-precedence), the managed configuration takes effect, the in-app configuration window becomes read-only, and locally authored values in `configLibrary/` are ignored.
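
On Windows, which managed source applies depends on what sits under `HKLM`. The sketch below is one way to audit a device against the registry rules in the Windows tab. It isn't the app's own logic, and the function names are hypothetical.

```python
POLICY_PATH = r"SOFTWARE\Policies\Claude"

# Registry type codes, matching the winreg constants of the same names.
REG_SZ, REG_EXPAND_SZ, REG_BINARY, REG_DWORD = 1, 2, 3, 4
REG_MULTI_SZ, REG_QWORD = 7, 11


def read_machine_policy():
    """Hypothetical helper: map value names to types under HKLM (Windows only)."""
    import winreg  # imported here so the rest of the file runs on any OS

    try:
        key = winreg.OpenKey(winreg.HKEY_LOCAL_MACHINE, POLICY_PATH)
    except FileNotFoundError:
        return {}
    with key:
        count = winreg.QueryInfoKey(key)[1]  # number of values, excluding subkeys
        values = (winreg.EnumValue(key, i) for i in range(count))
        return {name: kind for name, _data, kind in values}


def audit_machine_policy(values):
    """Hypothetical helper: return (user policy ignored?, names to fix)."""
    # The unnamed default value ("") counts when set.
    ignores_user_policy = any(
        name == "" or kind in (REG_SZ, REG_EXPAND_SZ, REG_DWORD)
        for name, kind in values.items()
    )
    # Types that the app warns about, plus REG_EXPAND_SZ, which you should avoid.
    avoid = (REG_QWORD, REG_MULTI_SZ, REG_BINARY, REG_EXPAND_SZ)
    to_fix = sorted(name for name, kind in values.items() if kind in avoid)
    return ignores_user_policy, to_fix
```

If you deliver configuration through user policy, `audit_machine_policy(read_machine_policy())` should report `False` as its first value.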

If you also deploy Claude Code's own managed settings to the same devices, see [Interaction with Claude Code's own managed settings](/docs/third-party/claude-desktop/code#interaction-with-claude-code%E2%80%99s-own-managed-settings) for how the two combine. To stop users from switching to standard Claude Desktop, see [Restrict a device to one deployment mode](#restrict-a-device-to-one-deployment-mode).

## 5. Distribute the app

Deploy the Claude Desktop installer to enrolled devices using your standard software-distribution mechanism. On launch, the app reads the managed configuration and detects the configured inference provider and credentials. The sign-in screen then offers users the option to start in Claude Desktop on 3P. For Macs whose users have standard accounts, deploy the `.pkg` of Claude Desktop 7.37095.0 or later, so that [updates install with no administrator prompt](/docs/third-party/claude-desktop/updates#update-claude-desktop-on-macs-with-standard-user-accounts).

## 6. Deploy organization plugins (optional)

If you're distributing [organization plugins](/docs/third-party/claude-desktop/organization-plugins), push the plugin bundles to the org-plugins directory on each device alongside the configuration profile. The app picks up the plugins at its next launch.

## Managed profile behavior

The keys in a profile also decide whether users can switch to standard Claude Desktop, and whether a device keeps settings from other sources.

### Restrict a device to one deployment mode

Claude Desktop on 3P runs on the inference provider or bootstrap server in your configuration. In standard Claude Desktop, users sign in to claude.ai. To stop users from switching a device between the two, set [`deploymentMode`](/docs/third-party/claude-desktop/configuration#deploymentmode) in the managed source:

* **`3p`**: the app uses the connection that the managed source sets, such as an inference provider or bootstrap keys. The sign-in screen doesn't offer **Or sign in with Claude.ai**. With nothing to connect to in the same managed source, the app opens standard Claude Desktop, so set a connection there to keep users from signing in to claude.ai.
* **`1p`**: the app always runs as standard Claude Desktop and ignores inference provider and bootstrap keys.
* **`any`**: the same as leaving the key unset. Where users can switch, the two modes [share some data on the device](/docs/third-party/claude-desktop/data-storage#data-shared-with-standard-claude-desktop).

With `3p` or `1p`, a user can't [move the device to an Enterprise Admin Console organization](/docs/third-party/claude-desktop/admin-console-sign-in#keep-a-device-on-its-managed-profile), and the app doesn't offer or accept the [Claude API account sign-in](/docs/third-party/claude-desktop/claude-api#which-devices-offer-the-claude-api-account-sign-in). To allow the move only to your organization, set [`forceLoginOrgUUID`](/docs/third-party/claude-desktop/admin-console-sign-in#keep-a-device-on-its-managed-profile) instead. The app ignores `deploymentMode` in a bootstrap response. It treats a misspelled `deploymentMode` value as `3p`.

`deploymentMode` requires Claude Desktop 4.16336.0 or later. Earlier versions read [`disableDeploymentModeChooser`](/docs/third-party/claude-desktop/configuration#disabledeploymentmodechooser), and later ones still read it, so an existing profile works as before. On a device without a bootstrap server, `disableDeploymentModeChooser` set to `true` in a managed source does what `3p` does, unless `deploymentMode` is `1p`. On a device with a bootstrap server, the response replaces the profile's `disableDeploymentModeChooser`, so set `deploymentMode` to `3p` in the profile to restrict that device.
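
The interaction between the two keys on 4.16336.0 or later can be modeled as follows. This is a sketch of the rules in this section rather than the app's code. It assumes values are already decoded into Python types, and it covers only the restriction that the profile itself sets. The function name is hypothetical.

```python
def effective_restriction(profile, has_bootstrap_server=False):
    """Hypothetical model: return "1p", "3p", or "any" as set by the profile."""
    # The app ignores deploymentMode in a bootstrap response; unset behaves like "any".
    mode = profile.get("deploymentMode", "any")
    if mode == "1p":
        return "1p"
    if mode != "any":
        return "3p"  # "3p" itself, or a misspelled value

    # With a bootstrap server, the response replaces the profile's chooser key.
    if not has_bootstrap_server and profile.get("disableDeploymentModeChooser") is True:
        return "3p"
    return "any"


print(effective_restriction({"disableDeploymentModeChooser": True}))        # 3p
print(effective_restriction({"disableDeploymentModeChooser": True}, True))  # any
```

The second call shows why a device with a bootstrap server needs `deploymentMode` in its profile. The model doesn't check for a connection, which `3p` also needs.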

While a fleet updates to 4.16336.0, plan for these cases:

* **A profile that gains `3p`, or gains `1p` and sets nothing to connect to**: also set `disableDeploymentModeChooser` to `true` until every device has updated. On a device with a bootstrap server, set it in the response too. If a profile that you export from the [in-app configuration window](/docs/third-party/claude-desktop/in-app-configuration) doesn't set `disableDeploymentModeChooser` to `true`, add the key to the exported file.
* **[The Linux file](/docs/third-party/claude-desktop/configuration-format#the-linux-configuration-file)**: an earlier version treats `deploymentMode` as a key that it doesn't recognize (see [Keys that an earlier version does not recognize](#keys-that-an-earlier-version-does-not-recognize)), so add it to a device's file after that device updates.
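
If a script builds your profiles, these two cases might look like the sketch below. It assumes version strings are dotted integers and that you track whether the fleet has finished updating. The function and parameter names are hypothetical.

```python
DEPLOYMENT_MODE_MIN = (4, 16336, 0)


def profile_keys(mode, has_connection, fleet_updated):
    """Hypothetical helper: keys to add to a profile during the rollout."""
    keys = {"deploymentMode": mode}
    needs_old_key = mode == "3p" or (mode == "1p" and not has_connection)
    if needs_old_key and not fleet_updated:
        # Earlier versions read only this key; set it in a bootstrap response too.
        keys["disableDeploymentModeChooser"] = True
    return keys


def linux_can_add_mode(installed_version):
    """Hypothetical helper: True once this device recognizes deploymentMode."""
    # Assumption: the version is dotted integers, such as "4.16336.0".
    parts = tuple(int(part) for part in installed_version.split("."))
    return parts >= DEPLOYMENT_MODE_MIN
```

Comparing integer tuples avoids a string comparison, which would sort `18.19841.0` before `4.16336.0`.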

### Update keys and managed precedence

When a managed source, such as an MDM profile or registry policy, sets only **app-behavior keys**, the device keeps the rest of its configuration. You can use such a profile to set an update policy, a restart window, or a network proxy from MDM without managing the whole configuration. The configuration window stays editable, and values from the local configuration, a bootstrap server, or the Enterprise Admin Console still apply, except for the keys that Claude Desktop takes from the profile alone. The profile still [changes some behaviors on the device](#what-a-profile-or-policy-changes-on-a-device).

Claude Desktop takes each key that the profile sets from the profile alone, and ignores values for that key from any other source. Some keys also make Claude Desktop take related keys from the profile alone, because another source's value for a related key could undo the profile's key. For example, with `egressProxyUrl` in the profile, Claude Desktop also ignores `egressProxyPacUrl` in the local configuration, which would otherwise take precedence over the profile's proxy.

The first column lists the app-behavior keys that the [configuration reference](/docs/third-party/claude-desktop/configuration) describes, and [`sshHostProgramsPreinstalled`](/docs/third-party/claude-desktop/ssh-hosts#preinstall-the-remote-server-and-claude-code-on-ssh-hosts). When the profile sets one of them, Claude Desktop also takes the keys in the second column from the profile alone:

| Key that the profile sets | Other keys that Claude Desktop takes from the profile alone |
| - | - |
| [`disableAutoUpdates`](/docs/third-party/claude-desktop/configuration#disableautoupdates) | `releaseChannel`, `updateViaUpdatesHost`, `egressProxyUrl`, `egressProxyPacUrl`, and `relaunchEnforcementHours` |
| [`releaseChannel`](/docs/third-party/claude-desktop/configuration#releasechannel) | `disableAutoUpdates`, `updateViaUpdatesHost`, `egressProxyUrl`, `egressProxyPacUrl`, and `relaunchEnforcementHours` |
| [`autoUpdaterEnforcementHours`](/docs/third-party/claude-desktop/configuration#autoupdaterenforcementhours) | `disableAutoUpdates`, `releaseChannel`, `updateViaUpdatesHost`, `egressProxyUrl`, `egressProxyPacUrl`, and `relaunchEnforcementHours` |
| [`autoUpdaterIdleRestartHours`](/docs/third-party/claude-desktop/configuration#autoupdateridlerestarthours) | `disableAutoUpdates`, `releaseChannel`, `updateViaUpdatesHost`, `egressProxyUrl`, `egressProxyPacUrl`, and `relaunchEnforcementHours` |
| [`installedUpdateEnforcementHours`](/docs/third-party/claude-desktop/configuration#installedupdateenforcementhours) | `installedUpdateEnforcementEnabled` |
| [`relaunchEnforcementHours`](/docs/third-party/claude-desktop/configuration#relaunchenforcementhours) | `configRecheckIntervalMinutes` |
| [`configRecheckIntervalMinutes`](/docs/third-party/claude-desktop/configuration#configrecheckintervalminutes) | `relaunchEnforcementHours` |
| [`egressProxyUrl`](/docs/third-party/claude-desktop/configuration#egressproxyurl) | `egressProxyPacUrl` and `relaunchEnforcementHours` |
| [`egressProxyPacUrl`](/docs/third-party/claude-desktop/configuration#egressproxypacurl) | `egressProxyUrl` and `relaunchEnforcementHours` |
| [`installedUpdateEnforcementEnabled`](/docs/third-party/claude-desktop/configuration#installedupdateenforcementenabled), [`updateViaUpdatesHost`](/docs/third-party/claude-desktop/configuration#updateviaupdateshost), [`disableWslSessions`](/docs/third-party/claude-desktop/configuration#disablewslsessions), [`claudeCodeProcessWrapperEnabled`](/docs/third-party/claude-desktop/configuration#claudecodeprocesswrapperenabled), [`builtinBrowserClientCertificateHosts`](/docs/third-party/claude-desktop/configuration#builtinbrowserclientcertificatehosts), [`remoteFileDownloads`](/docs/third-party/claude-desktop/configuration#remotefiledownloads), [`organizationAnnouncement`](/docs/third-party/claude-desktop/configuration#organizationannouncement), [`deploymentLogo`](/docs/third-party/claude-desktop/configuration#deploymentlogo), [`disableConfigDeprecationWarnings`](/docs/third-party/claude-desktop/configuration#disableconfigdeprecationwarnings), [`sshHostProgramsPreinstalled`](/docs/third-party/claude-desktop/ssh-hosts#preinstall-the-remote-server-and-claude-code-on-ssh-hosts) | No other key |

A key that Claude Desktop takes from the profile alone, and that the profile doesn't set, takes its default, so set it in the profile when you want another value. A key that you add to the profile this way also makes Claude Desktop take its own row's keys from the profile alone. A key that the profile sets with an empty value, or with a value that Claude Desktop can't read, still makes Claude Desktop ignore other sources' values for that key and for its related keys.
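
The table and these rules can be expressed as a small lookup, which helps predict which values from other sources survive. This is a sketch rather than the app's merge logic. It assumes the profile sets only app-behavior keys and that all other sources are already combined into one dictionary. The function names and sample values are hypothetical.

```python
# The four update rows cover the same keys once you count each row's own key.
UPDATE_ROW = {
    "disableAutoUpdates", "releaseChannel", "updateViaUpdatesHost",
    "egressProxyUrl", "egressProxyPacUrl", "relaunchEnforcementHours",
}
RELATED = {
    "disableAutoUpdates": UPDATE_ROW,
    "releaseChannel": UPDATE_ROW,
    "autoUpdaterEnforcementHours": UPDATE_ROW,
    "autoUpdaterIdleRestartHours": UPDATE_ROW,
    "installedUpdateEnforcementHours": {"installedUpdateEnforcementEnabled"},
    "relaunchEnforcementHours": {"configRecheckIntervalMinutes"},
    "configRecheckIntervalMinutes": {"relaunchEnforcementHours"},
    "egressProxyUrl": {"egressProxyPacUrl", "relaunchEnforcementHours"},
    "egressProxyPacUrl": {"egressProxyUrl", "relaunchEnforcementHours"},
}


def profile_only_keys(profile):
    """Hypothetical model: keys taken from the profile alone."""
    keys = set(profile)  # a key counts even when its value is empty
    for key in profile:
        # Only keys that the profile sets bring in their row.
        keys |= RELATED.get(key, set())
    return keys


def surviving_values(profile, other_sources):
    """Hypothetical model: values from other sources that still apply."""
    locked = profile_only_keys(profile)
    return {k: v for k, v in other_sources.items() if k not in locked}


# Hypothetical sample values.
profile = {"egressProxyUrl": "http://proxy.example.com:8080"}
local = {
    "egressProxyPacUrl": "http://pac.example.com/proxy.pac",
    "configRecheckIntervalMinutes": 30,
}
print(surviving_values(profile, local))  # {'configRecheckIntervalMinutes': 30}
```

Here the local `configRecheckIntervalMinutes` still applies, because the profile doesn't set `relaunchEnforcementHours` itself. Adding that key to the profile would bring in its row as well.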

With a profile that sets only app-behavior keys, what the device connects to is still set in the local configuration, which a user can edit. If a user names a server there to run sessions, Claude Desktop refuses that server and can't start a session. Most app-behavior keys then stop applying, including the update, restart, and re-check timing keys and the network proxy keys. The keys `disableAutoUpdates`, `updateViaUpdatesHost`, and `releaseChannel` still apply. To prevent this, set the connection in the profile, or set [`deploymentMode`](#restrict-a-device-to-one-deployment-mode) to `1p` on a device that only signs in to claude.ai.

Before Claude Desktop 18.19841.0, most app-behavior keys formed one group, and a profile that set any of them made Claude Desktop ignore other sources' values for the whole group. Plan for that difference:

* **On those versions**: put every app-behavior key that you use in the profile (see [Keys that an earlier version does not recognize](#keys-that-an-earlier-version-does-not-recognize)).
* **Before you update a device whose profile sets only app-behavior keys**: check what the [local configuration](/docs/third-party/claude-desktop/configuration-format#where-claude-desktop-reads-configuration-on-a-device), your bootstrap server, and the Enterprise Admin Console set for the app-behavior keys that the profile leaves out. A value there that earlier versions ignored can apply from the first launch after the update. To stop every other source from changing a key, set that key in the profile.

For example, after the update, these values in a user's local configuration apply:

* **`disableAutoUpdates`**, on a device whose profile sets neither that key nor a key whose row lists it: the user can turn off updates.
* **`egressProxyUrl`**, on a device whose profile sets neither that key nor a key whose row lists it: a proxy that no longer works stops Claude Desktop from reaching your inference provider. To fix this, remove `egressProxyUrl` from the local configuration, or set the proxy in the profile.
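
To find devices affected by these two cases before the update, you can read the table in reverse and ask which profile keys cover each local key. This minimal sketch handles only these two keys and assumes you have both configurations as dictionaries. The function name is hypothetical.

```python
# For each local key, the profile keys that make Claude Desktop ignore it:
# the key itself, plus every key whose table row lists it.
COVERED_BY = {
    "disableAutoUpdates": {
        "disableAutoUpdates", "releaseChannel",
        "autoUpdaterEnforcementHours", "autoUpdaterIdleRestartHours",
    },
    "egressProxyUrl": {
        "egressProxyUrl", "egressProxyPacUrl", "disableAutoUpdates",
        "releaseChannel", "autoUpdaterEnforcementHours",
        "autoUpdaterIdleRestartHours",
    },
}


def uncovered_local_keys(profile, local):
    """Hypothetical helper: local keys that the profile doesn't override."""
    return sorted(
        key
        for key, covering in COVERED_BY.items()
        if key in local and covering.isdisjoint(profile)
    )
```

For each key that the check returns, set the key in the profile or remove it from the local configuration.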

### What a profile or policy changes on a device

A profile or policy for Claude Desktop, even one that leaves the local configuration in place, changes these behaviors on the device, among others:

* **Sessions in Windows Subsystem for Linux (WSL)**: Claude Desktop refuses them unless machine policy (`HKLM`) sets [`disableWslSessions`](/docs/third-party/claude-desktop/configuration#disablewslsessions) to `false`. Claude Desktop ignores a per-user `false`.
* **Shell commands in Code sessions**: Claude Code's sandbox turns on where it can run, and shell commands reach no host (see [Unset allowlist in Code sessions](/docs/third-party/claude-desktop/web-tools#unset-allowlist-in-code-sessions)). This happens when the profile leaves the local configuration in place and the user left **Allowed egress hosts** at **Not set**. Have the user add the hosts that shell commands need under **Capabilities → Allowed egress hosts** in the [in-app configuration window](/docs/third-party/claude-desktop/in-app-configuration). A profile that holds the whole configuration sets the hosts itself, in `allowedEgressHosts`.
* **File downloads from an SSH host or WSL**: an unset [`remoteFileDownloads`](/docs/third-party/claude-desktop/configuration#remotefiledownloads) means `limited` on the device. In Claude Desktop 6.6395.0 or later, an unset key means `all` on a device where Claude Desktop finds no profile, policy, or other [sign of an administrator](/docs/third-party/claude-desktop/ssh-access#downloads-when-remotefiledownloads-is-unset).
* **`allowedEgressHosts` in the profile**: keep [`allowedEgressHosts`](/docs/third-party/claude-desktop/configuration#allowedegresshosts) out of a profile or policy that doesn't set a connection. With that key and without a connection, the profile replaces the user's configuration, and Claude Desktop starts with nothing to connect to.
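
Three of these effects are visible from the policy alone, so a pre-deployment check can flag them. This is a sketch, assuming values are decoded into Python types and that you supply `connection_keys`, the set of keys that define a connection for your provider. The function and parameter names are hypothetical.

```python
def lint_policy(policy, connection_keys, machine_scope):
    """Hypothetical helper: return warnings for one profile or policy."""
    warnings = []

    # WSL sessions need an explicit false in machine policy.
    if not (machine_scope and policy.get("disableWslSessions") is False):
        warnings.append("WSL sessions are refused on Windows")

    # Another source could still set this key, so this is only a prompt to check.
    if "remoteFileDownloads" not in policy:
        warnings.append("remoteFileDownloads means limited if left unset")

    # Assumption: connection_keys lists every key that sets a connection.
    has_connection = not set(connection_keys).isdisjoint(policy)
    if "allowedEgressHosts" in policy and not has_connection:
        warnings.append("allowedEgressHosts without a connection")

    return warnings
```

The last warning is the one to block a rollout on, because it leaves Claude Desktop with nothing to connect to.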

### Keys that an earlier version does not recognize

Update a device before you add a key that its version of Claude Desktop doesn't recognize. What that version does with the key differs by platform:

* **Windows**: a machine policy (`HKLM`) that holds only keys that the version doesn't recognize turns off the settings from the [in-app configuration window](/docs/third-party/claude-desktop/in-app-configuration), the [Enterprise Admin Console](/docs/third-party/claude-desktop/admin-console), or a [bootstrap server](/docs/third-party/claude-desktop/bootstrap). That includes the connection. If the policy also holds a key that the version recognizes, Claude Desktop ignores the unrecognized key.
* **Linux**: an unrecognized key in `/etc/claude-desktop/managed-settings.json` turns off the same settings when the file holds no other key, or only [app-behavior keys](#update-keys-and-managed-precedence). Where the file also sets a connection, the file still applies. In that case, a device that uses the Enterprise Admin Console goes back to the file's settings at its next launch, and features that need Claude Desktop to read every key of the file, such as automatic deletion of idle sessions, can stay off.
* **macOS**: Claude Desktop doesn't see the key and keeps its settings. The profile still changes behaviors on the device (see [What a profile or policy changes on a device](#what-a-profile-or-policy-changes-on-a-device)).
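
The three platform rules can be summarized as one check. This is a sketch rather than the app's logic. It assumes you maintain the sets of recognized and app-behavior keys for the installed version, and that the Windows keys come from machine policy. The function and parameter names are hypothetical.

```python
def unknown_key_drops_settings(platform, keys, recognized, app_behavior):
    """Hypothetical model: True if an unrecognized key turns off other sources."""
    keys = set(keys)
    known = keys & set(recognized)
    if keys == known:
        return False  # no unrecognized key

    if platform == "windows":
        # Assumption: keys describes HKLM. One recognized key avoids the problem.
        return not known
    if platform == "linux":
        # True when the file holds no other key, or only app-behavior keys.
        return known <= set(app_behavior)
    return False  # macOS doesn't see the unrecognized key
```

A `False` result doesn't mean that nothing changes. For example, a Linux file that also sets a connection can still leave some features off.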

## Next steps

After deployment, use the checks in [Verifying the deployment](/docs/third-party/claude-desktop/installation#verifying-the-deployment) to confirm that devices picked up the configuration.