# Models and effort levels
Source: https://claude.com/docs/third-party/claude-desktop/models

Which models Claude Desktop on 3P offers, the default model and its starting effort level, per-model effort caps, display names, and 1M-context variants

Claude Desktop on third-party (3P) builds the model picker in the Claude and Code tabs from your configuration. Your configuration decides which models the picker offers, which model and effort level each new conversation starts with, and which effort levels users can choose. You control all three with the keys under **Models** in the [in-app configuration window](/docs/third-party/claude-desktop/in-app-configuration). The [configuration reference](/docs/third-party/claude-desktop/configuration#models) lists every field.

## Model list and default model

[`inferenceModels`](/docs/third-party/claude-desktop/configuration#inferencemodels) lists the models the picker offers. Write each entry with the exact model ID your provider expects, such as `us.anthropic.claude-sonnet-5` on Amazon Bedrock or `claude-sonnet-5` on Google Cloud's Agent Platform. The first entry is the default model. New chats, tasks, and Code sessions start on the default model until a user picks another model. To control whether a user's choice carries over to later conversations and sessions, see [Start every conversation on the default model](#start-every-conversation-on-the-default-model).
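
As a minimal sketch, assuming an Amazon Bedrock deployment that serves both of these IDs, the following list offers two models. Because `us.anthropic.claude-sonnet-5` comes first, it is the default model:

```json theme={null}
{
  "inferenceModels": [
    "us.anthropic.claude-sonnet-5",
    "us.anthropic.claude-opus-5"
  ]
}
```

To make the Opus model the default, swap the order of the two entries.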

In Claude Desktop 20.10192.0 or later, you can add entries without typing the IDs if your provider and credential kind support model discovery. In the [in-app configuration window](/docs/third-party/claude-desktop/in-app-configuration), click **Test model discovery**, and then add the models that the test found from the **Choose a model** menu under the model list.

In Claude Desktop 20.12914.0 or later, the menu lists Claude models by name before you run the test, except on Amazon Bedrock Mantle, in AWS GovCloud Regions, and in a single region of Google Cloud's Agent Platform. If your gateway uses its own model names, add the models that the test found instead of the ones that the menu lists by name. Microsoft Foundry has no such test, so if your deployments have their own names, enter those names.

On Amazon Bedrock outside the US, a model marked **(global)** has a `global.` ID, so AWS can process its requests in any Region. To keep requests in your geography, enter an ID with that geography's prefix, such as `eu.`.

If you leave `inferenceModels` unset and your provider and credential kind support [model discovery](/docs/third-party/claude-desktop/configuration#modeldiscoveryenabled), Claude Desktop fills the picker from the provider's model list at launch. Unless you [set the default model](#set-the-default-model-without-a-model-list), the default model then differs by provider:

* **The [Claude API](/docs/third-party/claude-desktop/claude-api), Claude Platform on AWS, and Claude Models on Google Cloud (Anthropic managed)**: the default model is Claude Code's default model, and the picker lists that model first. Anthropic's [model catalog](/docs/third-party/claude-desktop/configuration#modelcatalogenabled) names that model. Where the app [doesn't fetch the catalog](/docs/third-party/claude-desktop/telemetry#model-catalog), it uses the copy of the catalog that ships with the app. Before Claude Desktop 19.28495.1, a device that the Enterprise Admin Console managed used the first discovered model.
* **Other providers**: the first discovered model is the default model.

Each entry is either a model ID string or an object. In an object, `name` holds the model ID and every other field is optional. These optional fields change how the picker shows the model and which options it offers for it:

* `labelOverride` sets the display name for an ID the picker can't turn into a readable name, such as a gateway routing alias or an Amazon Bedrock application inference profile ARN. Claude Desktop still sends `name` to your provider.
* `supports1m: true` adds a second picker entry for the model. Its name ends in **1M**, and **1M context window** appears beneath it. Set the field only when your deployment accepts 1M-token requests for that model. Otherwise, requests from the 1M entry fail at the provider.
* `prefer1m: true`, with `supports1m: true`, shows the model as one entry. New conversations with it use the 1M context window. To do this for every entry that sets `supports1m`, set [`modelPrefer1mContext`](/docs/third-party/claude-desktop/configuration#modelprefer1mcontext) to `true`. When discovery fills the picker from a gateway, that key applies to every model the gateway [marks as supporting 1M](/docs/third-party/claude-desktop/gateway#optional-fields-in-the-model-list).
* `behavesAs` names the Claude model behind an ID that Claude Desktop can't identify, such as a gateway routing alias. The picker then shows that model's **Effort** control. See [Map an unrecognized model ID to a Claude model](#map-an-unrecognized-model-id-to-a-claude-model).
* `supportsFastMode: true` lets users turn on fast mode for the model in Code sessions. See [Offer fast mode in Code](#offer-fast-mode-in-code).
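
The following sketch mixes both entry forms. It assumes a gateway that serves a routing alias and accepts 1M-token requests for it. The alias `hypothetical-team-route` and its label are made-up placeholders:

```json theme={null}
{
  "inferenceModels": [
    "claude-sonnet-5",
    {
      "name": "hypothetical-team-route",
      "labelOverride": "Hypothetical team model",
      "supports1m": true
    }
  ]
}
```

The picker should show the alias under its label, plus a second entry for it whose name ends in **1M**. Requests still carry `hypothetical-team-route` as the model ID.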

On any provider, a chat, task, or Code session on an entry without `supports1m` assumes a context window that depends on the model ID:

* **An ID recognized as a model with a native 1M context window**, such as `us.anthropic.claude-opus-5`: you don't need `supports1m` or `prefer1m`. Setting them doesn't change the assumed window. For the size at which a Code session on the model compacts, see [Compaction in Code sessions on 1M models](/docs/third-party/claude-desktop/gateway-context-window#compaction-in-code-sessions-on-1m-models). For Claude Desktop versions earlier than 2.19675.0, see [The context window that a session assumes](/docs/third-party/claude-desktop/gateway-context-window#the-context-window-that-a-session-assumes) on an LLM gateway. To check whether a model has a native 1M context window, see [Extended context](https://code.claude.com/docs/en/model-config#extended-context) in the Claude Code documentation, which lists the models that run with the 1M window by default.
* **An ID for a model without a native 1M context window, or an unrecognized ID whose entry doesn't set `behavesAs`**, such as `us.anthropic.claude-opus-4-6-v1` or a gateway routing alias: the assumed window is 200K tokens. If your deployment accepts 1M-token requests for the model, [set a larger context window for it](#set-a-larger-context-window-for-a-model).
* **An unrecognized ID whose entry sets [`behavesAs`](#map-an-unrecognized-model-id-to-a-claude-model)**, when sessions reach the model through an LLM gateway: the assumed window is the window of the model that `behavesAs` names.
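
As a sketch of the three cases, assume an LLM gateway that accepts all of the following IDs. The two `hypothetical-` aliases are made-up names:

```json theme={null}
{
  "inferenceModels": [
    "us.anthropic.claude-opus-5",
    "hypothetical-plain-alias",
    {
      "name": "hypothetical-sonnet-alias",
      "behavesAs": "claude-sonnet-5"
    }
  ]
}
```

Under the rules above, sessions on the first entry assume its native 1M window, sessions on the second assume 200K tokens, and sessions on the third assume the window of Claude Sonnet 5.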

### Set the default model without a model list

In Claude Desktop 20.24353.0 or later, you can choose the default model and leave `inferenceModels` unset, so that the picker still offers every model that model discovery finds. Update your devices first, because an [earlier version doesn't recognize the key](/docs/third-party/claude-desktop/mdm#keys-that-an-earlier-version-does-not-recognize). Then set [`defaultModel`](/docs/third-party/claude-desktop/configuration#defaultmodel) to the model's ID:

```json theme={null}
{
  "defaultModel": "claude-sonnet-5"
}
```

A Claude model ID such as `claude-sonnet-5` also matches your provider's ID for that model with a date or a prefix, including `global.`. To start sessions in one geography, enter your provider's full ID, such as `eu.anthropic.claude-sonnet-5`.
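
For example, assuming an Amazon Bedrock deployment where discovery finds the `eu.` ID, this sketch names that ID in full so that new sessions don't start on a `global.` ID for the same model:

```json theme={null}
{
  "defaultModel": "eu.anthropic.claude-sonnet-5"
}
```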

Choose a model that every user is allowed to use. If your gateway lists the model but denies a user access to it, that user's new sessions fail until the user picks another model.

Claude Desktop ignores `defaultModel` in these cases:

* You set `inferenceModels`, whose first entry is then the default model
* Your provider doesn't offer the model, or you [turned the model off](#turn-off-single-models)
* The value is a family name such as `sonnet` or a display name such as `Opus 5.5`, and no model has exactly that ID

A change to `defaultModel` can [replace users' earlier model choices once](#when-you-change-the-default-model). The key doesn't apply to the Claude add-in for Microsoft 365 or to Claude Code in a terminal.

### Turn off single models

In Claude Desktop 20.10192.0 or later, you can turn off individual Claude models and leave all others available, including the ones that your provider adds later. Update your devices first, because an [earlier version doesn't recognize the key](/docs/third-party/claude-desktop/mdm#keys-that-an-earlier-version-does-not-recognize). Then list the models in [`deniedModels`](/docs/third-party/claude-desktop/configuration#deniedmodels). This example turns off every Opus model:

```json theme={null}
{
  "deniedModels": ["opus"]
}
```

The picker leaves these models out, even if `inferenceModels` lists them, and Claude Desktop doesn't start chats, tasks, or Code sessions on them. If the first model in your list is turned off, the next model that isn't turned off becomes the default model.

Each entry turns off the following:

* **`opus`, `sonnet`, `haiku`, or `fable`**: every model of that family, including later ones
* **An ID with a full version, such as `claude-opus-5-5`**: that version, with any date or provider prefix in its ID
* **An ID with only the major version, such as `claude-opus-5`**: every 5.x version of that model family
* **Any other text, such as a gateway routing alias**: only the model with exactly that ID. A name that the picker shows, such as `Opus 5.5`, therefore doesn't turn off any Claude model.
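
The following sketch combines three of these entry forms. `hypothetical-legacy-route` is a made-up gateway routing alias:

```json theme={null}
{
  "deniedModels": ["haiku", "claude-opus-5-5", "hypothetical-legacy-route"]
}
```

This list should turn off every Haiku model, version 5.5 of Opus under any date or provider prefix, and the one model whose ID is exactly `hypothetical-legacy-route`. Other Opus versions stay available.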

An entry that turns off a Claude model also turns off each ID in `inferenceModels` whose [`behavesAs`](#map-an-unrecognized-model-id-to-a-claude-model) names that model. If the value of `deniedModels` isn't a list, every Claude model is off until you correct the value.
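
As a sketch of how the two keys interact, assume a gateway that serves these three IDs, where `hypothetical-opus-alias` is a made-up routing alias:

```json theme={null}
{
  "inferenceModels": [
    "claude-opus-5-5",
    {
      "name": "hypothetical-opus-alias",
      "behavesAs": "claude-opus-5-5"
    },
    "claude-sonnet-5"
  ],
  "deniedModels": ["claude-opus-5"]
}
```

The `claude-opus-5` entry covers every 5.x Opus version, so it turns off the first entry directly and the alias through its `behavesAs`. That leaves `claude-sonnet-5` as the only model in the picker and as the default model.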

`deniedModels` doesn't cover the following:

* The Claude add-in for Microsoft 365
* Claude Code in a terminal
* Subagents on an SSH host where a [launcher](/docs/third-party/claude-desktop/code-launcher) starts Claude Code

### Set a larger context window for a model

A session compacts a long conversation to stay within the context window that it assumes for the model, even when your provider accepts more. If sessions assume 200K tokens for a model but your deployment accepts 1M-token requests for it, declare the larger window on the model's `inferenceModels` entry:

* **A gateway routing alias for a Claude model with a native 1M context window**, such as Claude Sonnet 5: set [`behavesAs`](#map-an-unrecognized-model-id-to-a-claude-model) to that model's ID. New sessions on the alias assume that model's window.
* **Any other model that your deployment serves with a 1M context window**: set `supports1m` and `prefer1m`. New chats, tasks, and Code sessions on the model request the 1M context window from your provider. With `supports1m` alone, only sessions that a user starts on the **1M context window** entry get the larger window.

The following configuration declares a larger window for two gateway routing aliases:

```json theme={null}
{
  "inferenceModels": [
    {
      "name": "acme-claude-sonnet",
      "behavesAs": "claude-sonnet-5"
    },
    {
      "name": "acme-claude-large",
      "supports1m": true,
      "prefer1m": true
    }
  ]
}
```

After users [relaunch Claude Desktop](/docs/third-party/claude-desktop/configuration-format#when-a-configuration-change-on-a-device-takes-effect) and start a new session on either alias, the session goes past 200K tokens without compacting. To confirm it in your gateway's logs, see [Use the 1M context window](/docs/third-party/claude-desktop/gateway-context-window#use-the-1m-context-window).

Declare a larger window only for a model that accepts the larger requests. If the model's real limit is smaller than the window you declare, requests past that limit fail at your provider. Through a gateway, the session then compacts only if the gateway forwards the provider's too-long error unchanged.

## Effort levels

An effort level sets how much thinking Claude puts into each response. Higher levels give more thorough answers but take longer and use more tokens. Users choose the level with the **Effort** control in the model picker.

Each model starts at Anthropic's recommended level unless you configure otherwise. The **Effort** control marks the starting level: **Recommended** for Anthropic's recommended level, or **Default** where your `defaultModelEffort` or `maxEffort` sets the level. Before Claude Desktop 19.28495.1, the mark is always **Default**. For a model that Claude Desktop can't identify from its ID, see [Map an unrecognized model ID to a Claude model](#map-an-unrecognized-model-id-to-a-claude-model).

### Per-model effort cap

[`maxEffort`](/docs/third-party/claude-desktop/configuration#inferencemodels) on an `inferenceModels` entry sets the highest effort level Claude Desktop offers for that model in the Claude and Code tabs. Set it to `low`, `medium`, `high`, `xhigh`, or `max`. The picker shows `xhigh` as **Extra**. The **Effort** control doesn't offer levels above the cap.

In Code sessions, the cap also limits Claude Code's own effort settings, such as a `CLAUDE_CODE_EFFORT_LEVEL` environment variable or the `/effort` command. If a model's recommended level is above its cap, the model starts at the cap. If Claude Desktop doesn't recognize the `maxEffort` value, it caps the model at `low`.
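
The following sketch sets a different cap for each model. It assumes that your provider serves both IDs and that Claude Opus 5 offers the `xhigh` level:

```json theme={null}
{
  "inferenceModels": [
    { "name": "claude-sonnet-5", "maxEffort": "medium" },
    { "name": "claude-opus-5", "maxEffort": "xhigh" }
  ]
}
```

The **Effort** control should stop at medium for Claude Sonnet 5 and at **Extra** for Claude Opus 5.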

### Starting effort level for the default model

[`defaultModelEffort`](/docs/third-party/claude-desktop/configuration#defaultmodeleffort) sets the effort level the default model starts at, in place of its recommended level. Other models keep their recommended level. If you set a level the default model doesn't offer, or one above its `maxEffort`, the default model starts at the nearest lower level it offers.
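
As a minimal sketch of a starting level above the cap, assuming your provider serves `claude-sonnet-5`:

```json theme={null}
{
  "inferenceModels": [
    { "name": "claude-sonnet-5", "maxEffort": "high" }
  ],
  "defaultModelEffort": "max"
}
```

Because `max` is above the `high` cap, the model should start at high, the nearest lower level that it offers.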

In Code sessions, the `CLAUDE_CODE_EFFORT_LEVEL` environment variable or `effortLevel` in Claude Code's settings takes priority over `defaultModelEffort`.

`defaultModelEffort` also applies when [model discovery](/docs/third-party/claude-desktop/configuration#modeldiscoveryenabled) fills the picker instead of an `inferenceModels` list.

### Map an unrecognized model ID to a Claude model

Some model IDs, such as a gateway routing alias, don't name a specific Claude model, so the picker shows no **Effort** control for them. To give such an ID the controls of the Claude model behind it, set [`behavesAs`](/docs/third-party/claude-desktop/configuration#inferencemodels) on its `inferenceModels` entry to that model's ID. In the [in-app configuration window](/docs/third-party/claude-desktop/in-app-configuration), enter that ID in the model's **Claude model behind this ID** field. `behavesAs` requires Claude Desktop 4.29.0 or later.

```json theme={null}
{
  "inferenceModels": [
    {
      "name": "acme-claude-sonnet",
      "behavesAs": "claude-sonnet-5"
    }
  ]
}
```

With this entry, the picker shows `acme-claude-sonnet` with the controls of Claude Sonnet 5: its effort levels in the Claude and Code tabs, and its **Thinking** switch in the Claude tab. The model starts at Claude Sonnet 5's recommended level, and `defaultModelEffort` and `maxEffort` still apply. Claude Desktop still sends `name` to your provider. Through an LLM gateway, sessions also assume Claude Sonnet 5's [context window](/docs/third-party/claude-desktop/gateway-context-window).

If the ID contains a Claude model version, set `behavesAs` to that same model. If the ID routes to a model other than the version it contains, use an ID without a version, because the version in the ID takes priority: whatever `behavesAs` says, sessions treat both `acme-claude-sonnet-4-6` and `acme-claude-sonnet-4.6` as Claude Sonnet 4.6. Before Claude Desktop 4.16336.0, sessions treat `acme-claude-sonnet-4.6` as Claude Sonnet 4 and send no effort level. Until every device runs Claude Desktop 4.16336.0 or later, write the model version with hyphens, such as `acme-claude-sonnet-4-6`.
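
The following sketch shows both patterns. It assumes that `claude-sonnet-4-6` is the ID for Claude Sonnet 4.6, and `hypothetical-unversioned-route` is a made-up alias that routes to Claude Sonnet 5:

```json theme={null}
{
  "inferenceModels": [
    {
      "name": "acme-claude-sonnet-4-6",
      "behavesAs": "claude-sonnet-4-6"
    },
    {
      "name": "hypothetical-unversioned-route",
      "behavesAs": "claude-sonnet-5"
    }
  ]
}
```

The first ID contains a version, written with hyphens, and its `behavesAs` names that same version. The second ID contains no version, so nothing in it conflicts with `behavesAs`.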

To check a value, go to **Help > Troubleshooting > Generate Diagnostic Report**, click **Export to file**, and open the saved `.zip` file:

* **`model-selection.txt`**: the entry's `behavesAs` line says whether the picker uses the value. `(the picker offers that model's options)` means it does.
* **`managed-config.txt`**: `behavesAs dropped: not an accepted value` under `Parse errors` means the value isn't a model ID. Enter a full ID such as `claude-sonnet-5`, not a family name such as `sonnet`.

Without `behavesAs`, users can't change an unrecognized model's effort level. What `maxEffort` and [`defaultModelEffort`](/docs/third-party/claude-desktop/configuration#defaultmodeleffort) do for the model differs by provider:

* **Amazon Bedrock and Google Cloud's Agent Platform, before Claude Desktop 20.24353.0**: Claude Desktop might not send an effort level for the model, and then neither setting has any effect. To make both settings apply, set `behavesAs`.
* **Other providers, and every provider in Claude Desktop 20.24353.0 or later**: the model's conversations and sessions never run above the `maxEffort` on its entry. When the model is the default model, its new conversations and sessions start at `defaultModelEffort`, up to that cap. With only `maxEffort` set, they start at that cap. In Claude Desktop 20.24353.0 or later, they start at high instead if the cap is above high.
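
As a sketch, assume Claude Desktop 20.24353.0 or later and a made-up gateway alias, `hypothetical-smart-route`, that has no `behavesAs`:

```json theme={null}
{
  "inferenceModels": [
    { "name": "hypothetical-smart-route", "maxEffort": "max" }
  ]
}
```

New conversations and sessions should start at high, because the cap is above high, and users can't change that level. The alias is the default model, so adding `"defaultModelEffort": "medium"` would start them at medium instead.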

## Start every conversation on the default model

Set [`alwaysStartWithDefaultModel`](/docs/third-party/claude-desktop/configuration#alwaysstartwithdefaultmodel) to `true` to start every new chat, task, and Code session on the [default model](#model-list-and-default-model) at its [starting effort level](#effort-levels), not on the user's last choice. When the user picks another model, or another effort level for the default model, the choice applies only to that conversation or session. In Claude Desktop 19.56994.0 or later, Claude Desktop remembers the effort level that the user picks for any other model, and uses it when the user next picks that model.

If you leave `alwaysStartWithDefaultModel` unset, the default model and its starting effort level apply until a user picks a different model or effort level. Claude Desktop remembers that choice and starts the user's new conversations and sessions from it. In Claude Desktop 20.12914.0 or later, a model that the user picks on a project's page applies only to the chats and tasks that the user starts there.

In Claude Desktop 19.28495.1 or later, a new [project chat](/docs/third-party/claude-desktop/data-storage#project-chats) starts on the model that the user saved for new projects in **Settings** if that model is on your list, and on the default model if the user saved none. If the saved model has left your list, the project chat starts on the default model or, in Claude Desktop 20.10192.0 or later, on [the model that replaces it](#when-a-model-leaves-your-list) if there is one.

When you turn the setting on, Claude Desktop keeps the choices users saved earlier. If you later turn it off, those choices apply again.

`alwaysStartWithDefaultModel` also applies when [model discovery](/docs/third-party/claude-desktop/configuration#modeldiscoveryenabled) fills the picker instead of an `inferenceModels` list.
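
As a minimal sketch for a discovered model list, assuming Claude Desktop 20.24353.0 or later (which `defaultModel` requires) and a provider whose discovery finds Claude Sonnet 5:

```json theme={null}
{
  "defaultModel": "claude-sonnet-5",
  "defaultModelEffort": "medium",
  "alwaysStartWithDefaultModel": true
}
```

The picker still offers every discovered model, and each new chat, task, and Code session should start on Claude Sonnet 5 at medium effort.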

### When you change the default model

In Claude Desktop 20.12914.0 or later, when you put another model first in `inferenceModels`, that model replaces users' earlier choices once, at the latest when they next start Claude Desktop. Users can then pick another model again. If the change reaches a device before the user has started that version of Claude Desktop, it replaces nothing.

The change doesn't replace these choices:

* **Models of another family**: if the new default model is in the same family as the earlier one, such as a newer Sonnet model, users who picked an Opus or Haiku model keep it.
* **Models in another region or on another gateway route**: a user who picked an `eu.anthropic.` model keeps it when a `global.anthropic.` model becomes the default.
* **Models with names of your own**: a user who picked a gateway alias such as `claude-smart`, or an application inference profile, keeps it.
* **Projects, and folders in Code**: new work there starts on the model that the user last picked on the project's page or in the folder. The model that a user saved for new projects in **Settings** also stays.
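
As a sketch, assume that `claude-sonnet-4-6` (an assumed ID for Claude Sonnet 4.6) was the first entry, and that you now put `claude-sonnet-5` ahead of it:

```json theme={null}
{
  "inferenceModels": [
    "claude-sonnet-5",
    "claude-sonnet-4-6",
    "claude-opus-5",
    "claude-smart"
  ]
}
```

Users who picked `claude-sonnet-4-6` should move to `claude-sonnet-5` once. Users who picked `claude-opus-5` keep it because it's in another family, and users who picked the `claude-smart` alias keep it because the name is your own.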

A scheduled task saved with **Default model** can use the new default model from its next run, which can cost more. In the Claude tab, such a task follows the user's own choice of model unless `alwaysStartWithDefaultModel` is `true`, so the task keeps its model if the change doesn't replace that choice. To keep a task on one model, have the user pick that model in the task.

## Offer fast mode in Code

[Fast mode](https://code.claude.com/docs/en/fast-mode) makes some Claude models answer significantly faster at the same quality, and costs more per token. In Claude Desktop 20.10192.0 or later, users can turn on fast mode in Code sessions for the models that you mark. Set `supportsFastMode` to `true` on each of those models in `inferenceModels`:

```json theme={null}
{
  "inferenceModels": [
    { "name": "claude-opus-5", "supportsFastMode": true },
    "claude-sonnet-5"
  ]
}
```

Before you mark a model, check these points:

* **Your provider offers fast mode for the model**: the setting works on the Claude API, on Google Cloud's Agent Platform, and through an LLM gateway. Where the Claude Console organization doesn't allow fast mode, or Google Cloud refuses a fast request, the session continues at standard speed. Where the Claude API or your gateway refuses fast mode for the model, the user's message can fail until the user turns fast mode off.
* **Google Cloud's Agent Platform**: the setting works for Claude Fable 5.2, with `inferenceVertexRegion` set to `global`, `us`, or `eu`.
* **Claude API with an API key**: the Claude Console organization that owns the key must also allow fast mode.
* **Several entries for one Claude model**: mark all of them. Otherwise, users can't turn on fast mode for any of them.
* **A model ID that ends in a hyphen and a date (`-YYYYMMDD`)**: users can't turn on fast mode for that entry.
* **Where fast mode stays off**: users can't turn on fast mode in sessions that start through a [corporate launcher](/docs/third-party/claude-desktop/code-launcher), or on devices that a [Claude apps gateway](https://code.claude.com/docs/en/claude-apps-gateway) configures, because that gateway supplies the model list and can't mark models in it.
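
The following sketch covers the case of several entries for one Claude model. It uses a gateway that offers fast mode for Claude Opus 5, and a made-up alias, `hypothetical-opus-route`, whose `behavesAs` names that model:

```json theme={null}
{
  "inferenceModels": [
    { "name": "claude-opus-5", "supportsFastMode": true },
    {
      "name": "hypothetical-opus-route",
      "behavesAs": "claude-opus-5",
      "supportsFastMode": true
    }
  ]
}
```

Both entries carry the mark, so neither one blocks fast mode for the other.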

## Models that Claude Desktop switches to

In Claude Desktop 20.10192.0 or later, work can continue on another model in your list when a model is overloaded, fails, or has left your list. Claude Desktop doesn't ask the user before it switches.

### When a model is overloaded

If your provider reports that the model is overloaded, returns a server error, or says that the model doesn't exist or isn't allowed, a run of a [scheduled task](/docs/third-party/claude-desktop/scheduled-tasks) continues on another model. The same applies to a [project chat](/docs/third-party/claude-desktop/data-storage#project-chats) and to the other chats and tasks of a project that has a project chat. In other chats, tasks, and Code sessions, the model stays the same.

Claude Desktop picks up to two other Opus models and one Sonnet model from your list. It prefers entries that you mark with `isFamilyDefault`, and then the newest models. It leaves out models whose context window is smaller than the one that the work uses.
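
As a sketch, assume that a scheduled task runs on `claude-opus-4-6` (an assumed ID) with a 200K context window, that the other models' windows are at least that large, and that you mark an entry by setting `isFamilyDefault` to `true`:

```json theme={null}
{
  "inferenceModels": [
    "claude-opus-4-6",
    { "name": "claude-opus-5", "isFamilyDefault": true },
    "claude-opus-5-5",
    "claude-sonnet-5"
  ]
}
```

If `claude-opus-4-6` is overloaded, the candidates should be `claude-opus-5`, `claude-opus-5-5`, and `claude-sonnet-5`. The mark makes Claude Desktop prefer `claude-opus-5` over the newer `claude-opus-5-5`.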

### When a model leaves your list

If the model of a chat, a task, a scheduled task, a project, or a Code session is no longer on your list, the work continues on a model of the same family, such as Opus, that is the same version or newer. Claude Desktop uses the entry that you mark with `isFamilyDefault`, or else the newest one. If no such model is on your list, or if [`alwaysStartWithDefaultModel`](#start-every-conversation-on-the-default-model) is `true`, the work continues on the default model. In Claude Desktop 20.24353.0 or later, for a [project chat's thread](/docs/third-party/claude-desktop/data-storage#project-chats), Claude Desktop first tries the model that is saved in the project's settings, even if `alwaysStartWithDefaultModel` is `true`. A scheduled task returns to its own model if you list that model again.
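
As a sketch, assume that you removed `claude-opus-4-6` from your list, which left these entries, and that you mark an entry by setting `isFamilyDefault` to `true`:

```json theme={null}
{
  "inferenceModels": [
    "claude-sonnet-5",
    { "name": "claude-opus-5", "isFamilyDefault": true },
    "claude-opus-5-5"
  ]
}
```

A chat that ran on `claude-opus-4-6` should continue on `claude-opus-5`, the marked entry. Without the mark, it would continue on `claude-opus-5-5`, the newest Opus model on your list. With `alwaysStartWithDefaultModel` set to `true`, it would continue on `claude-sonnet-5`, the default model.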

### Regions and gateway routes when the model changes

Claude Desktop reads the region or route from the parts of the model ID around the model's name, such as `eu.anthropic.` in `eu.anthropic.claude-opus-5`.

* **When a model is overloaded**: Claude Desktop switches only to IDs with the same parts, so work on `eu.anthropic.claude-opus-5` continues only on other `eu.anthropic.` models. Work on a `global.anthropic.` model can continue on any ID in your list.
* **When a model leaves your list**: Claude Desktop prefers IDs with the same parts. It can also switch to an ID with the same parts as the first entry in your list, and from a `global.anthropic.` model to any ID in your list. If no model replaces the one that left, the work continues on the default model, wherever that runs.

To keep work in one region, list only model IDs for that region.
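
As a minimal sketch, assuming an Amazon Bedrock deployment that serves both of these IDs, the following list contains only `eu.anthropic.` models:

```json theme={null}
{
  "inferenceModels": [
    "eu.anthropic.claude-sonnet-5",
    "eu.anthropic.claude-opus-5"
  ]
}
```

Every model that Claude Desktop can switch to, including the default model, then has the `eu.anthropic.` prefix.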

## Example configuration

The following configuration offers Claude Sonnet 5 and Claude Opus 5. It makes Claude Sonnet 5 the default model at medium effort, caps both models at high effort, and starts every new conversation and session from those defaults:

```json theme={null}
{
  "inferenceModels": [
    { "name": "claude-sonnet-5", "maxEffort": "high" },
    { "name": "claude-opus-5", "maxEffort": "high" }
  ],
  "defaultModelEffort": "medium",
  "alwaysStartWithDefaultModel": true
}
```

With this configuration, a user who starts a new task sees Claude Sonnet 5 selected at medium effort. The **Effort** control offers low, medium, and high for both models.

The example is plain JSON, which is the form a [bootstrap server](/docs/third-party/claude-desktop/bootstrap) response and the Linux managed file use. For a macOS profile or the Windows registry, encode the same values as the [Value types](/docs/third-party/claude-desktop/configuration-format#value-types) section describes.