# Migrate Claude Desktop from a cloud provider to Claude Enterprise
Source: https://claude.com/docs/third-party/claude-desktop/move-to-claude-enterprise

Migrate Claude Desktop from a cloud provider such as Amazon Bedrock to Claude Enterprise, and keep each user's local chats, sessions, projects, tasks, and skills.

Move Claude Desktop from your cloud provider to Claude Enterprise. These steps refer to the app on your cloud provider as Claude (third-party). After the move, Claude Desktop's own messages call it `your other Claude setup`. After a configuration change, each user's work migrates when they sign in to Claude Enterprise on the same computer. You choose one of two options: move everyone to Claude Enterprise, or let each user switch between your cloud provider and Claude Enterprise at sign-in.

To migrate:

1. Check [what is migrated](#what-is-migrated) and [which security controls stop applying](#what-changes-for-your-security-controls).
2. [Prepare your computers and your organization's settings](#before-you-begin).
3. [Change the configuration](#migrate-your-fleet), on a few computers first.
4. Send users the [steps for each user](#steps-for-each-user).
5. [Check that each computer has finished migrating](#check-whether-a-computer-has-finished-migrating).

![Flow diagram: IT updates Claude Desktop, turns on two skills settings, and changes the configuration. Cloud provider controls don't apply in Claude Enterprise. Each user signs in to Claude Enterprise. Claude Desktop migrates earlier work (chats, sessions, projects, scheduled tasks), then adds skills, plugins, extensions, and local MCP servers. The user approves tools in scheduled tasks, adds their instructions and memory, and checks their skills.](https://mintcdn.com/claude-ai/C_MTUdJ2MQezIRgj/images/third-party/diagrams/move-to-claude-enterprise-flow.svg?fit=max\&auto=format\&n=C_MTUdJ2MQezIRgj\&q=85\&s=ee00e2da0e9d53a7cb6dc31015128713)

## What is migrated

The migration never changes or deletes the Claude (third-party) data. Nothing migrates until you turn the migration on, as described under [Migrate your fleet](#migrate-your-fleet).

**Migrated automatically:**

* Chats, which appear as tasks
* Tasks and projects, with their folders, except a few system or network folders and [folders that `allowedWorkspaceFolders` leaves out](#check-the-allowedworkspacefolders-list)
* Code sessions in folders that Claude Code on this computer trusts
* Scheduled tasks, on or off as before, except Code tasks in untrusted folders. Some scheduled tasks in the Claude tab can then [move to the cloud](#scheduled-tasks-that-move-to-the-cloud).
* Local MCP servers and desktop extensions, as before, except the desktop extensions that the **Not migrated** list names
* App preferences

**Migrated after one step:**

* Skills, and plugins users uploaded, after you turn on the [skills settings](#before-you-begin)
* Plugin marketplaces users added over HTTPS from github.com, gitlab.com, bitbucket.org, or a GitHub Enterprise host your organization connected to Claude, after you turn on the [skills settings](#before-you-begin). Claude must be able to access the repository. Users then install the plugins they want in [**Plugins**](https://claude.ai/customize/plugins) or **Customize > Plugins**, whichever the sidebar shows.
* Personal instructions the account doesn't have yet, after the user clicks **Add instructions** in **Settings > Privacy > Import**
* [Memory](/docs/third-party/claude-desktop/data-storage#memory), after the [memory settings](#before-you-begin) are on and the user clicks **Add to memory** in **Settings > Privacy > Import**. Claude saves what's useful to the user's memory, in its own words.
* Code sessions in untrusted folders on this computer, after the user trusts the folder and adds the sessions in **Settings > Privacy > Import**

**Migrated where Anthropic has turned on memory migration for your organization:**

* [Memory](/docs/third-party/claude-desktop/data-storage#memory) and [project memory](/docs/third-party/claude-desktop/data-storage#project-memory), copied word for word onto the same computer, as described under [How memory migrates](#how-memory-migrates)

**Not migrated:**

* Remote connectors, other plugin marketplaces, and plugins users didn't upload. Set them up again.
* Desktop extensions that users installed from the extension directory, and desktop extensions that have `"type": "uv"` under `server` in their `manifest.json`. An extension of this type downloads its Python packages with the uv tool when it is installed. Users can add both kinds again in **Settings > Desktop app > Extensions**, if your organization's extension policy allows them. To add an extension that came from a `.mcpb` file, the user needs that file.
* All desktop extensions, when desktop extensions are off for your organization, or when your Claude Enterprise configuration sets `isDesktopExtensionEnabled` to `false`, `isDesktopExtensionSignatureRequired` to `true`, or `developerModeEnabled` to `false`.
* Desktop extension settings that are marked sensitive, such as API keys. If the user had typed a value into such a setting, Claude installs the extension but leaves it off and notifies the user. The user types the value again in **Settings > Desktop app > Extensions** and then turns the extension on.
* The on/off switches of a desktop extension's tools. Users set them again after the migration.
* Skills that have plugin components or an unreadable header, or that exceed about 10 MB or 200 files
* Scheduled Code tasks in folders Claude Code doesn't trust
* Code sessions on SSH hosts, unless Claude Code on this computer trusts the session's matching folder in the user's home folder. For example, for a session in `/home/alice/work/repo` on the host, the matching folder is `~/work/repo` on this computer. Sessions that don't migrate stay in the Claude (third-party) data and on the host. A migrated session is a session on this computer, not on the host. The following sessions never migrate, even when the matching folder is trusted:
  * On a Mac, sessions in host folders under `/home`
  * Sessions in which the user continued an earlier conversation on the host with `/resume`, and sessions forked from those sessions
* A few system or network folders. The user can attach most of them again.
* Session and project folders that [`allowedWorkspaceFolders` leaves out](#check-the-allowedworkspacefolders-list)
* Live artifacts (interactive pages). The **Artifacts** page in Claude Enterprise doesn't list them. Their files stay on the computer, by default in [`~/Claude/`](/docs/third-party/claude-desktop/data-storage#data-shared-with-standard-claude-desktop).
* [Designs and slide decks](/docs/third-party/claude-desktop/design-and-slides), and design systems that users added on their computers. They stay on the computer, in the [application-data directory](/docs/third-party/claude-desktop/data-storage#where-data-lives) of Claude (third-party). If you move everyone to Claude Enterprise, first have users [export the designs and decks they need](#before-you-begin).
* [Project memory](/docs/third-party/claude-desktop/data-storage#project-memory), unless Anthropic has turned on the [migration of memory](#how-memory-migrates) for your organization. Where that migration is off, a migrated project starts without the memory that Claude kept for it in Claude (third-party), and **Notes from Cowork** in **Settings > Privacy > Import** doesn't include it.
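
The desktop extension rules in the **Not migrated** list can be sketched as one check, which may help when you take inventory of a fleet. This is a minimal sketch, not Claude's own logic. The function, its parameters, and its return strings are hypothetical, and it assumes the configuration and `manifest.json` are already parsed from JSON with real booleans.

```python
def extension_outcome(policy, manifest, from_directory=False,
                      org_extensions_on=True, has_sensitive_value=False):
    """Hypothetical helper: predict what the migration does with one extension."""
    # Any one of these settings blocks every desktop extension.
    # Assumption: the policy holds JSON booleans, not strings such as "false".
    if (not org_extensions_on
            or policy.get("isDesktopExtensionEnabled") is False
            or policy.get("isDesktopExtensionSignatureRequired") is True
            or policy.get("developerModeEnabled") is False):
        return "blocked by configuration"

    # Directory installs and uv-based extensions have to be added again.
    if from_directory or manifest.get("server", {}).get("type") == "uv":
        return "add again"

    # A typed sensitive value isn't copied, so the extension arrives off.
    if has_sensitive_value:
        return "installed but off"

    return "migrated"


print(extension_outcome({}, {"server": {"type": "uv"}}))  # add again
```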

Migrated sessions stay on the computer and don't sync to claude.ai. Continuing one sends its content to Anthropic. Uploaded skills, added instructions, added memory, plugin marketplaces, and the tool on/off switches of local MCP servers other than desktop extensions go to the user's account. Claude also sends standard usage data.
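
The rule for Code sessions on SSH hosts, in the **Not migrated** list, depends on a matching local folder. This sketch reproduces the `/home/alice/work/repo` example. The helper names are hypothetical, and the caller says whether Claude Code on this computer trusts the matching folder. It needs Python 3.9 or later.

```python
from pathlib import PurePosixPath


def ssh_session_migrates(session_folder, matching_folder_trusted,
                         is_mac=False, resumed_or_forked=False):
    """Hypothetical helper: apply the two exceptions, then the trust rule."""
    if resumed_or_forked:
        return False
    if is_mac and PurePosixPath(session_folder).is_relative_to("/home"):
        return False
    return matching_folder_trusted


# The matching folder on this computer is ~/work/repo.
print(ssh_session_migrates("/home/alice/work/repo", True))  # True
print(ssh_session_migrates("/home/alice/work/repo", True, is_mac=True))  # False
```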

If [**Chat and Cowork unified**](https://support.claude.com/en/articles/17444462-set-up-and-manage-the-new-unified-claude-experience-for-your-enterprise-organization) is on for a user, Claude Desktop also moves their local projects to their Claude account, migrated ones included. A project's details, such as its name, description, and instructions, go to the user's Claude account, and its folders, files, and sessions stay on the computer. See [Local projects moved to your Claude account](https://support.claude.com/en/articles/14116274-organize-your-tasks-with-projects-in-claude-cowork#h_6a11f1ee1d). Claude Desktop can also move the user's scheduled tasks in the Claude tab, as described under [Scheduled tasks that move to the cloud](#scheduled-tasks-that-move-to-the-cloud).

### Scheduled tasks that move to the cloud

If a user can run tasks in the cloud, for example because [**Chat and Cowork unified**](https://support.claude.com/en/articles/17444462-set-up-and-manage-the-new-unified-claude-experience-for-your-enterprise-organization) is on for them, Claude Desktop can move their scheduled tasks to the cloud, where they run in your Claude Enterprise organization. This applies to scheduled tasks in the Claude tab that are turned on, migrated tasks included. The move happens in the background. The user isn't asked first, and sees the change in the app afterward. If your organization has the [HIPAA configuration](/docs/cowork/hipaa-setup) applied, Claude Desktop doesn't move any tasks.

* **What leaves the computer**: the task's settings, such as its name, prompt, model, and schedule, and the paths of any folders and files the task uses, but not the files themselves. A paused copy of the task stays on the computer.
* **What a moved task's runs do**: each run reaches the task's folders through Claude Desktop on the user's computer, which must be open. A run can read and change files in those folders, and run commands on them in the sandbox on that computer. The contents of files that a run reads go to Anthropic.
* **Approvals during a run**: a run reads, changes, and runs commands on files in the task's folders without waiting for anyone's approval, whatever the task's permission mode. It deletes files there only after a person approves. A migrated task that uses folders or files on the computer arrives set to **Manually approve** and, where your organization allows the [**Automatically approve**](https://code.claude.com/docs/en/permission-modes#eliminate-prompts-with-auto-mode) mode, switches to **Automatically approve** when it moves.
* **How to keep tasks on users' computers**: before users first sign in to Claude Enterprise, in [**Organization settings > Capabilities**](https://claude.ai/admin-settings/capabilities#claude-code-routines), turn off the **Scheduled tasks** toggle. Members then can't use tasks that run in the cloud on a schedule or from a webhook, whether from Claude or Claude Code. If you turn the toggle off later, tasks that already moved stop running, and their copies on the computers stay paused.
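
The conditions in this section can be summarized in two small functions: one for whether a task is eligible to move, and one for the permission mode of a migrated task that uses local folders. This is a sketch of the rules as written here, and all names in it are hypothetical. Eligibility doesn't guarantee that a task moves.

```python
def can_move_to_cloud(task_on, in_claude_tab, user_can_run_in_cloud,
                      scheduled_tasks_toggle_on, hipaa_configuration):
    """Hypothetical helper: is this scheduled task eligible to move?"""
    # The HIPAA configuration, or the toggle being off, keeps tasks local.
    if hipaa_configuration or not scheduled_tasks_toggle_on:
        return False
    return task_on and in_claude_tab and user_can_run_in_cloud


def folder_task_mode(moved, auto_approve_allowed):
    """Hypothetical helper: mode of a migrated task that uses local folders."""
    if moved and auto_approve_allowed:
        return "Automatically approve"
    return "Manually approve"  # The mode that the task arrives with.


print(folder_task_mode(moved=True, auto_approve_allowed=True))  # Automatically approve
```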

### How memory migrates

Anthropic turns on this part of the migration separately for each organization, and your Anthropic account team can tell you whether it's on for your organization. It runs only on computers where `importThirdPartyHistoryIntoOrgUUID` is deployed. On your side, deploying the key is the only approval, and Claude doesn't ask users first. If Anthropic turns it on after a computer has migrated, Claude still copies the memory on that computer, as long as the key is still deployed. With this part of the migration on:

* **What Claude copies**: the memory notes that Claude kept for the user in Claude (third-party), and the project memory of migrated projects. Claude copies the notes word for word, and the user doesn't choose or review them first.
* **Where the copies go**: into Claude Enterprise on the same computer, as the user's memory on that computer and as each migrated project's memory. Tasks in Claude Enterprise can read the copied notes, so the content of the notes can reach Anthropic with those tasks. This copy is separate from **Add to memory** in **Settings > Privacy > Import**, which saves notes to the user's Claude account in Claude's own words.
* **What Claude doesn't copy**: if the **Use memory in sessions** toggle in **Settings > Your Claude** is off in Claude (third-party) when Claude Desktop runs this copy, Claude copies no memory for that user and doesn't try again, even if the user turns the setting on later. Among other things, Claude also leaves out:
  * The user's **Instructions for Claude**
  * Notes with the same name as one already in Claude Enterprise on that computer
  * Memory that Claude can't confirm belongs to your organization
  * Project memory that Claude Desktop has already started to move to the user's Claude account
* **Afterward**: with **Chat and Cowork unified** on, Claude Desktop can move migrated projects to the user's Claude account, starting soon after the user first opens Claude Enterprise.
  * **If the user's memory setting in Claude Enterprise is on when a project moves**: Claude Desktop 6.6395.0 or later first waits, for up to 30 days, until this copy has run. The project's memory, including the copied notes, then goes to the account with the project.
  * **If the user's memory setting is off**: the project moves without its memory, and the memory stays in Claude Enterprise on the computer. Anthropic can also turn on a later upload of that memory for your organization. With the later upload on, Claude Desktop 7.37095.0 or later adds the memory to the project in the user's Claude account once memory is on for the user. Claude Desktop doesn't add the memory if the user has shared or archived the project since it moved.
  * **In a HIPAA-ready organization**: a migrated project's memory doesn't go to the user's Claude account, whether the memory setting is on or off.
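
The **Afterward** cases can be read as a short decision function for where a moved project's memory ends up. This is a minimal sketch with hypothetical names. It assumes the computer runs a release new enough for each step: 6.6395.0 for the wait and 7.37095.0 for the later upload.

```python
def project_memory_destination(hipaa_ready, memory_on_at_move,
                               later_upload_on=False, memory_on_later=False,
                               shared_or_archived=False):
    """Hypothetical helper: where a moved project's memory ends up."""
    if hipaa_ready:
        return "computer"  # Never goes to the account, whatever the setting.
    if memory_on_at_move:
        return "account"  # Goes to the account with the project.
    # Assumption: Claude Desktop is 7.37095.0 or later for the later upload.
    if later_upload_on and memory_on_later and not shared_or_archived:
        return "account (later upload)"
    return "computer"


print(project_memory_destination(hipaa_ready=False, memory_on_at_move=False))  # computer
```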

## Before you begin

1. **Keep idle chats and sessions.** If you set `chatSessionRetentionDays`, `taskSessionRetentionDays`, or `codeSessionRetentionDays`, Claude Desktop deletes chats and sessions that nobody has used for that many days. Deleted chats and sessions can't migrate. To keep idle chats and sessions so that they can migrate, set all three keys to `3650` before you update Claude Desktop.
   * If your configuration has `coworkSessionRetentionDays`, the earlier name of `taskSessionRetentionDays`, set the value under that name. If it has both names, set both values.
   * If your settings come from a bootstrap server or a Claude apps gateway, set the keys there.
   * On a Claude apps gateway, use the name `coworkSessionRetentionDays`, and set the keys in the catch-all policy and in every other policy that sets any of them, as described under [Keep sessions for some users](/docs/third-party/claude-desktop/data-storage#keep-sessions-for-some-users).
2. **Update Claude Desktop.** Update every computer to Claude Desktop 4.16336.0 or later before the configuration change. Each user's work migrates on the version installed when they first open Claude Enterprise after the change.
   * A computer that migrated on an earlier release writes the [status file](#check-whether-a-computer-has-finished-migrating) after it updates, if `importThirdPartyHistoryIntoOrgUUID` is still deployed.
   * A computer that migrated before 3.1623.0 also adds plugin marketplaces after it updates, but doesn't add folders to the sessions and projects that it already migrated.
   * If a user moved to a new computer with a [Claude Desktop export](/docs/third-party/claude-desktop/move-to-new-device#move-data-with-an-export), update the new computer to 5.11492.0 or later before the configuration change. Earlier releases don't migrate the export's scheduled tasks, its projects that have no sessions, or the project instructions that the user accepted.
   * Where Anthropic has turned on the [migration of memory](#how-memory-migrates) for your organization, update every computer to 6.6395.0 or later. Earlier releases can move a migrated project to the user's Claude account before Claude copies its memory, and then the project's memory isn't copied.
3. **Turn on the skills settings.** In [**Organization settings > Plugins & skills > Policy**](https://claude.ai/admin-settings/skills?tab=policy), turn on **User-created skills** and **Skill and plugin security scanning**. For custom roles, also give them the skills permissions in [**Organization settings > Roles**](https://claude.ai/admin-settings/roles). Skills need both settings. Plugins and plugin marketplaces need only **User-created skills**.
4. **Turn on memory.** For tasks to use each user's memory, turn on **Memory** and [**Chat and Cowork unified**](https://support.claude.com/en/articles/17444462-set-up-and-manage-the-new-unified-claude-experience-for-your-enterprise-organization) in [**Organization settings > Capabilities**](https://claude.ai/admin-settings/capabilities). Users turn on memory for themselves.
   * When **Chat and Cowork unified** is on, Claude Desktop also moves each user's local projects to their Claude account and can move their [scheduled tasks in the Claude tab to the cloud](#scheduled-tasks-that-move-to-the-cloud), as described under [What is migrated](#what-is-migrated).
   * Where Anthropic has turned on the [migration of memory](#how-memory-migrates) for your organization, make sure that each user's memory is on before they first open Claude Enterprise. Claude Desktop can start to move their migrated projects to their Claude account within minutes after that. A project that moves while the user's memory is off goes without its memory, as described under [How memory migrates](#how-memory-migrates). Unless memory is already on for your users, have them turn it on at claude.ai in a browser first, as the [steps for each user](#steps-for-each-user) describe.
5. **Replace the controls** listed in [What changes for your security controls](#what-changes-for-your-security-controls).
6. **Check the folder list.** If you set `allowedWorkspaceFolders`, follow [Check the `allowedWorkspaceFolders` list](#check-the-allowedworkspacefolders-list).
7. **Export designs and slide decks.** If you move everyone to Claude Enterprise, have users [export the designs and decks they need](/docs/third-party/claude-desktop/design-and-slides#use-design-and-slides) to files before the configuration change.
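
Step 1 involves two names for the task retention key. This sketch shows one way to set the right keys on a single policy. The function and its `gateway` parameter are hypothetical, and it assumes the policy is a parsed JSON object that accepts the value as a number.

```python
KEEP_DAYS = 3650
OLD_NAME = "coworkSessionRetentionDays"
NEW_NAME = "taskSessionRetentionDays"


def keep_idle_sessions(policy, gateway=False):
    """Hypothetical helper: return a copy of the policy with retention raised."""
    updated = dict(policy)
    # Assumption: the policy format stores these values as numbers.
    updated["chatSessionRetentionDays"] = KEEP_DAYS
    updated["codeSessionRetentionDays"] = KEEP_DAYS

    # Gateways, and policies that already have the earlier name, use that name.
    use_old_name = gateway or OLD_NAME in policy
    if use_old_name:
        updated[OLD_NAME] = KEEP_DAYS
    # Set the current name if the policy has it, or if the earlier name isn't used.
    if NEW_NAME in policy or not use_old_name:
        updated[NEW_NAME] = KEEP_DAYS
    return updated
```

On a Claude apps gateway, you would call it for the catch-all policy and for every other policy that sets any of the keys.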

Special cases:

* If you turned memory off with `mcp__memory` in [`disabledBuiltinTools`](/docs/third-party/claude-desktop/configuration#disabledbuiltintools), keep that entry in the policy or profile so that Claude doesn't copy the memory notes. If your bootstrap server sends the entry, copy the entry into the policy or profile. To migrate memory instead, remove the entry and have users restart Claude (third-party) before the configuration change. Claude also skips the [migration of memory](#how-memory-migrates) on a computer whose Claude Code managed settings set `autoMemoryEnabled` to `false`. Skipping memory with either setting requires Claude Desktop 20.24353.0 or later.
* If you use a [Claude apps gateway](https://code.claude.com/docs/en/claude-apps-gateway), keep it running until every user has migrated and Claude Code no longer uses it on any computer. To stop Claude Code from using the gateway, follow the step for Claude Code's managed settings under [Migrate your fleet](#migrate-your-fleet).
* If the policy or profile that carries your Claude settings sets [`requireCoworkFullVmSandbox`](/docs/third-party/claude-desktop/configuration#requirecoworkfullvmsandbox) to `true`, Claude Enterprise applies the key, although Claude (third-party) ignores it. Tasks then run only in the VM sandbox, and the migration waits until you remove the key. Remove the key as part of the configuration change, and keep it removed afterward. If you set it again, users can't continue their migrated tasks. If your organization needs tasks to run only in the VM sandbox in Claude Enterprise, ask your Anthropic account team before you migrate.
* If your organization must meet HIPAA requirements, make it HIPAA-ready before users first sign in. A HIPAA-ready organization migrates no skills, local MCP servers, extensions, plugins, or plugin marketplaces. In **Settings > Privacy > Import**, its users see no instructions or **Notes from Cowork** to add. Where Anthropic has turned on the [migration of memory](#how-memory-migrates) for a HIPAA-ready organization, Claude still copies memory and project memory into Claude Enterprise on the same computer, and tasks there can send the copied notes to Anthropic. A project's memory doesn't go to the user's Claude account later.
* If your organization has the [HIPAA configuration](/docs/cowork/hipaa-setup#when-claude-desktop-deletes-cowork-tasks) applied, Claude Desktop deletes migrated chats, tasks, and Code sessions that are inactive for more than `cleanupPeriodDays` days (30 by default), starred ones included. For chats and tasks, the inactive days count from the migration. For a Code session, they count from its last activity in Claude (third-party), so Claude Desktop deletes Code sessions that were already inactive that long at its first check after the migration. Users see no message. The deletion removes only the copies in Claude Enterprise and doesn't touch the Claude (third-party) data on the computer.
* If **Skill and plugin security scanning** is locked off for your organization for a reason other than HIPAA, such as zero data retention or customer-managed encryption keys, skills don't migrate, but plugins and plugin marketplaces do. **Settings > Privacy > Import** doesn't offer the skills. Tell users to upload them in **Customize > Skills** instead.
* With the MSIX install on Windows versions before Windows 11 (build 22000), for example on Windows 10, update Claude in place. Uninstalling or resetting it can delete the [Claude (third-party) data](/docs/third-party/claude-desktop/data-storage#other-data-locations-on-windows).
* On Linux, where Claude Desktop is in [beta](https://code.claude.com/docs/en/desktop-linux), the same steps apply, with the keys as JSON in the root-owned file [`/etc/claude-desktop/managed-settings.json`](/docs/third-party/claude-desktop/configuration-format#the-linux-configuration-file). If that file doesn't meet the ownership and permission rules described there, Claude ignores every key in it. Use an unlocked desktop keyring on each computer, such as GNOME Keyring or KDE Wallet, so that Claude can protect what it saves.
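
Step 2 and the special cases name several minimum releases, and the highest one that applies to a computer is the one to install. This sketch picks it. The function names and flags are hypothetical, and it assumes version strings are dot-separated numbers.

```python
def parse_version(text):
    """Hypothetical helper: turn "6.6395.0" into (6, 6395, 0)."""
    return tuple(int(part) for part in text.split("."))


def minimum_version(restored_from_export=False, memory_migration_on=False,
                    skips_memory=False):
    """Hypothetical helper: the highest minimum release that applies."""
    required = ["4.16336.0"]  # Every computer
    if restored_from_export:
        required.append("5.11492.0")
    if memory_migration_on:
        required.append("6.6395.0")
    if skips_memory:  # With mcp__memory or autoMemoryEnabled
        required.append("20.24353.0")
    return max(required, key=parse_version)


print(minimum_version(memory_migration_on=True, skips_memory=True))  # 20.24353.0
```

The comparison uses numbers because, as plain text, `20.24353.0` sorts before `4.16336.0`.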

### Check the `allowedWorkspaceFolders` list

Unlike most cloud provider keys, [`allowedWorkspaceFolders`](/docs/third-party/claude-desktop/configuration#allowedworkspacefolders) also applies in Claude Enterprise, and it limits which folders the migration brings. This applies to a list in the policy or profile itself. A list that only your bootstrap server sends doesn't reach Claude Enterprise until you copy it into the policy or profile.

Tasks in Claude Enterprise open without folders that are outside the list. The migration handles those folders this way:

* **Sessions** arrive without them
* **Projects** arrive with a new, empty folder instead, in the `Projects` folder of the [Claude files folder](/docs/third-party/claude-desktop/data-storage#data-shared-with-standard-claude-desktop)
* **Projects that are already directly inside that `Projects` folder** keep their folder, and projects that had no folder get one there
* **Scheduled tasks and Code sessions** keep their folders, but can't work in a folder that is outside the list

The files stay where they were. Changing or removing the list later doesn't bring back the folders that the migration left out, so users have to attach them again.
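
To preview the effect of a list before you deploy it, the folder rules can be sketched per folder. The function, the `kind` values, and the sample paths are hypothetical. The caller says whether the list covers the folder.

```python
from pathlib import PurePosixPath


def folder_outcome(kind, folder, covered_by_list, projects_dir):
    """Hypothetical helper: what the migration does with one attached folder."""
    path = PurePosixPath(folder)
    if covered_by_list:
        return "kept"
    if kind == "session":
        return "left out"
    if kind == "project":
        # A folder directly inside the Projects folder is kept.
        if path.parent == PurePosixPath(projects_dir):
            return "kept"
        return "replaced with an empty folder"
    # Scheduled tasks and Code sessions keep the folder but can't work in it.
    return "kept, but unusable"


print(folder_outcome("session", "/Users/alice/notes", False,
                     "/Users/alice/Claude/Projects"))  # left out
```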

When the migration leaves folders out, `gaps` in the [status file](#check-whether-a-computer-has-finished-migrating) lists `sessions`, `projects`, or both. Claude also writes a warning with the words `left one or more folders unconnected` to `main.log`. The warning counts the folders but doesn't name them. A migration that ran on a release before Claude Desktop 7.37095.0 didn't write these `gaps` entries or this warning, so an empty `gaps` from that migration doesn't show that every folder arrived.
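
These signals can be combined into one check per entry in the status file. In this sketch, `gaps` is the value from one entry under `imports`, and it can be `null`. The function and its return strings are hypothetical, and the caller reads the status file and `main.log`.

```python
WARNING = "left one or more folders unconnected"
FIRST_REPORTING_RELEASE = (7, 37095, 0)


def folder_check(gaps, log_text, migrated_on_release):
    """Hypothetical helper: did the migration report folders left out?"""
    # gaps comes from one entry under imports; null means gaps weren't recorded.
    if set(gaps or []) & {"sessions", "projects"} or WARNING in log_text:
        return "check folders"
    # Earlier releases wrote neither signal, so their silence proves nothing.
    if gaps is None or migrated_on_release < FIRST_REPORTING_RELEASE:
        return "unknown"
    return "none reported"


print(folder_check([], "", (6, 6395, 0)))  # unknown
```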

Before the configuration change, make the list cover the folders that hold users' work, but don't list a home folder:

* **Claude files folder**: by default `~/Claude`, or `~/Documents/Claude` on older installs. In Claude (third-party), **Settings > Desktop app** shows it under **Storage folder**. If the list doesn't cover it, sessions open without the project folders inside it.
* **Environment variables**: if the only entry uses a variable, such as `%OneDriveCommercial%`, that isn't set when Claude starts, Claude allows no folder, and the migration treats every folder as outside the list.
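
A short review of a Windows list can catch these cases before the change. The helpers and sample paths in this sketch are hypothetical. An entry is a path string or an object with a `path`, and it covers its subfolders. Only `~` and a fixed set of variables expand, and an entry with any other variable, or an unset one, adds no folder. The sketch needs Python 3.9 or later.

```python
import re
from pathlib import PureWindowsPath

VARIABLE = re.compile(r"%([^%]+)%")
SUPPORTED = {"ONEDRIVE", "ONEDRIVECOMMERCIAL", "ONEDRIVECONSUMER", "APPDATA",
             "LOCALAPPDATA", "USERNAME", "XDG_DOCUMENTS_DIR"}


def expand(entry, env, home):
    """Hypothetical helper: expand ~ and %NAME% variables, or return None if one is unset or unsupported."""
    path = entry["path"] if isinstance(entry, dict) else entry
    values = {name.upper(): value for name, value in env.items() if name.upper() in SUPPORTED}
    if any(name.upper() not in values for name in VARIABLE.findall(path)):
        return None
    if path.startswith("~"):
        path = home + path[1:]
    return VARIABLE.sub(lambda match: values[match.group(1).upper()], path)


def review_list(entries, env, home, claude_folder):
    """Hypothetical helper: list the problems found in the folder list."""
    # Entries with an unset or unsupported variable add no folder.
    expanded = (expand(entry, env, home) for entry in entries)
    usable = [PureWindowsPath(path) for path in expanded if path]
    if not usable:
        return ["no usable entry"]

    findings = []
    if PureWindowsPath(home) in usable:
        findings.append("lists a home folder")
    if not any(PureWindowsPath(claude_folder).is_relative_to(p) for p in usable):
        findings.append("misses the Claude files folder")
    return findings


print(review_list(["%OneDriveCommercial%"], {}, r"C:\Users\alice",
                  r"C:\Users\alice\Claude"))  # ['no usable entry']
```

Pass the environment that Claude sees when it starts, which may differ from the one in an administrator's shell.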

If users' work is in folders that you won't list, or you can't tell, keep the key out of the policy or profile for now. Until you add the key, it limits no folders in Claude Enterprise and doesn't turn on the command sandbox in Code sessions. Add it to a computer after its users have [finished migrating](#check-whether-a-computer-has-finished-migrating). From then on, sessions that run on the computer open without folders that are outside the list, so first have users move that work into a listed folder and attach it.

A list that you set under [**Allow workspace folders**](https://support.claude.com/en/articles/12622667-enterprise-configuration-for-claude-desktop) in [**Organization settings > Capabilities**](https://claude.ai/admin-settings/capabilities) can limit the migration in the same way. If you keep the key out, don't choose **Allow only the folders on the list** or turn the setting off until all users have [finished migrating](#check-whether-a-computer-has-finished-migrating).

## What changes for your security controls

While a user works in Claude Enterprise, most of your cloud provider settings in the [configuration reference](/docs/third-party/claude-desktop/configuration) don't apply to them, including permission, plugin, and browser limits. Claude shows no warning, even if the keys stay deployed. Set up replacements first:

* Telemetry and network egress of tasks: your organization settings.
* Code sessions' telemetry, SSH host limits (any host is allowed until you set a list), and session retention (`cleanupPeriodDays`): Claude Code's managed settings.
* Remote [managed MCP servers](/docs/third-party/claude-desktop/configuration#managedmcpservers): add them as connectors. The Microsoft 365 connector keeps working.

Telemetry opt-outs, the egress list for Code sessions, and locally run managed MCP servers have no replacement. The retention of tasks has no replacement unless your organization has the HIPAA configuration applied. In that case, `cleanupPeriodDays` also applies to tasks, including migrated chats, as described under the special cases in [Before you begin](#before-you-begin). Migrated plugins aren't scanned. Migrated skills and plugins arrive on or off as before, with their hooks and tool permissions.
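
With the HIPAA configuration applied, the inactive days start from a different date for chats and tasks than for Code sessions. This sketch shows the difference. The function, the `kind` values, and the dates are hypothetical.

```python
from datetime import date


def due_for_deletion(kind, today, migrated_on, last_activity,
                     cleanup_period_days=30):
    """Hypothetical helper: has the item been inactive longer than the limit?"""
    if kind == "code":
        start = last_activity  # Last activity in Claude (third-party).
    else:
        # Chats and tasks count from the migration.
        start = migrated_on
    return (today - start).days > cleanup_period_days


today, migrated, last_used = date(2025, 3, 2), date(2025, 3, 1), date(2025, 1, 1)
print(due_for_deletion("code", today, migrated, last_used))  # True
print(due_for_deletion("task", today, migrated, last_used))  # False
```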

The command sandbox in Code sessions stays on only where the policy or profile itself sets [`allowedWorkspaceFolders`](/docs/third-party/claude-desktop/configuration#allowedworkspacefolders). The same list decides which folders tasks keep, as described under [Check the `allowedWorkspaceFolders` list](#check-the-allowedworkspacefolders-list).

## Migrate your fleet

Update the policy or profile that carries your Claude settings: an `HKEY_LOCAL_MACHINE` policy on Windows (not `HKEY_CURRENT_USER`), a [configuration profile](/docs/third-party/claude-desktop/mdm) on macOS, or the root-owned [`/etc/claude-desktop/managed-settings.json`](/docs/third-party/claude-desktop/configuration-format#the-linux-configuration-file) on Linux.

**1. Remove or keep the cloud provider keys**

Choose one option for the keys that connect Claude to your cloud provider, such as those that start with `inference` or `bootstrap`:

* **To move everyone to Claude Enterprise**, remove those keys. Also remove [`disableDeploymentModeChooser`](/docs/third-party/claude-desktop/configuration#disabledeploymentmodechooser), [`deploymentMode`](/docs/third-party/claude-desktop/mdm#restrict-a-device-to-one-deployment-mode), and [`deploymentOrganizationUuid`](/docs/third-party/claude-desktop/configuration#deploymentorganizationuuid). If your settings come from a [bootstrap server](/docs/third-party/claude-desktop/bootstrap), copy the keys you want to keep into the policy or profile itself.
* **To let each user switch between your cloud provider and Claude Enterprise**, keep those keys and `deploymentOrganizationUuid`. They must be in the same `HKEY_LOCAL_MACHINE` policy or configuration profile as `importThirdPartyHistoryIntoOrgUUID`, because on Windows Claude [reads one policy location](/docs/third-party/claude-desktop/mdm#4-deploy-the-configuration).

  Make sure [`disableDeploymentModeChooser`](/docs/third-party/claude-desktop/configuration#disabledeploymentmodechooser) isn't set in the policy or profile, or by your bootstrap server, and that [`deploymentMode`](/docs/third-party/claude-desktop/mdm#restrict-a-device-to-one-deployment-mode) is unset or `any`. Claude's welcome screen then offers **Or sign in with Claude.ai**.

  Your cloud provider settings still apply while a user works with your cloud provider. With your cloud provider and with Claude Enterprise, Claude uses some of the same folders on the computer, as described under [Data shared with standard Claude Desktop](/docs/third-party/claude-desktop/data-storage#data-shared-with-standard-claude-desktop).

For either option:

* Remove `requireCoworkFullVmSandbox`, unless your organization needs tasks to run only in the VM sandbox, as described under the special cases in [Before you begin](#before-you-begin).
* Before you keep `allowedWorkspaceFolders` or copy it from a bootstrap server, [check the list](#check-the-allowedworkspacefolders-list).
* Leave other keys in place. In Claude Enterprise, the desktop extensions feature is on unless [`isDesktopExtensionEnabled`](/docs/third-party/claude-desktop/configuration#isdesktopextensionenabled) is set to `false`.
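
The two options can be sketched as a transformation of the policy's keys. The function, the option names, and `inferenceExampleKey` are hypothetical. The sketch removes only the cloud provider keys that start with `inference` or `bootstrap`, so remove any other keys that connect Claude to your cloud provider yourself. It assumes that your organization doesn't need tasks to run only in the VM sandbox.

```python
def prepare_policy(policy, option):
    """Hypothetical helper: return the policy for the "move" or "switch" option."""
    if option not in ("move", "switch"):
        raise ValueError("option must be 'move' or 'switch'")

    updated = dict(policy)
    # Both options drop these keys.
    # Assumption: tasks don't need to run only in the VM sandbox.
    updated.pop("requireCoworkFullVmSandbox", None)
    updated.pop("disableDeploymentModeChooser", None)

    if option == "move":
        # Remove cloud provider keys that start with these prefixes.
        for key in list(updated):
            if key.startswith(("inference", "bootstrap")):
                del updated[key]
        updated.pop("deploymentMode", None)
        updated.pop("deploymentOrganizationUuid", None)
    elif updated.get("deploymentMode", "any") != "any":
        # The switch option needs deploymentMode unset or "any".
        del updated["deploymentMode"]
    return updated


sample = {"inferenceExampleKey": "x", "isDesktopExtensionEnabled": True}
print(prepare_policy(sample, "move"))  # {'isDesktopExtensionEnabled': True}
```

Keys that only a bootstrap server sends aren't in the policy, so copy the ones you want to keep before you run a step like this.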

**2. Set your organization ID**

For either option, copy the **Organization ID** from [**Organization settings > Organization and access**](https://claude.ai/admin-settings/organization). Set `importThirdPartyHistoryIntoOrgUUID` to this ID, without braces and, in the registry or a profile, without quotation marks. Nothing migrates into another organization or a personal account. To keep Claude on these computers from using one, you can also set `forceLoginOrgUUID` to the same ID. The app then blocks Claude accounts that aren't in that organization.
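
If you paste the ID into a deployment script, a small check can remove stray braces and quotation marks. This sketch assumes the ID is a standard UUID. The function name and the sample ID are hypothetical.

```python
import uuid


def clean_org_id(text):
    """Hypothetical helper: strip quotes and braces, then validate the ID."""
    cleaned = text.strip().strip('"').strip("{}")
    # Assumption: the ID is a UUID. Raises ValueError if it can't be parsed.
    uuid.UUID(cleaned)
    return cleaned


print(clean_org_id('"{12345678-1234-5678-1234-567812345678}"'))
# 12345678-1234-5678-1234-567812345678
```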

If you keep the cloud provider keys and users click **Sign in with Claude Console**, also add to `forceLoginOrgUUID` the ID of each Claude Console organization that you allow, as described under [Limit Claude Console sign-in to your organizations](/docs/third-party/claude-desktop/claude-api#limit-claude-console-sign-in-to-your-organizations).

> **Windows**
>
> Run these commands in an elevated PowerShell window. The quotation marks only delimit the arguments and aren't stored in the registry values:
>
> ```powershell
> reg add "HKLM\SOFTWARE\Policies\Claude" /v importThirdPartyHistoryIntoOrgUUID /t REG_SZ /d "YOUR-ORGANIZATION-UUID" /f
> # Optional: keeps these computers on this organization
> reg add "HKLM\SOFTWARE\Policies\Claude" /v forceLoginOrgUUID /t REG_SZ /d "YOUR-ORGANIZATION-UUID" /f
> ```

> **macOS**
>
> Add these keys to a custom settings payload for the preference domain `com.anthropic.claudefordesktop`:
>
> ```xml
> <key>importThirdPartyHistoryIntoOrgUUID</key>
> <string>YOUR-ORGANIZATION-UUID</string>
> <!-- Optional: keeps these computers on this organization -->
> <key>forceLoginOrgUUID</key>
> <string>YOUR-ORGANIZATION-UUID</string>
> ```

> [tab] Linux
>
> Add these keys at the top level of the existing object in `/etc/claude-desktop/managed-settings.json`, next to your other keys, with the ID in quotation marks as a JSON string. `forceLoginOrgUUID` is optional:
>
> ```json theme={null}
> {
>   "importThirdPartyHistoryIntoOrgUUID": "YOUR-ORGANIZATION-UUID",
>   "forceLoginOrgUUID": "YOUR-ORGANIZATION-UUID"
> }
> ```
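
On Linux, a script can add the keys without replacing your other settings. This is a minimal sketch, assuming the file already exists and holds one JSON object. The `add_migration_keys` helper and its parameters are hypothetical.

```python
import json
from pathlib import Path


def add_migration_keys(path: Path, org_id: str, lock_login: bool = False) -> None:
    """Hypothetical helper: add the migration keys next to the existing keys."""
    settings = json.loads(path.read_text(encoding="utf-8"))
    # Assumption: the file holds a single top-level JSON object
    if not isinstance(settings, dict):
        raise ValueError(f"{path} doesn't contain a JSON object")

    settings["importThirdPartyHistoryIntoOrgUUID"] = org_id
    if lock_login:
        # Keep an existing value, which can already allow other organizations
        settings.setdefault("forceLoginOrgUUID", org_id)

    # Writing to the existing file keeps its owner and permissions
    path.write_text(json.dumps(settings, indent=2) + "\n", encoding="utf-8")
```

For example, run `add_migration_keys(Path("/etc/claude-desktop/managed-settings.json"), "YOUR-ORGANIZATION-UUID")` with permission to write the file. If `forceLoginOrgUUID` is already set, check by hand that it allows your organization.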

**3. Check Claude Code's managed settings**

Claude Code has its own [managed settings](https://code.claude.com/docs/en/managed-settings#where-each-mechanism-stores-the-policy), separate from Claude Desktop's configuration. On Windows, for example, they can be in the `Settings` value under `HKLM\SOFTWARE\Policies\ClaudeCode`, or in `managed-settings.json` and the `managed-settings.d` folder in `C:\Program Files\ClaudeCode\`.

If you use a [Claude apps gateway](https://code.claude.com/docs/en/claude-apps-gateway), Code sessions in Claude Enterprise can keep using it. This happens if Claude Code's managed settings set `forceLoginMethod` to `"gateway"` or set `forceLoginGatewayUrl`. It also happens if the computer has no Claude Code managed settings and the user signed in to the Claude apps gateway in Claude Code.
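
These conditions can be written as a check for an inventory script. This is a sketch of the rules above, not Claude's own logic. It assumes you have already combined the settings from every location into one dictionary, and that an empty dictionary means no managed settings. The helper and its parameters are hypothetical.

```python
def keeps_using_gateway(managed: dict, signed_in_to_gateway: bool) -> bool:
    """Hypothetical check of the two gateway keys and the sign-in condition."""
    if managed.get("forceLoginMethod") == "gateway":
        return True
    if "forceLoginGatewayUrl" in managed:
        return True
    # Assumption: an empty dictionary means no managed settings on the computer
    return not managed and signed_in_to_gateway


print(keeps_using_gateway({}, signed_in_to_gateway=True))  # True
```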

* **To move everyone to Claude Enterprise**, remove both keys, `forceLoginMethod` and `forceLoginGatewayUrl`, from every place that sets them, and leave the other keys in place. If Claude Code then has no managed settings on the computer, add one setting: set `parentSettingsBehavior` to `"merge"`.
* **To let each user switch**, keep both keys if your gateway policy puts its Claude Code settings under the [`code`](https://code.claude.com/docs/en/claude-apps-gateway-config#apply-code-settings-in-the-code-tab) key, because Code sessions with your cloud provider need them in that case. Code sessions in Claude Enterprise then also use the Claude apps gateway. If your gateway policy doesn't use the `code` key, remove both keys as for moving everyone.
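
Removing both keys can be sketched as follows. The sketch assumes you have parsed each location into a dictionary, that an empty object counts as no managed settings, and that `managed-settings.json` is where you want the replacement setting. The helper, the source names, and the URL are hypothetical, and writing the results back is left to your tooling.

```python
GATEWAY_KEYS = ("forceLoginMethod", "forceLoginGatewayUrl")


def remove_gateway_keys(sources: dict) -> dict:
    """Hypothetical helper: map each source name to its settings without the keys."""
    cleaned = {
        name: {k: v for k, v in settings.items() if k not in GATEWAY_KEYS}
        for name, settings in sources.items()
    }
    # Assumption: if every source is now empty, no managed settings remain
    if not any(cleaned.values()):
        cleaned["managed-settings.json"] = {"parentSettingsBehavior": "merge"}
    return cleaned


# Hypothetical sources: each one sets only a gateway key
print(remove_gateway_keys({
    "registry": {"forceLoginMethod": "gateway"},
    "managed-settings.json": {"forceLoginGatewayUrl": "https://gateway.example.com"},
}))
```

The replacement setting matters because a computer with no managed settings keeps using the gateway if the user signed in to it.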

After you remove both keys, Claude Code in a terminal also stops using the Claude apps gateway and asks users to sign in again. This includes users who keep working with your cloud provider.

If Claude Code's managed settings set [`allowedProviders`](https://code.claude.com/docs/en/settings-reference#allowedproviders), make sure the list includes `"anthropic"`. Tasks need this value to start in Claude Enterprise. Code sessions and Claude Code in a terminal also need it when they don't use the Claude apps gateway.
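
A script should add the value only where the list already exists. This minimal sketch assumes `allowedProviders` is a JSON array of strings. The helper and the `"example-provider"` value are hypothetical.

```python
def allow_anthropic(settings: dict) -> dict:
    """Hypothetical helper: return a copy whose provider list includes "anthropic"."""
    updated = dict(settings)
    # Assumption: allowedProviders is a list of strings when it is set
    providers = updated.get("allowedProviders")
    if providers is not None and "anthropic" not in providers:
        updated["allowedProviders"] = [*providers, "anthropic"]
    return updated


# "example-provider" is a hypothetical placeholder for your existing value
print(allow_anthropic({"allowedProviders": ["example-provider"]}))
```

If the key isn't set, the sketch leaves it unset so that it doesn't add a new restriction.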

After you remove both keys or add `"anthropic"` to the list, Claude Code in a terminal also accepts sign-ins from Anthropic accounts outside your organization. To limit these sign-ins, see [Restrict login to your organization](https://code.claude.com/docs/en/authentication#restrict-login-to-your-organization).

**4. Roll out in stages**

Deploy to a few computers on each operating system, then to the rest. If the policy or profile sets `allowedWorkspaceFolders`, check those first few computers before you continue: open a migrated project and a session in it, and confirm that their files are there. Send users the [steps for each user](#steps-for-each-user).

Afterward, keep `importThirdPartyHistoryIntoOrgUUID` deployed and keep the Claude (third-party) data. **Settings > Privacy > Import** needs both. Work done in Claude Enterprise stays there and doesn't appear in Claude (third-party).

### Roll back the migration

To roll everyone back, restore your earlier configuration, including Claude Code's managed settings. If you let users switch, also set [`deploymentMode`](/docs/third-party/claude-desktop/mdm#restrict-a-device-to-one-deployment-mode) to `3p` and `disableDeploymentModeChooser` to `true` in the policy or profile. Claude then opens with your cloud provider for everyone.
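
If you generate policies from a saved copy, the rollback for Claude Desktop's keys might look like this sketch. It assumes you kept the earlier policy as a dictionary, and it uses JSON value types, so convert the values for the registry or a profile. The helper and its parameters are hypothetical.

```python
def rollback_policy(earlier: dict, users_could_switch: bool) -> dict:
    """Hypothetical helper: build the policy to deploy for a rollback."""
    # Assumption: `earlier` is the policy saved before the migration
    policy = dict(earlier)
    if users_could_switch:
        # Open with the cloud provider and turn off the deployment mode chooser
        policy["deploymentMode"] = "3p"
        policy["disableDeploymentModeChooser"] = True
    return policy
```

Restore Claude Code's managed settings separately, because they aren't part of this policy.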

### Nothing migrated

Claude shows no error on screen when nothing migrates. The app's `main.log` usually gives the reason. Check for each of these causes:

* `importThirdPartyHistoryIntoOrgUUID` didn't arrive as a device policy.
* Claude opened with your cloud provider instead of asking the user to sign in to Claude Enterprise. If you removed the cloud provider keys, one of them is still set. If you kept them, the user hasn't clicked **Or sign in with Claude.ai** yet.
* The user signed in to another organization.
* Tasks run only in the VM sandbox in Claude Enterprise, so the migration waits. Claude doesn't show **Import** in **Settings > Privacy**, and writes `Cowork is not in host-loop mode` to `main.log` each time it opens. If [`requireCoworkFullVmSandbox`](/docs/third-party/claude-desktop/configuration#requirecoworkfullvmsandbox) is in the policy or profile, remove it as described under the special cases in [Before you begin](#before-you-begin), then have the user quit Claude fully and open it again. If the key isn't there, ask your Anthropic account team.
* If you kept the cloud provider keys and the welcome screen doesn't show **Or sign in with Claude.ai**, `disableDeploymentModeChooser` is still set or `deploymentMode` is `3p`. Remove both keys from the policy or profile, and remove `disableDeploymentModeChooser` from what your bootstrap server returns.
* On Linux, Claude rejected `/etc/claude-desktop/managed-settings.json`, for example because of its ownership, its permissions, or invalid JSON, and read none of its keys. Search `main.log` in `~/.config/Claude/logs/` for `managed-settings.json`.
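
Two of these causes have text that you can search for in `main.log`. This minimal sketch lists the matching lines. It assumes the log is plain text, and the `find_clues` helper is hypothetical.

```python
from pathlib import Path

# Search strings from the causes above
CLUES = ("Cowork is not in host-loop mode", "managed-settings.json")


def find_clues(log_path: Path) -> list:
    """Hypothetical helper: return (line number, line) for each matching line."""
    # Assumption: plain text. Undecodable bytes are replaced, not fatal.
    text = log_path.read_text(encoding="utf-8", errors="replace")
    return [
        (number, line)
        for number, line in enumerate(text.splitlines(), start=1)
        if any(clue in line for clue in CLUES)
    ]
```

On Linux, call `find_clues(Path.home() / ".config/Claude/logs/main.log")` as the affected user. Read each match, because a line that names `managed-settings.json` doesn't necessarily report a rejection.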

### Check whether a computer has finished migrating

Claude Desktop 4.16336.0 and later write a status file, `history-import-status.json`, for each user and update it during the migration. The file's `schemaVersion` is `1`. Read it with a device-management script from the user's Claude data folder. This is the `Claude` folder that Claude Enterprise uses, not the `Claude-3p` folder:

* macOS: `~/Library/Application Support/Claude/`
* Windows: `%APPDATA%\Claude\`
* Windows, with the MSIX installer from Anthropic: `%LOCALAPPDATA%\Packages\Claude_pzs8sxrjxfjjc\LocalCache\Roaming\Claude\`, or `%LOCALAPPDATA%\Claude-Data\claude_pzs8sxrjxfjjc\` on computers where Claude moved its data out of the package
* Linux: `~/.config/Claude/`

A script that runs as SYSTEM or root must read each user's own folder.
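
Because `~`, `%APPDATA%`, and `%LOCALAPPDATA%` point to the script's own account in that case, the script has to build each path from the user's profile folder. This minimal sketch assumes all profiles sit under one folder and that Windows uses the default `AppData\Roaming` and `AppData\Local` locations. The helper and the platform names are hypothetical.

```python
from pathlib import Path

STATUS_FILE = "history-import-status.json"

# Claude data folders, relative to each user's profile folder.
# Assumption: AppData isn't redirected to another location on Windows.
DATA_FOLDERS = {
    "macos": ["Library/Application Support/Claude"],
    "windows": [
        "AppData/Roaming/Claude",
        "AppData/Local/Packages/Claude_pzs8sxrjxfjjc/LocalCache/Roaming/Claude",
        "AppData/Local/Claude-Data/claude_pzs8sxrjxfjjc",
    ],
    "linux": [".config/Claude"],
}


def find_status_files(profiles_root: Path, system: str) -> list:
    """Hypothetical helper: return every status file under profiles_root."""
    found = []
    for profile in sorted(profiles_root.iterdir()):
        for folder in DATA_FOLDERS[system]:
            candidate = profile / folder / STATUS_FILE
            if candidate.is_file():
                found.append(candidate)
    return found
```

Typical roots are `/Users` on macOS, `C:\Users` on Windows, and `/home` on Linux, for example `find_status_files(Path("/home"), "linux")`.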

Claude adds an entry under `imports` when a Claude account signs in to your organization in that Windows, macOS, or Linux user account. Each entry gives its `account` and `organization` IDs in lowercase. Check the entries whose `organization` is your organization ID. If there is no such entry, the user hasn't signed in to your organization yet, Anthropic has paused the migration, or one of the causes under [Nothing migrated](#nothing-migrated) applies. Each entry also has these fields:

* `state`:
  * `complete`: every migration step that applies on this computer has run. `completedAt` is the time Claude first found the entry complete.
  * `in_progress`: `pending` lists the steps that haven't run yet.
  * `nothing_to_copy`: Claude has nothing to migrate, and doesn't run the steps left in `pending`. `reason` says why.
  * `unknown`: Claude can't read its own record of the migration, and stops the migration for this user. Ask your Anthropic account team.
* `reason`, with `nothing_to_copy` or `unknown`:
  * `no_third_party_profile`: this user account has no Claude (third-party) chats or sessions folder.
  * `third_party_profile_removed`: that folder was removed after the migration began.
  * `third_party_profile_not_recognized`: Claude can't confirm that the folder belongs to Claude (third-party).
  * `no_third_party_sessions`: the folder holds no chats or sessions that Claude offers to migrate.
  * `import_record_unreadable`: the reason for `unknown`.
* `gaps`: the steps that found something and couldn't migrate all of it, such as a plugin that Claude couldn't install or local MCP servers left for **Settings > Privacy > Import**. A `complete` entry can still list gaps. If a user later uses **Settings > Privacy > Import** to add items that a step left behind, Claude doesn't remove the step from `gaps`. `gaps` never lists chats that a user starts with your cloud provider after the migration. It also never lists Code sessions that Claude doesn't offer to migrate, such as sessions in untrusted folders, or sessions on an SSH host whose matching folder on this computer isn't trusted. `null` means that an earlier release started the migration for this entry and didn't record gaps.
  * `memory` in `gaps` means that some memory stays only in the Claude (third-party) data.
* `pending` and `gaps` use Claude's step names, such as `sessions`, `projects`, `scheduledTasks`, `memory`, `skills`, `plugins`, and `extensions`.
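
The following sketch reads these fields for one organization. The caller passes the entries that it read under `imports`. The helpers and the sample data are hypothetical.

```python
def entries_for_org(entries: list, org_id: str) -> list:
    """Hypothetical helper: return the entries for one organization."""
    # IDs in the file are lowercase
    return [e for e in entries if e.get("organization") == org_id.lower()]


def describe_gaps(entry: dict) -> str:
    """Hypothetical helper: tell unrecorded gaps (null) apart from no gaps."""
    gaps = entry.get("gaps")
    if gaps is None:
        return "not recorded"
    return ", ".join(gaps) or "none"


# Hypothetical sample entries, not from a real status file
sample = [
    {"account": "a1", "organization": "org-1", "state": "complete", "gaps": ["plugins"]},
]
for entry in entries_for_org(sample, "ORG-1"):
    print(entry["state"], describe_gaps(entry))  # complete plugins
```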

An entry has finished when its `state` is `complete` or `nothing_to_copy`. A computer has finished when it has at least one entry for your organization and every such entry has finished. After that, keep `importThirdPartyHistoryIntoOrgUUID` deployed and keep the Claude (third-party) data, even when `gaps` is empty. **Settings > Privacy > Import** needs both.
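
This rule can be sketched as follows, assuming you have collected the entries from every user's status file into one list. The helper is hypothetical, and it ignores the `in_progress` exceptions described later in this section.

```python
FINISHED_STATES = {"complete", "nothing_to_copy"}


def computer_finished(entries: list, org_id: str) -> bool:
    """Hypothetical helper: apply the basic rule to all entries on a computer."""
    # Assumption: entries combines the entries from every user's status file
    ours = [e for e in entries if e.get("organization") == org_id.lower()]
    # all() is True for an empty list, so require at least one entry
    return bool(ours) and all(e.get("state") in FINISHED_STATES for e in ours)


print(computer_finished([], "org-1"))  # False
```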

A finished entry can change later. A Claude Desktop update, or a new step that Anthropic turns on, can change a `complete` entry back to `in_progress`. An entry with `no_third_party_profile` or `no_third_party_sessions` changes if the user later creates chats or sessions with your cloud provider.

An entry can stay `in_progress`:

* Until the user opens Claude again
* While tasks run only in the VM sandbox, as described under [Nothing migrated](#nothing-migrated)
* While the [skills settings](#before-you-begin) are off
* While Anthropic has paused a step

If **Skill and plugin security scanning** is locked off for a reason other than HIPAA, such as zero data retention or customer-managed encryption keys, an entry stays `in_progress` with only `skills` in `pending`. This happens even when the user's Claude (third-party) folder has no chats or sessions. Count this entry as finished.

In a HIPAA-ready organization, Claude Desktop 18.19841.0 and later don't leave the `skills`, `plugins`, and `marketplaces` steps in `pending`. In earlier releases, a HIPAA-ready organization's entry stays `in_progress` with `skills` in `pending`, and `pending` can also list `plugins` and `marketplaces`. When `pending` lists no other steps, count the entry as finished.
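
A per-entry check that includes both exceptions might look like this sketch. The helper and its two flags are hypothetical. It assumes you set the flags from what you know about your organization and the installed release, because the fields described above don't include that information.

```python
HIPAA_STEPS = {"skills", "plugins", "marketplaces"}


def counts_as_finished(
    entry: dict,
    scanning_locked_off: bool = False,  # hypothetical: locked off, not for HIPAA
    hipaa_older_release: bool = False,  # hypothetical: HIPAA-ready, before 18.19841.0
) -> bool:
    """Hypothetical helper: decide whether one entry counts as finished."""
    state = entry.get("state")
    if state in ("complete", "nothing_to_copy"):
        return True
    if state != "in_progress":
        return False  # for example, "unknown"

    pending = set(entry.get("pending") or [])
    if scanning_locked_off and pending == {"skills"}:
        return True
    # skills is pending, and only plugins or marketplaces can accompany it
    return hipaa_older_release and "skills" in pending and pending <= HIPAA_STEPS
```

With both flags off, an entry that waits only on `skills` stays unfinished, which is the expected result while the skills settings are off.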

If you delete the file, Claude writes it again the next time it opens while signed in to your organization.

## Steps for each user

If your IT team asked you to turn on memory first, sign in to [claude.ai](https://claude.ai) in a browser with your company account, and turn on [memory](https://support.claude.com/en/articles/11817273-use-claude-s-chat-search-and-memory-to-build-on-previous-context#h_c9b905eb3f) in your settings. Then:

1. Quit Claude fully, including from the menu bar or system tray. Then open it again.
2. If Claude opens as before instead of asking you to sign in to Claude Enterprise, choose **Log out** from the account menu. Then, on the welcome screen, click **Or sign in with Claude.ai**. Claude restarts.
3. Sign in to your company's Claude Enterprise organization on this computer, in the same Windows, macOS, or Linux user account as before. If macOS asks for access to Documents, allow it, so that scheduled tasks can migrate.

Your chats (now tasks), sessions, projects, and scheduled tasks appear. Your Claude (third-party) work doesn't change. Then:

* If a scheduled task asks to use a tool, choose **Allow for all scheduled runs**.
* If a session or project is missing its folder, your files are still where they were. Attach the folder again. If Claude refuses it, ask your IT team which folders are allowed, and move the files there.
* On Windows, a migrated project can list a folder inside the Claude app's own data folder. Claude leaves such a folder out of every session in the project and doesn't show a message. To check a project, open it and hold the pointer over each folder name under **Context**. If the path of a folder contains `cowork-user-files\Projects`, add the folder that you want to use under **Context**. Then move any files from the incorrect folder into the new folder, and remove the incorrect folder from the project.
* Turn on [memory](https://support.claude.com/en/articles/11817273-use-claude-s-chat-search-and-memory-to-build-on-previous-context#h_c9b905eb3f) in your settings, if it isn't on yet. You can add **Notes from Cowork** to your memory only while memory is on.
* In **Settings > Privacy > Import**:
  * Click **Add instructions** for each set of instructions listed.
  * Click **Add to memory** until **Notes from Cowork** disappears. Claude may leave out notes on how it should respond, so add those to your [instructions](https://support.claude.com/en/articles/10185728-understanding-claude-s-personalization-features).
  * Click **Import…** if a skill is missing from **Plugins** or **Customize > Skills**, whichever your sidebar shows.
* Set up remote connectors and any missing plugin marketplaces again. Install the plugins you want in [**Plugins**](https://claude.ai/customize/plugins) or **Customize > Plugins**, whichever your sidebar shows. Then add any keys or sign-ins that your plugins and extensions need.

If your IT team kept your cloud provider available, you can switch between it and Claude Enterprise:

* **To go back to your cloud provider**, choose **Log out** from the account menu, then quit Claude and open it again. Claude opens with your cloud provider whenever you start it while logged out of Claude Enterprise. Sign in to your cloud provider again if Claude asks. Your Claude Enterprise work is kept for when you return.
* **To return to Claude Enterprise**, choose **Log out** from the account menu. Then click **Or sign in with Claude.ai** on the welcome screen. Claude restarts. Sign in, and your work is where you left it. Projects and scheduled tasks that you created with your cloud provider also appear. In **Settings > Privacy > Import**, click **Import…** to add chats and sessions that you started with your cloud provider, and click **Add to memory** until **Notes from Cowork** disappears.

> [!WARNING]
>
> Don't click **Remove** on the home page banner or in **Settings > Privacy > Import**. It deletes your migrated chats, sessions, and projects, including any work you added after the migration.