# Move to a new device
Source: https://claude.com/docs/third-party/claude-desktop/move-to-new-device

Move a user's chats, tasks, projects, and other Claude Desktop on 3P data to a new device with an export and import, or by copying their folders.

Claude Desktop on third-party (3P) keeps a user's conversations and settings [on the device](/docs/third-party/claude-desktop/data-storage). To take that data to a new device, use an export or a copy:

* **[Export and import](#move-data-with-an-export)**: an administrator turns on two settings. The user exports their data to a zip file on the old device and imports it on the new device.
* **[Copy the data](#move-data-with-a-copy)**: on devices that get their configuration from MDM (directly or through a [bootstrap server](/docs/third-party/claude-desktop/bootstrap)) or from the [Enterprise Admin Console](/docs/third-party/claude-desktop/admin-console), an administrator copies the user's [application-data directory](/docs/third-party/claude-desktop/data-storage#where-data-lives) and related folders to the same paths on the new device.

If you're moving your own data, ask your administrator which method your organization uses. Your data stays on the old device, so keep that device until you finish the move.

## When to use an export or a copy

Both methods need the same platform (macOS, Windows, or Linux) on both devices. A copy moves more data than an export.

As an administrator, copy the data if:

* **The user's projects and scheduled tasks use many folders.** After an import, the user adds each folder again.
* **On Windows, the user's Code sessions or Code scheduled tasks use folders on a mapped network drive.** An import leaves out those sessions and tasks.
* **The user needs their live artifacts, or the comments on their designs and slide decks, on the new device.** An export leaves both out.
* **Your policies don't let users save their conversations and files to a zip file**
* **Claude Desktop doesn't open on the old device**, so the user can't start an export
* **You set `allowedOrganizationUuids`** under [`claudeAiImport`](/docs/third-party/claude-desktop/configuration#claudeaiimport), which turns off import from a file
* **The user has more than 20 GB of data or 5,000,000 files to export.** Past either limit, an export leaves out some of their files or stops.

Use an export and import if:

* **The new device has a different OS user name or home-directory path.** A copy needs the same user name and path.
* **The user already works on the new device.** An import adds to their data, and a copy replaces it.
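
Some of these conditions rule a method out, and the others are trade-offs. The following Python sketch checks only the conditions that rule a method out. The `Move` class and its fields are hypothetical names for illustration, not product settings.

```python
from dataclasses import dataclass


@dataclass(frozen=True)
class Move:
    """Facts about one user's move. All field names are hypothetical."""

    same_platform: bool
    centrally_configured: bool  # MDM, a bootstrap server, or the Enterprise Admin Console
    same_user_and_home: bool
    zip_allowed_by_policy: bool
    app_opens_on_old_device: bool
    allowed_org_uuids_set: bool  # allowedOrganizationUuids turns off import from a file


def usable_methods(move: Move) -> list[str]:
    """Return the methods that these conditions don't rule out."""
    if not move.same_platform:
        return []  # Both methods need the same platform.
    methods = []
    if move.centrally_configured and move.same_user_and_home:
        methods.append("copy")
    if (
        move.zip_allowed_by_policy
        and move.app_opens_on_old_device
        and not move.allowed_org_uuids_set
    ):
        methods.append("export")
    return methods


# A new device with a different OS user name leaves only the export.
print(usable_methods(Move(True, True, False, True, True, False)))  # ['export']
```

If both methods remain, use the other conditions to choose, such as live artifacts, data size, and whether the user already works on the new device.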

## Move data with an export

For an export, both devices need Claude Desktop 4.23118.0 or later, the same operating system (macOS, Windows, or Linux), and [the same organization](#requirements-for-the-new-device). If either device runs an earlier version, update it first. Otherwise, the export moves only sessions, their output files, and project names. Designs and slide decks need Claude Desktop 18.19841.0 or later on both devices.
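
The older of the two versions decides what moves. If you check versions in a script, compare them as numbers, because as text `18.19841.0` sorts before `4.23118.0`. This minimal sketch assumes that versions are dot-separated integers, and its function names are hypothetical.

```python
FULL_EXPORT = (4, 23118, 0)
DESIGNS_AND_DECKS = (18, 19841, 0)


def parse_version(text: str) -> tuple[int, ...]:
    """Turn "4.23118.0" into (4, 23118, 0). Assumes integer parts only."""
    return tuple(int(part) for part in text.split("."))


def export_support(old_device: str, new_device: str) -> dict[str, bool]:
    """Hypothetical helper: check both devices against the two minimum versions."""
    oldest = min(parse_version(old_device), parse_version(new_device))
    return {
        "full_export": oldest >= FULL_EXPORT,
        "designs_and_decks": oldest >= DESIGNS_AND_DECKS,
    }


print(export_support("6.6395.0", "20.3155.0"))
# {'full_export': True, 'designs_and_decks': False}
```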

After an administrator turns on export and import, the user does the remaining steps.

### Turn on export and import

Both settings are off by default. As an administrator, review [what can leave and enter a device](/docs/third-party/claude-desktop/data-storage#what-can-leave-and-enter-a-device), then turn them on:

* **Managed configuration**: set [`claudeAiImport`](/docs/third-party/claude-desktop/configuration#claudeaiimport) to `{"enabled": true, "exportEnabled": true}`, along with any fields you already set in it
* **[Enterprise Admin Console](/docs/third-party/claude-desktop/admin-console)**: go to the **Capabilities** page and turn on the **Enable import** and **Enable export for import on another device** switches under **Claude.ai data import**. To turn them on for only some users, use a [per-group permission policy](/docs/third-party/claude-desktop/admin-console#per-group-permission-policies).

Then send the user [the export steps](#export-your-data-from-the-old-device). The old device keeps its data until you [remove it](/docs/third-party/claude-desktop/data-storage#removing-data).
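
If you generate your managed configuration with a script, merge the two fields into `claudeAiImport` so that you keep the fields you already set. This sketch assumes that you hold the configuration as a JSON object with `claudeAiImport` as a nested object, which can differ from how your MDM tool stores it. The function name and `exampleField` are hypothetical.

```python
import json


def enable_export_and_import(config: dict) -> dict:
    """Return a copy of config with both settings on and other fields kept."""
    # Assumption: claudeAiImport is a nested object in the configuration.
    current = config.get("claudeAiImport", {})
    updated = {**current, "enabled": True, "exportEnabled": True}
    return {**config, "claudeAiImport": updated}


# "exampleField" is a hypothetical stand-in for a field that you already set.
config = {"claudeAiImport": {"enabled": False, "exampleField": "keep-me"}}
print(json.dumps(enable_export_and_import(config)))
# {"claudeAiImport": {"enabled": true, "exampleField": "keep-me", "exportEnabled": true}}
```

The merge also keeps `allowedOrganizationUuids` if you set it, and that field turns off import from a file.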

### Export your data from the old device

Before you export, check the [requirements for both devices](#move-data-with-an-export) and [what an export moves](#what-a-claude-desktop-export-moves).

> [!WARNING]
>
> The zip file isn't encrypted. Anyone who opens it can read your data, including any passwords or API keys written in it. Keep the file private, and delete every copy when you no longer need it.

1. Go to **Settings > Import & export** and click **Export…**.
2. Select how far back to include sessions, then click **Export**. A design or slide deck made in a session that you leave out stays behind.
3. Choose where to save the zip file.
4. Check the last screen, which lists what the export left out.
5. Copy the zip file to the new device in a way that your organization allows.

![Export your data dialog with the date ranges Last 30 days, Last 90 days, and Everything, a count of 7 sessions, a list headed Export will include, a paragraph on what is not included, and Cancel and Export buttons.](https://mintcdn.com/claude-ai/N1iPOvc6aWC33eM5/images/third-party/import/export-dialog.png?fit=max\&auto=format\&n=N1iPOvc6aWC33eM5\&q=85\&s=55012d77e1e63bf4868f58bd7cbc6f71)

The export dialog, with the date range and what the export includes.

If the export shows an error or leaves out something that you need, see [Export problems](#export-problems).

### Import your data on the new device

Set up Claude Desktop on the new device first. The import adds to the data there and replaces nothing.

1. If you use the **Code** tab, copy the folders of your Code sessions and Code scheduled tasks to the same paths on the new device, or to the same place under your new home folder if its path changed. Then open each folder in the **Code** tab and click **Trust workspace**.
2. Go to **Settings > Import & export**, click **Import…**, click **Choose file…**, and select the zip file.
3. Continue to the **Review** step and click **Import**.
4. When Claude Desktop asks whether the file is your own export, click **Import as my own**. Click it only for a file that you made yourself. **Import sessions only** imports the sessions, and only the projects and attached files that they use.
5. If the file has local MCP servers, a second dialog lists up to five of them with their commands. If you click **Add**, Claude Desktop tries to start all the listed servers right away, so click it only if you recognize every command. If a message then says that a server couldn't start, close it and finish the import. If you click **Don’t add**, the rest of the import continues.
6. Note the folders that the last screen lists. Then look for these lists on that screen:
   * **Local MCP servers not imported yet**: import the same file again.
   * **Folders with Code sessions not imported yet**: repeat step 1 for those folders, then import the same file again.
   * **Artifacts not imported yet**: the sessions in which you made those designs and decks weren't imported. Import the same file again, and where the import asks how far back to include sessions, include those sessions.
   * **Artifacts already on this computer**: those designs and decks may have changes on the old device that weren't imported. To replace one, delete it under **Artifacts** on the new device, then import the same file again. The delete also removes its comments and any changes that you made on the new device.
7. Finish the setup:
   * Accept each project's instructions on [the project's page](/docs/third-party/claude-desktop/import#open-the-page-of-a-project).
   * Copy your folders, and add them again with **Add** next to **Folder** on the same page.
   * [Turn on the plugins, skills, and scheduled tasks that you want](#turn-on-imported-plugins-skills-and-scheduled-tasks).
   * [Set up your local MCP servers](#set-up-imported-local-mcp-servers).
   * Reconnect your connectors.
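
In step 1, where a Code folder goes depends on whether it's inside your home folder. The following sketch shows one reading of that rule for macOS and Linux paths. It assumes that a folder outside the old home folder keeps its path. The function name and the example paths are hypothetical.

```python
from pathlib import PurePosixPath


def new_location(folder: str, old_home: str, new_home: str) -> str:
    """Hypothetical helper: return where to copy a folder on the new device."""
    try:
        relative = PurePosixPath(folder).relative_to(old_home)
    except ValueError:
        # Assumption: a folder outside the old home folder keeps the same path.
        return folder
    return str(PurePosixPath(new_home) / relative)


print(new_location("/Users/ana/code/api", "/Users/ana", "/Users/ana.lee"))
# /Users/ana.lee/code/api
print(new_location("/opt/repos/api", "/Users/ana", "/Users/ana.lee"))
# /opt/repos/api
```

For Windows paths, use `PureWindowsPath` in place of `PurePosixPath`.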

If something goes wrong, see [Import errors](#import-errors) or [Data is missing after an import](#data-is-missing-after-an-import).

If you import more than once:

* **The same file**: you don't get duplicates, except in two cases: the first import [couldn't copy a session's attached files or output files](#data-is-missing-after-an-import), or the [automatic copy](/docs/third-party/claude-desktop/import#automatic-import-of-earlier-third-party-sessions) has since copied the imported data to a new configuration.
* **A new export**: a session that changed on the old device since the last export arrives as a separate session.
* **Designs and slide decks**: if a design or slide deck is already on the new device, importing again doesn't update it, even if you changed it on the old device. When you import the same file again, a design or deck that you deleted on the new device comes back.

### Turn on imported plugins, skills, and scheduled tasks

Plugins, skills, and scheduled tasks from an export file arrive turned off, even if they were on before. The import's last screen names the ones that were on. Before you turn on a scheduled task, turn it off on the old device. Otherwise, it runs on both devices.

Turn on the ones you want:

* **Plugins and skills**: go to **Plugins > Your plugins > Show all**. The ones that are turned off are under **Not active**. Enter any keys or settings a plugin needs.
* **Scheduled tasks in the Claude tab**: go to **Scheduled** in that tab. If a task used folders or files, choose them again.
* **Code scheduled tasks**: go to **Scheduled** in the **Code** tab.

### Set up imported local MCP servers

The programs that the servers run don't move, and each server's command keeps the paths of the old device. Install the programs at the same paths, or change the paths in the config file. Tools that you blocked on the old device aren't blocked on the new one. To block them again, go to **Plugins > Your plugins > Show all**, select the server, and open the **Permissions** tab.

The export leaves the values of these servers' environment variables empty. Until you enter the values, a server might not work, or might run without a limit that you set in a variable. To enter the values or change a path:

1. Go to **Settings > Developer** and click **Edit config** to find the config file. If Settings has no **Developer** page, go to **Settings > Desktop app**, click **Manage** next to **Extensions**, and click **Edit config** under **Local MCP servers**.
2. Quit Claude Desktop. If you edit the file while the app is open, the app can overwrite your changes.
3. Open the file in a text editor, make your changes, and save it. You can find the values in the same file on the old device.
4. Open Claude Desktop again.
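
To see what still needs an edit, you can scan the config file for empty values and for commands that aren't on the new device. This read-only sketch assumes that the file is JSON with an `mcpServers` object whose entries have `command` and `env` keys, so check those names against your own file. The function name and the sample server are hypothetical.

```python
import json
import shutil


def server_todo(config: dict) -> list[str]:
    """List missing commands and empty environment variables for each server."""
    todo = []
    # Assumption: servers are under "mcpServers", with "command" and "env" keys.
    for name, server in config.get("mcpServers", {}).items():
        command = server.get("command", "")
        # shutil.which checks a full path directly and looks up a bare name in PATH.
        if shutil.which(command) is None:
            todo.append(f"{name}: command not found: {command}")
        for key, value in server.get("env", {}).items():
            if not value:
                todo.append(f"{name}: enter a value for {key}")
    return todo


# Hypothetical sample. Replace it with the text of your config file.
sample = """{"mcpServers": {"example": {
    "command": "/old/path/example-server",
    "env": {"EXAMPLE_TOKEN": "", "EXAMPLE_MODE": "read"}}}}"""

for line in server_todo(json.loads(sample)):
    print(line)
```

The script uses the `PATH` of your terminal, which can differ from the `PATH` that the app uses.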

## Move data with a copy

As an administrator, you can copy a user's data on devices that get their configuration from MDM or the Enterprise Admin Console. A copy moves:

* Chats, tasks, and Code sessions
* Projects, project instructions, and memory
* Live artifacts (interactive pages), [designs and slide decks](/docs/third-party/claude-desktop/design-and-slides), and design systems that the user added
* Scheduled tasks, skills, and plugins
* Attached files
* Local MCP server settings and app preferences

### Requirements for the new device

On Windows with the MSIX installer, contact your Anthropic representative before you copy the data to the new device if either of these is true:

* The Windows build of one or both devices is below 22000 (for example, Windows 10)
* On the old device, the user's `C:\Users\<user>\AppData\Local\Packages\Claude_pzs8sxrjxfjjc\LocalCache` folder has a `Local\Claude-3p` or `Roaming\Claude-3p` folder
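
The two checks can be sketched as one function that you run on the old device. It assumes that you pass in both build numbers and the user's profile folder, such as `C:\Users\<user>`. The function name is hypothetical.

```python
from pathlib import Path

MIN_BUILD = 22000


def contact_first(old_build: int, new_build: int, old_profile: Path) -> bool:
    """Hypothetical helper: True if either MSIX condition applies."""
    cache = (
        old_profile / "AppData" / "Local" / "Packages"
        / "Claude_pzs8sxrjxfjjc" / "LocalCache"
    )
    # Look for LocalCache\Local\Claude-3p and LocalCache\Roaming\Claude-3p.
    has_cached_data = any(
        (cache / parent / "Claude-3p").is_dir() for parent in ("Local", "Roaming")
    )
    return min(old_build, new_build) < MIN_BUILD or has_cached_data
```

On Windows, `sys.getwindowsversion().build` returns the build number of the device that runs the script.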

For a copy, the new device needs:

* The same platform (macOS, Windows, or Linux) and CPU architecture as the old device
* The same OS user name and home-directory path. Otherwise, Code sessions, scheduled tasks, plugins, and project folders stop working.
* The same organization as the old device:
  * **MDM**: the managed configuration in place before Claude Desktop launches. A profile that only points to a [bootstrap server](/docs/third-party/claude-desktop/bootstrap) counts as MDM. Both devices' managed configurations set the same [`deploymentOrganizationUuid`](/docs/third-party/claude-desktop/configuration#deploymentorganizationuuid), or neither sets it.
  * **Enterprise Admin Console**: no managed configuration to deploy. When the app asks the user to sign in to Claude, they use the same account and organization as on the old device.
* Anything on the device that your configuration relies on for credentials, set up as on the old device. Examples include a [credential helper](/docs/third-party/claude-desktop/credential-helper) or other helper script, an [AWS named profile](/docs/third-party/claude-desktop/bedrock#named-profile), and a [Google Cloud credentials file](/docs/third-party/claude-desktop/vertex#credentials-file).
* The same Claude Desktop version, or a newer one
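
To check most of these requirements, collect the same facts on each device and compare them. This sketch assumes that you run it as the user and that you supply the app version and `deploymentOrganizationUuid` yourself. It doesn't check credentials or the Enterprise Admin Console sign-in. The function and key names are hypothetical.

```python
import getpass
import platform
from pathlib import Path
from typing import Optional

MUST_MATCH = ("platform", "cpu", "user", "home", "org_uuid")


def device_facts(app_version: str, org_uuid: Optional[str]) -> dict:
    """Collect facts on one device. Pass None if the configuration sets no UUID."""
    return {
        "platform": platform.system(),
        "cpu": platform.machine(),
        "user": getpass.getuser(),
        "home": str(Path.home()),
        "org_uuid": org_uuid,
        # Assumption: the version is dot-separated integers.
        "version": [int(part) for part in app_version.split(".")],
    }


def unmet_requirements(old: dict, new: dict) -> list[str]:
    """Return the names of the facts that block a copy."""
    # Two None UUIDs compare equal, which covers "neither sets it".
    unmet = [key for key in MUST_MATCH if old[key] != new[key]]
    if new["version"] < old["version"]:
        unmet.append("version")
    return unmet
```

If Python runs under emulation, `platform.machine()` can report the emulated architecture, so confirm the CPU in the system settings.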

### Copy the data to the new device

Before you start, check that both devices meet the [requirements](#requirements-for-the-new-device).

> [!WARNING]
>
> The copy holds full conversations. Encrypt any intermediate copy, restrict access to it, and delete it when you're done.

1. Quit Claude Desktop on both devices, without signing out. Closing its window isn't enough.
2. If the new device has an application-data directory (see [Where data lives](/docs/third-party/claude-desktop/data-storage#where-data-lives)), delete it. This removes anything the user created in it. If you copy on top of it instead, replacing files of the same name, the chats that the user made on the new device no longer appear in the app.
3. Copy these to the same paths. On Windows, use a copy tool that supports paths longer than 260 characters.
   * The application-data directory, except these files and folders in it:

     * `ccd-session-secrets/`, `spaces-present/*/*/link-key`, `ccd-environment-config.json`, and `cowork-enabled-cli-ops.json`, which the app creates again when it needs them
     * `plugin-mcp-auth/` and `connectors/*/plugin-mcp/`, which on Windows and Linux hold the user's sign-ins to plugin servers. The user signs in to those servers again on the new device.
     * Any `host-creds-*.json` file, which an earlier version of Claude Desktop can leave behind
     * Any `reset-app-data` file, which makes the app delete the user's chats and other data at its next launch

     If you copied any of these files or folders, quit Claude Desktop on the new device, then delete them.
   * The user's Claude files folder: `~/Claude/`, or `~/Documents/Claude/` on legacy installs. If the user changed this folder, copy the current folder, and also copy the folder that the app used before the change, because projects that already had a folder there keep using it. To find the current folder, before step 1, note the folder shown under **Storage folder** in **Settings > Desktop app** on the old device. Before Claude Desktop 19.9903.0, the app shows the folder under **Cowork files** in **Settings > Cowork**.
   * `~/.claude/` and `~/.claude.json`
   * In Claude Desktop 20.24353.0 or later, any `Claude/Projects` folder that the app created [inside a folder that you list in `allowedWorkspaceFolders`](/docs/third-party/claude-desktop/local-access#workspace-folder-allowlist), which holds the files that the user added to projects
   * The folders and repositories that the user's projects, scheduled tasks, and Code sessions use
4. Make the user the owner of the copied files, with read and write access. Give no other user account access to the application-data directory, the user's Claude files folder, `~/.claude/`, or `~/.claude.json`. On Windows, let SYSTEM and the Administrators group keep their access.
5. Have the user launch Claude Desktop and sign in if the app asks. If your users sign in to get their configuration from a [bootstrap server](/docs/third-party/claude-desktop/bootstrap) or the [Enterprise Admin Console](/docs/third-party/claude-desktop/admin-console), expect the app to ask for that sign-in once after the copy. Then have the user confirm that their chats, tasks, Code sessions, and projects appear. If any are missing, see [Data is missing after a copy](#data-is-missing-after-a-copy).
6. Have the user [set up what the copy doesn't move](#what-the-user-sets-up-again).
7. Retire the old device, or turn off its scheduled tasks in Claude Desktop there. If the old device stays in use, its enabled scheduled tasks run on both devices. Any scheduled task that recently missed a run also runs once, soon after launch on the new device. To remove the user's data from the old device, see [Removing data](/docs/third-party/claude-desktop/data-storage#removing-data).
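
The exclusions in step 3 and the permissions in step 4 can be sketched as follows for macOS and Linux. The sketch assumes that each excluded name should be skipped at any depth of the application-data directory. The function names are hypothetical, so test them on sample data before you use them on a user's files.

```python
import shutil
import stat
from pathlib import Path, PurePath

EXCLUDED = (
    "ccd-session-secrets",
    "spaces-present/*/*/link-key",
    "ccd-environment-config.json",
    "cowork-enabled-cli-ops.json",
    "plugin-mcp-auth",
    "connectors/*/plugin-mcp",
    "host-creds-*.json",
    "reset-app-data",
)


def is_excluded(relative: PurePath) -> bool:
    """Assumption: match from the right, so each pattern applies at any depth."""
    return any(relative.match(pattern) for pattern in EXCLUDED)


def copy_app_data(src: Path, dst: Path) -> None:
    """Copy src to dst without the excluded items. Fails if dst already exists."""

    def ignore(directory: str, names: list[str]) -> set[str]:
        base = Path(directory).relative_to(src)
        return {name for name in names if is_excluded(base / name)}

    # symlinks=True copies each link as a link and doesn't follow it.
    shutil.copytree(src, dst, ignore=ignore, symlinks=True)


def restrict_to_owner(root: Path) -> None:
    """Give the owner read and write access, and remove group and other access."""
    for path in [root, *root.rglob("*")]:
        if path.is_symlink():
            continue  # chmod would change the link's target.
        mode = stat.S_IMODE(path.stat().st_mode)
        required = 0o700 if path.is_dir() else 0o600
        # mode & 0o700 keeps the owner's execute bit on scripts.
        path.chmod((mode & 0o700) | required)
```

`copy_app_data` stops if the destination exists, which guards against skipping step 2. `restrict_to_owner` doesn't change the owner or any access control lists, so set those separately.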

### What the user sets up again

After a copy, ask the user to:

* Sign in to the inference provider, if the app asks
* Enter the provider API key again, if the user saved it in the in-app configuration window (see [Unreadable saved API keys](/docs/third-party/claude-desktop/data-storage#unreadable-saved-api-keys))
* Reconnect each connector
* Enter the environment variables for Code sessions from their original source, because the app masks saved values
* In each project that they use from Chat, click **Add** next to **Folder**, select **Choose a different folder**, and select the same folders again. Then start a new conversation in the project. If the menu shows **Choose a folder** instead, select that first. In Claude Desktop 20.3155.0 or later, the folders to select again include the folder with the files that they added under **Files**. After the copy, the project's page lists that folder in the **Folder** row, and doesn't list the files under **Files**.
* Add any keys, sign-ins, or settings that their plugins need
* Set command permissions for plugins

## What a Claude Desktop export moves

An export holds up to 20 GB of data and 5,000,000 files. Past either limit, it leaves out all of a project's files, all of a session's attached files, or all of a session's output files, starting with whichever is largest in total. It can also leave out a whole design or slide deck, which the export's last screen lists. Versions before 6.6395.0 leave out any of those three sets of files that totals more than 100 MB, so update the old device before you export.
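
To estimate what an oversized export might leave out, you can model the rule as dropping whole sets of files, largest first, until the rest fits. This is a simplified model and not the app's code. It assumes that 1 GB is 10^9 bytes and that "largest" means total bytes, and it ignores designs and slide decks. The names and sizes are hypothetical.

```python
from typing import NamedTuple

GB = 10**9  # Assumption: decimal gigabytes.
MAX_BYTES = 20 * GB
MAX_FILES = 5_000_000


class FileSet(NamedTuple):
    """One project's files, or one session's attached files or output files."""

    name: str
    size: int  # Total bytes.
    files: int


def left_out(file_sets: list[FileSet]) -> list[str]:
    """Drop whole sets, largest first, until both limits are met."""
    size = sum(item.size for item in file_sets)
    files = sum(item.files for item in file_sets)
    dropped = []
    for item in sorted(file_sets, key=lambda s: s.size, reverse=True):
        if size <= MAX_BYTES and files <= MAX_FILES:
            break
        dropped.append(item.name)
        size -= item.size
        files -= item.files
    return dropped


# 23 GB in total. Dropping the 12 GB set leaves 11 GB, which fits.
example = [
    FileSet("session attachments", 7 * GB, 300),
    FileSet("project files", 12 * GB, 9_000),
    FileSet("session outputs", 4 * GB, 50),
]
print(left_out(example))  # ['project files']
```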

**Moves:**

* Chats and tasks
* Their attached files and output files
* Memory, including project memory. If you paused memory on the old device, it's in the file but isn't imported.
* Some app preferences, such as keep-awake settings and prompt suggestions
* With Claude Desktop 18.19841.0 or later on both devices, [designs and slide decks](/docs/third-party/claude-desktop/design-and-slides), without their comments. They're imported if your administrator has turned on Design and Slides, and you find them under **Artifacts**. Before you can send a comment to Claude from the page of an imported design or deck, [continue the imported chat or task](/docs/third-party/claude-desktop/import#continue-an-imported-conversation) that made it.

**Moves, but needs a step from you:**

* Projects. Accept each project's instructions on [the project's page](/docs/third-party/claude-desktop/import#open-the-page-of-a-project).
* Each project's files, if the project's folder is directly inside the **Projects** folder of your [Claude files folder](/docs/third-party/claude-desktop/data-storage#data-shared-with-standard-claude-desktop) and holds no more than 10,000 files and folders. By default, the **Projects** folder is `~/Claude/Projects`.
  * If you chose more than one folder there for a project, only the files of the first folder move.
  * A project that you create in Claude Desktop 19.9903.0 or later has only the folders that you choose, so its files move only if you chose a folder that is directly inside the **Projects** folder.
  * In Claude Desktop 20.3155.0 or later, files that you add to a project yourself also move, because the app keeps them in such a folder. On the new device, the project's page lists that folder in the **Folder** row, and doesn't list the files under **Files**.
  * To use a project's files in Chat, [add the project's folder again](/docs/third-party/claude-desktop/import#make-an-imported-project-folder-readable-in-chat).
  * Hidden files and symbolic links don't move, and some files arrive under another name, such as `CLAUDE.md.txt`.
* Code sessions and Code scheduled tasks. [Copy and trust their folders](#import-your-data-on-the-new-device) before you import.
* Skills you saved, plugins you uploaded, and scheduled tasks. [Turn on the ones you want](#turn-on-imported-plugins-skills-and-scheduled-tasks).
* Local MCP servers that you added, if your organization allows them. [Enter the values of their environment variables again](#set-up-imported-local-mcp-servers).
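
To check whether a project's folder meets the two conditions for its files to move, you can test its location and count its contents. This sketch counts every file and folder that it finds, including hidden files and symbolic links. The function name is hypothetical.

```python
import os
from pathlib import Path

MAX_ENTRIES = 10_000


def project_files_move(folder: Path, projects: Path, limit: int = MAX_ENTRIES) -> bool:
    """True if folder is directly inside projects and is within the limit."""
    if not folder.is_dir() or folder.resolve().parent != projects.resolve():
        return False
    count = 0
    for _, dirs, files in os.walk(folder):
        # Count every entry that os.walk finds.
        count += len(dirs) + len(files)
        if count > limit:
            return False
    return True
```

With the default location, pass `Path.home() / "Claude" / "Projects"` as `projects`.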

**Doesn't move:**

* Other folders that your projects, tasks, and scheduled tasks in the Claude tab use. Copy them yourself, then choose them again, or ask your administrator to [copy your data](#copy-the-data-to-the-new-device).
* Your **Instructions for Claude** (**Settings > Your Claude**). Copy the text to the new device yourself. Before Claude Desktop 19.9903.0, the old device has the text under **Instructions for Claude** (**Settings > Appearance**) and **Global instructions** (**Settings > Cowork**).
* Live artifacts (interactive pages). To move them, ask your administrator to [copy your data](#copy-the-data-to-the-new-device).
* Design systems that you added on the computer. Copy their folders and [add them again](/docs/third-party/claude-desktop/design-and-slides#add-a-design-system-on-one-computer). The folders don't hold the [changes that Claude made](/docs/third-party/claude-desktop/design-and-slides#ask-claude-to-change-a-design-system) to a design system after you added it.
* Sign-ins, saved API keys, connectors, and tool permissions such as **Always allow** and **Blocked**
* Desktop extensions, other plugins and marketplaces, plugin settings, other app preferences such as language, theme, and notifications, environment variables for Code sessions, and the values of environment variables for the local MCP servers that you added
* Plugins that you uploaded in the **Code** tab on a version before 4.23118.0. Upload them again on the new device.
* Files that you attached to Code sessions. Attach them again on the new device.
* On Windows, Code sessions and Code scheduled tasks whose folder is on a mapped network drive
* Code sessions on an [SSH host](/docs/third-party/claude-desktop/ssh-remote-sessions) or in Windows Subsystem for Linux (WSL). The zip file can hold copies of their conversations. If the import brings a copy, that copy is a session on the new device and isn't connected to the host or to WSL. If your organization uses Amazon Bedrock, see [Resume a session that is saved on the host](/docs/third-party/claude-desktop/ssh-bedrock#resume-a-session-that-is-saved-on-the-host) to continue an SSH session on the new device.
* Claude Code sessions that you started in a terminal, and Claude Code's own settings and plugins

## Problems when you move to another device

If a move goes wrong, find the message or the problem that you see.

### Export problems

> [accordion] Settings has no Import & export page, or the page has no Export… button
>
> Ask your administrator to [turn on export and import](#turn-on-export-and-import).

> [accordion] This export is over the import limit of 20 GB or 5,000,000 files
>
> If the dialog offers **Shorten date range**, click it, select a shorter range, and click **Export**. If it doesn't, delete sessions from the last 30 days that you no longer need and export again. Deleting a chat also deletes the live artifacts, designs, and slide decks made in that chat. Before you delete a chat, save a copy of each live artifact, design, or deck that you need on the old device, as described in step 2 of [Get files that an earlier export left out](#get-files-that-an-earlier-export-left-out).
>
> To move all your sessions, ask your administrator to [copy your data](#copy-the-data-to-the-new-device).

> [accordion] The export stopped before it finished, and no file was saved
>
> Click **Try again**. If it stops again, ask your administrator to [copy your data](#copy-the-data-to-the-new-device).

> [accordion] The export's last screen lists items that you need
>
> * On Windows, close other programs and export again, because the export can leave out a file that another program has open.
> * If the old device runs a version before 6.6395.0, update it and export again, because earlier versions have a [100 MB limit](#what-a-claude-desktop-export-moves) on some files.
> * If a design or slide deck is listed and you chose **Last 30 days** or **Last 90 days**, export again with **Everything**.
>
> If the items are still listed, ask your administrator to [copy your data](#copy-the-data-to-the-new-device).

> [accordion] The export's last screen lists Code sessions resumed from an SSH host
>
> Each of these sessions continues a conversation that you selected with `/resume`. An export doesn't move these sessions, but their conversations are saved on the SSH host. To continue one of these sessions on the new device, see [Resume a session that is saved on the host](/docs/third-party/claude-desktop/ssh-bedrock#resume-a-session-that-is-saved-on-the-host). Your other sessions on an SSH host [don't move](#what-a-claude-desktop-export-moves) either.

> [accordion] The export's last screen lists other items, and a project's folder has symbolic links
>
> An export doesn't move symbolic links. Copy the files that the links point to onto the new device yourself.
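
To find the files that you need to copy yourself, list each symbolic link in the project's folder with its target. A minimal read-only sketch follows, with a hypothetical function name.

```python
import os
from pathlib import Path


def link_targets(folder: Path) -> dict[str, str]:
    """Map each link's path inside folder to the real path that it points to."""
    links = {}
    # os.walk lists links to folders but doesn't follow them by default.
    for root, dirs, files in os.walk(folder):
        for name in dirs + files:
            path = Path(root, name)
            if path.is_symlink():
                links[str(path.relative_to(folder))] = os.path.realpath(path)
    return links
```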

### Import errors

* **Couldn’t read that file. Choose a different zip.** On Windows, if you chose the file from a network path such as `\\server\share`, copy the file to a local folder on the new device, or choose it from a mapped network drive such as `Z:\`. Otherwise, copy the file from the old device again, or export again.
* **That export was made in another organization. Choose an export made in this organization.** Ask your administrator to check that both devices are in the same organization.
* **Couldn’t unpack this export**, with the code `UNPACK_FOLDER_BLOCKED` under the message. Wait a moment, then choose the file again. If the message comes back, ask your administrator to [fix the `UNPACK_FOLDER_BLOCKED` error](#fix-the-unpack_folder_blocked-error).
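
For **Couldn’t read that file**, two checks can help you choose between copying the file again and exporting again. If the checksums on the two devices differ, the copy is damaged. If they match and the zip test fails, the export file itself is damaged. This sketch assumes that the export is a standard zip file, and its function names are hypothetical.

```python
import hashlib
import zipfile
import zlib
from pathlib import Path
from typing import Optional


def sha256(path: Path) -> str:
    """Hash the file in 1 MiB chunks so that a large export fits in memory."""
    digest = hashlib.sha256()
    with path.open("rb") as file:
        while chunk := file.read(1024 * 1024):
            digest.update(chunk)
    return digest.hexdigest()


def zip_problem(path: Path) -> Optional[str]:
    """Return a description of the first problem, or None if every entry reads."""
    try:
        # Assumption: the export is a standard zip file.
        with zipfile.ZipFile(path) as archive:
            damaged = archive.testzip()  # Name of the first bad entry, or None.
    except (zipfile.BadZipFile, zlib.error, EOFError) as error:
        return f"unreadable zip: {error}"
    return f"damaged entry: {damaged}" if damaged else None
```

A file that passes both checks can still fail to import for another reason, such as a network path on Windows.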

### Fix the `UNPACK_FOLDER_BLOCKED` error

When a user chooses an export file to import, Claude Desktop unzips the file into the `import-bundles` folder of the user's [application-data directory](/docs/third-party/claude-desktop/data-storage#where-data-lives). If the app can't use that folder, for example because the user's account can't open it, the import wizard shows **Couldn’t unpack this export** with the code `UNPACK_FOLDER_BLOCKED`. As an administrator, take these steps on the user's device:

1. Have the user quit Claude Desktop. Closing its window can leave the app running.
2. Delete `import-bundles`, whether it's a folder, a file, or a link. If it's a link, delete only the link, not what it points to. The `import-bundles` folder holds only unzipped copies of export files. The export files themselves stay where the user saved them.
3. Have the user open Claude Desktop and import the same export file. The app creates the folder again.
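
In step 2, check for a link before you check for a folder, because a link to a folder also looks like a folder. The following sketch assumes that you pass in the path of the application-data directory and that a Windows junction counts as a link. The function name is hypothetical.

```python
import os
import shutil
from pathlib import Path


def remove_import_bundles(app_data: Path) -> str:
    """Delete import-bundles and return what kind of item it was."""
    target = app_data / "import-bundles"
    # os.path.isjunction needs Python 3.12 or later.
    is_junction = getattr(os.path, "isjunction", lambda path: False)
    # Assumption: treat a Windows junction as a link.
    if target.is_symlink() or is_junction(target):
        target.unlink()  # Removes the link and leaves what it points to.
        return "link"
    if target.is_dir():
        shutil.rmtree(target)
        return "folder"
    if target.exists():
        target.unlink()
        return "file"
    return "nothing"
```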

If the message comes back, send the code and a [diagnostic report](/docs/third-party/claude-desktop/installation-troubleshooting#generate-a-diagnostic-report) to your Anthropic representative.

### Data is missing after an import

First check that the missing item is one that [an export moves](#what-a-claude-desktop-export-moves).

> [accordion] Only your sessions were imported
>
> These steps also apply if the import's last screen shows **Memory and project files weren’t imported**, **Memory, project files, designs, and slide decks weren’t imported**, or **Memory, project files, and artifacts weren’t imported**.
>
> If you imported a zip file, import the same file again. On the **Review** step, click **Import** even if it shows **Nothing new to import**. Then click **Import as my own** when Claude Desktop asks. If it doesn't ask, or you can't click **Continue** on the step before **Review**, update both devices to Claude Desktop 4.23118.0 or later and export again.
>
> If you imported a folder, this is expected. [A folder doesn't bring memory or project files](/docs/third-party/claude-desktop/import#step-2-local-tasks-and-code-sessions).

> [accordion] Chats or tasks are missing their attached files, and the new device had little free disk space
>
> Claude Desktop 5.11492.0 and later don't copy an attached file if free disk space would fall below 512 MB during the import. Until the import ends, the unzipped export also takes up space on the same disk.
>
> Free up disk space, then import the same file again and click **Import as my own**. The import adds a second copy of each of those sessions, with its attached files, and the first copy stays.
>
> Keep both imports under **Import history** in **Settings > Import & export**. **Remove** next to the first import deletes every session that it brought, not only the copies without files. **Remove** next to the newer import deletes the copies that have the files.
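
To estimate how much disk space to free up, add the unzipped export, the imported copy, and the 512 MB reserve. This is a rough estimate. It assumes that the imported data is about as large as the unzipped export and that 1 MB is 1024 × 1024 bytes. The function names are hypothetical.

```python
import shutil
import zipfile
from pathlib import Path

RESERVE = 512 * 1024 * 1024  # Assumption: binary megabytes.


def space_needed(export: Path) -> int:
    """Estimate the free bytes that an import needs."""
    with zipfile.ZipFile(export) as archive:
        # file_size is the uncompressed size of each entry.
        unzipped = sum(entry.file_size for entry in archive.infolist())
    # Assumption: one unzipped copy plus one imported copy of about the same size.
    return 2 * unzipped + RESERVE


def has_room(export: Path, app_data: Path) -> bool:
    """Compare the estimate with the free space on the disk that holds app_data."""
    return shutil.disk_usage(app_data).free >= space_needed(export)
```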

> [accordion] A Code session is missing
>
> A session that ran on an SSH host or in WSL [doesn't move](#what-a-claude-desktop-export-moves). Otherwise, first [copy and trust its folder](#import-your-data-on-the-new-device), then import the same file again and click **Import as my own**. On the last screen, Claude Desktop 5.1231.0 and later list the folders that you still need to copy and trust, under **Folders with Code sessions not imported yet**.
>
> If the last screen lists the folder under **Folders with Code sessions that can’t be imported**, or on Windows the folder is on a mapped network drive, the session doesn't move. A Code session that you started without choosing a folder doesn't move either, and the last screen doesn't list a folder for that session. Ask your administrator to [copy your data](#copy-the-data-to-the-new-device).

> [accordion] Folders with Code sessions on an SSH host or in WSL that weren’t imported
>
> These sessions [don't move](#what-a-claude-desktop-export-moves). They stay on the old device, where you can still open them. An SSH session's conversation is also saved on the host.

> [accordion] A Code scheduled task is missing
>
> On Windows, if its folder is on a mapped network drive, it doesn't move. Ask your administrator to [copy your data](#copy-the-data-to-the-new-device), or create the task again. Otherwise, [copy its folder and trust it](#import-your-data-on-the-new-device), then import the file again. If the task is still missing, create it again.

> [accordion] A chat or task is missing attached files or output files, and the export is from a version before 6.6395.0
>
> Those versions can leave out these files. [Get the files with a new export](#get-files-that-an-earlier-export-left-out).

> [accordion] A project is missing files or folders, and the export is from a version before 6.28899.2
>
> Those versions can leave out some of a project's files. What to do depends on whether you merged the project into another project:
>
> * **You didn't merge the project**: update the old device and [export again](#export-your-data-from-the-old-device). If a chat or task is missing files too, [delete it on the new device before you import](#get-files-that-an-earlier-export-left-out). Then import the new file on the new device. On the **Review** step, click **Import** even if it shows **Nothing new to import**, then click **Import as my own**. The import adds the missing files to the project's folder.
> * **You merged the project**: a later import doesn't bring its files, so copy the project's folder from the old device yourself. To find the folder, go to **Settings > Desktop app** on the old device and read the path under **Storage folder**. Before Claude Desktop 19.9903.0, the path is under **Cowork files** in **Settings > Cowork**. By default, the project's folder is in the **Projects** folder there. Don't let the copy replace a folder with the same name on the new device. Then [add the copied folder](/docs/third-party/claude-desktop/import#if-a-project-already-exists) to the project that you merged it into.

> [accordion] A Code session that was imported before the move is missing, and the export is from a version before 7.37095.0
>
> An export from a version before 7.37095.0 leaves out a Code session that the [import wizard](/docs/third-party/claude-desktop/import#open-the-import-wizard) or the [automatic copy](/docs/third-party/claude-desktop/import#automatic-import-of-earlier-third-party-sessions) added, unless you [sent a message in it](/docs/third-party/claude-desktop/import#continue-an-imported-conversation) afterward. The export's last screen doesn't list the session. Update the old device to 7.37095.0 or later and export again, with a date range that covers the session. Then [import the new file](#import-your-data-on-the-new-device).
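
To see which of these version-specific gaps can affect an export, compare the version that made it with the three versions above. This minimal sketch assumes that versions are dot-separated numbers that compare part by part. The helper names are hypothetical.

```python
def parse_version(text: str) -> tuple:
    """Hypothetical helper: turn "6.6395.0" into (6, 6395, 0)."""
    # Assumption: every part of the version is a whole number.
    return tuple(int(part) for part in text.split("."))


# Exports from a version before each of these can leave out the listed data.
GAPS_BEFORE = [
    ("6.6395.0", "attached or output files of chats and tasks"),
    ("6.28899.2", "project files or folders"),
    ("7.37095.0", "Code sessions imported before the move"),
]


def possible_gaps(export_version: str) -> list:
    """Hypothetical helper: list what an export from this version can leave out."""
    current = parse_version(export_version)
    return [gap for cutoff, gap in GAPS_BEFORE if current < parse_version(cutoff)]


# "6.10000.0" is a made-up version used only for illustration.
for gap in possible_gaps("6.10000.0"):
    print(gap)
# project files or folders
# Code sessions imported before the move
```

The sketch compares numbers instead of text because, as text, `6.6395.0` sorts after `6.28899.2`.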

### Get files that an earlier export left out

Use these steps only if an earlier [Claude Desktop export](#move-data-with-an-export) left out the attached files or output files of chats or tasks. If the new device had little free disk space, [import the same file again](#data-is-missing-after-an-import) instead. To get a project's files, see [Data is missing after an import](#data-is-missing-after-an-import).

A later import doesn't add files to a session that's already on the new device. To get the files, make a new export. Then, on the new device, delete the sessions that are missing files. Importing the new file brings those sessions back with their files. If many sessions are missing files, read [Remove the whole earlier import instead](#remove-the-whole-earlier-import-instead) before you export.
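
A toy model shows why you delete a session before you import. It isn't how Claude Desktop is implemented: it models only the rule that an import doesn't add files to a session that already exists. The function, session name, and file name are hypothetical.

```python
def import_sessions(device: dict, export: dict) -> dict:
    """Toy model: add each exported session only if the device doesn't have it."""
    result = dict(device)
    for session, files in export.items():
        # setdefault keeps the existing entry, so its file list doesn't change.
        result.setdefault(session, files)
    return result


# Hypothetical data: each session name maps to its list of files.
new_device = {"chat-a": []}
new_export = {"chat-a": ["report.pdf"]}

print(import_sessions(new_device, new_export))  # {'chat-a': []}

del new_device["chat-a"]  # Delete the session that's missing files.
print(import_sessions(new_device, new_export))  # {'chat-a': ['report.pdf']}
```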

1. Update both devices to Claude Desktop 6.6395.0 or later. Then [export again](#export-your-data-from-the-old-device) on the old device. Select a date range that covers the sessions that are missing files. If the export's last screen lists items that you need, stop here and see [Export problems](#export-problems).
2. Save the work that you need, then delete the sessions that are missing files. Deleting a chat or task deletes anything that you added to it since the import. Deleting a chat also deletes the live artifacts, [designs, and slide decks](/docs/third-party/claude-desktop/design-and-slides) made in that chat, and importing the new file doesn't bring back what you made or changed on the new device.

   First, on the new device, save a copy of each live artifact, design, or deck that you need. [Export a design or deck to a file](/docs/third-party/claude-desktop/design-and-slides#use-design-and-slides). For a live artifact, open it, click **⋯**, select **Export**, and click **PDF**. Before Claude Desktop 20.3155.0, click **⋯**, and then click **Download as PDF**. The PDF shows the page as it looks now and isn't interactive.

   Open each copy to check that it has what you need. Then delete each chat or task that's missing files.
3. [Import the new file](#import-your-data-on-the-new-device) and click **Import as my own**. With Claude Desktop 18.19841.0 or later on both devices, importing the new file brings the designs and decks that are in that file, as they were on the old device when you exported.

These steps don't delete your other sessions, your projects, or your scheduled tasks.
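
Steps 1 and 3 each name a version that both devices need, so the device with the earlier version decides the result. This minimal sketch checks that before you delete anything. It assumes dot-separated numeric versions, and the function name and result keys are hypothetical.

```python
def check_devices(old_version: str, new_version: str) -> dict:
    """Hypothetical helper: check both devices against steps 1 and 3."""
    # Assumption: versions are whole numbers separated by dots.
    versions = [tuple(int(p) for p in v.split(".")) for v in (old_version, new_version)]
    earliest = min(versions)  # Both devices must meet each minimum.
    return {
        "ready_to_export_again": earliest >= (6, 6395, 0),      # Step 1
        "designs_and_decks_import": earliest >= (18, 19841, 0),  # Step 3
    }


print(check_devices("7.37095.0", "20.3155.0"))
# {'ready_to_export_again': True, 'designs_and_decks_import': False}
```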

> [accordion] Remove the whole earlier import instead
>
> If many sessions are missing files, you can remove the whole earlier import. This replaces step 2 of [Get files that an earlier export left out](#get-files-that-an-earlier-export-left-out).
>
> **Remove** can't be undone. It deletes more than the sessions with missing files:
>
> * All the sessions that the earlier import brought, and anything that you added to those sessions since.
> * The projects that the earlier import made. Their folders stay on the computer, and sessions that you started in these projects stay in the app. In Claude Desktop 20.24353.0 or later, **Remove** deletes a project's memory notes with the project, and keeps a project in which you started a session. In earlier versions, a session that you started no longer belongs to a project.
> * The designs and slide decks that the earlier import brought, with your changes to them.
>
> Scheduled tasks stay, but a scheduled task in the Claude tab that belonged to one of those projects no longer has a project, even after the new import. Other imported data, such as memory that doesn't belong to a project, stays. In Claude Desktop 20.24353.0 or later, notes in the deleted projects' memory that aren't in the new file are lost. In earlier versions, those notes stay on the computer without showing in the app, and your administrator can restore them.
>
> In step 1, select a date range that covers every session that you want to keep. A session that isn't in the new file doesn't come back. Instead of step 2, go to **Settings > Import & export** on the new device. Under **Import history**, click **Remove** next to the earlier import. Then do step 3.

### Data is missing after a copy

If chats, tasks, Code sessions, or projects are missing after you [copy a user's data](#copy-the-data-to-the-new-device), check that:

* The user owns the copied files. If the user doesn't, repeat step 4 of the copy. On Windows, if the user's account has no access to the application-data directory, the app shows **Claude Desktop failed to launch**.
* The [`ant-did`](/docs/third-party/claude-desktop/data-storage#identity) file in the application-data directory has the same contents as on the old device. If it doesn't, start the copy again from step 1.
* With MDM, both devices' managed configurations set the same `deploymentOrganizationUuid`, or neither sets it
* With the Enterprise Admin Console, the account menu at the bottom of the sidebar shows the same organization as on the old device. If it shows another organization, look for a managed profile that [keeps the device off the admin console](/docs/third-party/claude-desktop/admin-console-sign-in#keep-a-device-on-its-managed-profile). If you find one, remove it, then have the user relaunch Claude Desktop and sign in if the app asks. If you don't find one, have the user choose your organization from the account menu and sign in if the app asks.
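
The first three checks can be scripted. This is a minimal sketch with hypothetical function names. It assumes that you pass the application-data directory as a path and that you've already read each managed configuration into a dictionary. The ownership check applies to macOS and Linux only, because it relies on numeric user IDs.

```python
import hashlib
from pathlib import Path


def paths_not_owned_by(app_data: Path, uid: int) -> list:
    """Hypothetical helper (macOS and Linux): list paths that uid doesn't own."""
    paths = [app_data, *app_data.rglob("*")]
    # lstat reads the owner of a symbolic link itself, not of its target.
    return [path for path in paths if path.lstat().st_uid != uid]


def ant_did_digest(app_data: Path) -> str:
    """Hypothetical helper: hash ant-did so that you can compare two devices."""
    return hashlib.sha256((app_data / "ant-did").read_bytes()).hexdigest()


def same_organization(old_config: dict, new_config: dict) -> bool:
    """Hypothetical helper: True if both set the same value or neither sets it."""
    # Assumption: each managed configuration is already loaded as a dictionary.
    key = "deploymentOrganizationUuid"
    return old_config.get(key) == new_config.get(key)
```

Run `ant_did_digest` on each device and compare the two results. Different results mean that the files have different contents.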