# Network proxy
Source: https://claude.com/docs/third-party/claude-desktop/network-proxy

How Claude Desktop on 3P and the Claude Code engine it runs use your network proxy: the default behavior, pinning a proxy from managed configuration, what is and is not routed through it, and how to troubleshoot.

Claude Desktop on 3P works behind a corporate HTTP proxy without extra configuration in most environments. Check whether your network needs any of this setup:

* **To use a different proxy from the one in the OS settings**: [pin a proxy from managed configuration](#pin-a-proxy-from-managed-configuration)
* **If your proxy inspects TLS traffic**: [have devices trust its certificate](#tls-intercepting-proxies)
* **If your proxy asks for a username and password**: [run a local forwarding proxy](#proxy-limits-for-the-agent)

Three parts of the product make most of its network connections, and they do not all resolve the proxy the same way:

* **The app**: the Claude Desktop window itself, including sign-in, the connection test, Web Fetch in the Claude tab, remote managed MCP servers, and sync of the plugin marketplaces you configure.
* **The agent**: the Claude Code engine the app runs for every session in the Claude and Code tabs. It sends inference requests and makes its own remote MCP connections, for example to [a server that a marketplace plugin or a user-added plugin bundles](/docs/third-party/claude-desktop/plugin-mcp-servers). In Code sessions, it also makes its own web fetches and plugin installs.
* **The sandboxed shell**: the isolated environment where commands the agent runs in a task (`curl`, `pip`, `npm`, and so on) execute.

With [Unified Claude](/docs/third-party/claude-desktop/unified-claude) on, a task started from the home screen runs its commands in the sandboxed shell.

## Default behavior

With no proxy-related configuration, the app follows the operating system's proxy settings, including a PAC (proxy auto-configuration) script or automatic proxy detection if the OS is set up that way. PAC rules are evaluated per request, so different hosts can go to different proxies or connect directly, exactly as the script says.

The agent does not read the OS settings itself. When a session starts, the app asks the OS which proxy applies to your inference endpoint (your gateway URL, or the provider endpoint for Google Cloud's Agent Platform, Amazon Bedrock, and Microsoft Foundry):

* **The OS answers with a proxy**: the app hands that one proxy to the agent as `HTTPS_PROXY` and `HTTP_PROXY`, with `NO_PROXY` set to `localhost,127.0.0.1,::1,.local`. The agent then [uses that proxy for its own traffic](#the-agent-uses-one-proxy).
* **The OS answers with a direct connection**: the agent gets no proxy variables and connects directly, unless the OS has [named an `http://` or `https://` proxy for that endpoint since Claude Desktop started](#new-sessions-keep-using-a-proxy-after-the-device-leaves-its-network).
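
To approximate the agent's route from a terminal, you can run a command with the same three variables. This is a minimal sketch: the `with_agent_proxy` helper and the gateway URL are hypothetical, and `curl` only approximates how the agent reads these variables.

```bash theme={null}
# Hypothetical helper: run a command with the proxy variables the agent receives.
# Lowercase variants are removed first so they can't override the uppercase ones.
with_agent_proxy() {
  proxy_url=$1
  shift
  env -u https_proxy -u http_proxy -u no_proxy \
    HTTPS_PROXY="$proxy_url" HTTP_PROXY="$proxy_url" \
    NO_PROXY="localhost,127.0.0.1,::1,.local" "$@"
}

# Example with a hypothetical gateway URL; prints the HTTP status code:
# with_agent_proxy http://proxy.example.com:8080 \
#   curl -sS -o /dev/null -w '%{http_code}\n' https://gateway.example.com/
```

Test with an `https://` URL, because `curl` ignores the uppercase `HTTP_PROXY` variable for plain `http://` requests.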

On macOS and Windows, the sandboxed shell also follows the OS proxy settings, including a PAC script, which the sandbox evaluates per request itself. On Windows, the shell follows only the user's own proxy settings. If a policy sets the proxy for the whole PC, [pin the proxy](#pin-a-proxy-from-managed-configuration) so that the shell uses it. On Linux, no proxy settings reach the sandboxed shell, and its commands connect directly.

### Proxy limits for the agent

A few limits apply to the agent regardless of how the proxy is chosen:

* **SOCKS**: only `http://` and `https://` proxies are handed to the agent. If the OS or PAC answer is a SOCKS proxy, the app skips it, and the agent connects directly or through the last `http://` or `https://` proxy named for the inference endpoint since Claude Desktop started.
* **A local Code session can run with no proxy**: the session connects directly to every host when three conditions hold together: a PAC script answers with one proxy and `DIRECT` for both the inference endpoint and an ordinary website, that proxy accepts no connection, and the inference endpoint accepts a direct connection. That includes hosts that the script sends only through the proxy. To keep Code sessions behind the proxy, leave `DIRECT` out of the script's answer for the inference endpoint.
* **No interactive proxy sign-in**: if your proxy requires a username and password, the app, the agent, and the built-in GitHub connector's server can't prompt for them, so requests fail. The connector's server gets the proxy's address and no credential, so a proxy that signs devices in with NTLM or Kerberos refuses it too. On the device, run a local forwarding proxy that authenticates to your proxy (for example, Cntlm or Px), and point the OS proxy settings or the `egressProxyUrl` key at that local proxy.
* **TLS interception**: see [TLS-intercepting proxies](#tls-intercepting-proxies).
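
The SOCKS rule can be modeled as a small function that takes a PAC answer and the last proxy named for the endpoint. This is a rough sketch, not the app's logic: the `pick_agent_proxy` name is hypothetical.

```bash theme={null}
# Hypothetical model: $1 is a PAC answer, $2 is the last http(s) proxy named (may be empty).
pick_agent_proxy() {
  # SOCKS entries are skipped.
  found=$(printf '%s\n' "$1" | tr ';' '\n' | awk '
    $1 == "PROXY"  { print "http://" $2; exit }
    $1 == "HTTPS"  { print "https://" $2; exit }')
  # Fall back to the last known proxy, then to a direct connection.
  echo "${found:-${2:-DIRECT}}"
}

pick_agent_proxy "SOCKS5 socks.example.com:1080; PROXY proxy.example.com:8080" ""
# prints http://proxy.example.com:8080
pick_agent_proxy "SOCKS5 socks.example.com:1080" ""
# prints DIRECT
```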

### PAC script for the sandboxed shell

On macOS and Windows, the sandboxed shell works from its own copy of the PAC script, which the app downloads from the address in the OS proxy settings when the sandbox starts. Without a copy, the shell's commands connect directly, or through a proxy server that the OS proxy settings also name.

* **PAC script address on macOS.** macOS refuses the download of the sandboxed shell's copy from a plain `http://` address such as `http://pac.example.com/proxy.pac`. The app and the agent are then still proxied as the script directs, and the sandboxed shell gets no copy. macOS accepts plain `http://` only when the host is a name with no dot in it, a `.local` name, a loopback address, or a private-network IPv4 address such as `10.0.0.5`. Serve the script over `https://`.
* **Failed downloads.** The download can fail when the sandbox starts, for example right after a VPN change. A response that isn't a PAC script, such as a sign-in page, counts as a failed download. For the address in the OS proxy settings, the app retries for about a minute and then again when new commands start in the sandbox. When a retry succeeds, commands that start afterward use the script without an app restart. A failed download leaves in place a script the shell already has from the same address.
* **Host names with no dot.** Inside the sandbox, a host name with no dot in it is looked up under the device's DNS search domains when the name alone doesn't resolve. One example is a proxy that the PAC script names as `proxy-server`. A name with a dot in it is looked up as written.
* **Rules that test the device's address.** Inside the sandbox, in the OS's PAC script or a [pinned one](#pin-a-proxy-from-managed-configuration), `myIpAddress()` returns the sandbox's internal address, not the device's, so a script that chooses a proxy by client subnet can give the shell a different answer than it gives the device.
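
Before you roll out a PAC address, you can screen it against the macOS rule for plain `http://` addresses. This sketch uses a hypothetical `macos_accepts_pac_url` function and assumes that "private-network IPv4 address" means the RFC 1918 ranges.

```bash theme={null}
# Hypothetical check: prints "yes" if macOS should allow the sandbox's PAC download.
macos_accepts_pac_url() {
  case "$1" in
    https://*) echo yes; return ;;
    http://*) ;;
    *) echo no; return ;;
  esac

  host=${1#http://}   # drop the scheme
  host=${host%%/*}    # drop the path
  case "$host" in
    \[::1\]|\[::1\]:*) echo yes; return ;;  # IPv6 loopback
    \[*) echo no; return ;;                 # any other IPv6 literal
  esac
  host=${host%%:*}    # drop the port

  # Loopback, plus the RFC 1918 ranges (assumption).
  ipv4='^(127|10)(\.[0-9]{1,3}){3}$|^192\.168(\.[0-9]{1,3}){2}$|^172\.(1[6-9]|2[0-9]|3[01])(\.[0-9]{1,3}){2}$'
  if printf '%s\n' "$host" | grep -Eq "$ipv4"; then
    echo yes
    return
  fi

  case "$host" in
    *.local) echo yes ;;
    *.*) echo no ;;    # a dotted name needs https://
    *) echo yes ;;     # a name with no dot
  esac
}

macos_accepts_pac_url http://pac.example.com/proxy.pac   # prints no
macos_accepts_pac_url http://10.0.0.5/proxy.pac          # prints yes
```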

## Pin a proxy from managed configuration

> [!NOTE]
>
> Pinning requires Claude Desktop 1.44121.1 or later. Earlier releases ignore the `egressProxyUrl` and `egressProxyPacUrl` keys and keep following the OS proxy settings.

If you want the app, the agent, and (on macOS and Windows) the sandboxed shell to use a specific proxy regardless of what the device's OS settings say, set one of two managed configuration keys:

| Key | Value | Effect |
| - | - | - |
| `egressProxyUrl` | An `http://` or `https://` proxy URL, for example `http://proxy.example.com:8080` | The app sends its traffic through this proxy, and the agent receives it as `HTTPS_PROXY` and `HTTP_PROXY` in every session on the device. On macOS and Windows, commands in the sandboxed shell receive the same variables. Loopback and `.local` hosts still connect directly. |
| `egressProxyPacUrl` | An `http://` or `https://` URL to a PAC script, for example `http://wpad.example.com/proxy.pac` | The app evaluates the script per request. The agent receives the single proxy the script returns for your inference endpoint. On macOS and Windows, the sandboxed shell is handed a copy of the script when the sandbox starts and evaluates it per request itself. If both keys are set, this one wins. |

Add the key to the configuration that you [deploy with MDM](/docs/third-party/claude-desktop/mdm), then quit and reopen Claude Desktop, which reads both keys once at launch:

> [tab] macOS
>
> Add the key to the `com.anthropic.claudefordesktop` payload of your configuration profile:
>
> ```xml theme={null}
> <key>egressProxyUrl</key>
> <string>http://proxy.example.com:8080</string>
> ```

> [tab] Windows
>
> Add a `REG_SZ` value named `egressProxyUrl` under `HKLM\SOFTWARE\Policies\Claude`, or under `HKCU\SOFTWARE\Policies\Claude` if the rest of your registry policy is there. The app [ignores `HKCU` policy when machine policy is present](/docs/third-party/claude-desktop/mdm#4-deploy-the-configuration).

> [tab] Linux
>
> Add the key alongside your other settings. A local configuration file on any platform takes the same JSON:
>
> ```json /etc/claude-desktop/managed-settings.json theme={null}
> {
>   "egressProxyUrl": "http://proxy.example.com:8080"
> }
> ```

Then [confirm which proxy is in effect](#confirm-which-proxy-is-in-effect).

### Requirements for a pinned proxy

Neither key accepts a SOCKS URL or a URL with embedded credentials (`user:password@`).

If you point `egressProxyUrl` at a local forwarding proxy on the device, write the proxy's address as `http://127.0.0.1:<port>`. An `https://` loopback proxy cannot pass TLS verification from inside the sandboxed shell, so the shell's commands fail to connect. The app logs a warning at sandbox start when it sees that combination.
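
You can screen a value against these requirements before you deploy it. The `check_egress_proxy_url` function and its messages are hypothetical, and the sketch covers only the rules stated on this page, not everything the app may validate.

```bash theme={null}
# Hypothetical pre-deployment check for an egressProxyUrl value.
check_egress_proxy_url() {
  case "$1" in
    http://*|https://*) ;;
    *) echo "rejected: scheme must be http or https"; return ;;
  esac

  authority=${1#*://}          # drop the scheme
  authority=${authority%%/*}   # keep only [user:password@]host[:port]
  case "$authority" in
    *@*) echo "rejected: embedded credentials"; return ;;
  esac

  case "$1" in
    https://127.*|https://localhost|https://localhost[:/]*|https://\[::1\]*)
      echo "warning: use http:// for a loopback proxy" ;;
    *) echo ok ;;
  esac
}

check_egress_proxy_url http://proxy.example.com:8080   # prints ok
```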

The app reads `egressProxyUrl` and `egressProxyPacUrl` only from an MDM profile, registry policy, or local configuration file, and ignores them in a bootstrap server's response. When an MDM profile or registry policy sets either key, the app ignores both keys in a local configuration file. Setting some other keys in the profile, such as `disableAutoUpdates`, has the same effect; [Update keys and managed precedence](/docs/third-party/claude-desktop/mdm#update-keys-and-managed-precedence) lists them.

### When a pinned proxy fails

Plan for these behaviors:

* If the address in `egressProxyUrl` doesn't start with `http://` or `https://`, or includes a username and password, the app ignores the key and follows the OS proxy settings.
* If the proxy in `egressProxyUrl` is unreachable, requests fail. The app does not fall back to a direct connection.
* In Claude Desktop 20.24353.0 or later, if a pinned PAC script takes more than 2 seconds to answer, new sessions use a proxy that the script named earlier for your inference endpoint. If that proxy blocks the endpoint, requests fail. A session connects directly if it starts before the script has named a proxy. A session can also connect directly when the script allows `DIRECT` and the proxy accepts no connection.
* If a pinned PAC script sends one of the [local Microsoft 365 connector's hosts](/docs/third-party/claude-desktop/connectors-m365-local#set-up-the-local-connector) to a proxy that blocks the host or requires a sign-in, the connector's requests to that host can fail. Users then can't sign in to the connector, or Claude can't read some files. Allow the host at the proxy without a sign-in. If your firewall allows direct connections to Microsoft, you can instead have the script return `DIRECT` for that host and for the Microsoft Graph host, then restart Claude Desktop.
* If a pinned PAC script cannot be downloaded, the app connects directly and the agent gets no proxy. The sandboxed shell gets its own copy of the script through a separate download when the sandbox starts. If that download fails or returns something other than a PAC script, such as a sign-in page, the shell connects directly. The download isn't tried again until the sandbox next starts, so quit and reopen Claude Desktop on the affected device once the script is reachable. Combine the key with network-layer egress rules if a silent fallback to direct is not acceptable.
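
Because a failed PAC download leads to direct connections, it can help to check the address from an affected device. This sketch uses a hypothetical `check_pac_url` function. It treats any response that contains `FindProxyForURL` as a PAC script, which may differ from the app's own test.

```bash theme={null}
# Hypothetical check: download a PAC address and classify the response.
check_pac_url() {
  if ! body=$(curl --fail --silent --show-error --max-time 10 "$1"); then
    echo "download failed"
    return
  fi
  # Assumption: every valid PAC script defines FindProxyForURL; a sign-in page doesn't.
  case "$body" in
    *FindProxyForURL*) echo "PAC script" ;;
    *) echo "not a PAC script" ;;
  esac
}

# Example:
# check_pac_url http://wpad.example.com/proxy.pac
```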

## What is and is not routed

"The pinned key" means `egressProxyUrl` or `egressProxyPacUrl`, described under [Pin a proxy from managed configuration](#pin-a-proxy-from-managed-configuration). "App proxy" means the proxy from the pinned key if one is set, and otherwise the proxy from the OS proxy settings, with PAC rules applied per request.

| Traffic | Proxy it follows |
| - | - |
| App window, in-app sign-in, connection test, model list | App proxy |
| Inference requests from sessions in the Claude and Code tabs | The single proxy resolved for the inference endpoint (from the pinned key or the OS), or Claude Code managed settings if deployed |
| Agent web fetch, plugin installs, and the agent's own remote MCP connections in Code sessions | Same single proxy as inference |
| Git fetches and pushes over HTTP or HTTPS that the app itself makes for local Code sessions | In Claude Desktop 20.24353.0 or later, the pinned key if one is set. [Claude Code managed settings](#interaction-with-claude-code-managed-settings) take precedence over the pinned key. |
| The agent in a Code session in Windows Subsystem for Linux (WSL) | In Claude Desktop 20.24353.0 or later, the pinned key if one is set, unless the WSL distribution has a proxy setting of its own or the pinned proxy is at a loopback address. If your proxy intercepts TLS, install its root certificate in the distribution. |
| The agent's remote MCP connections in the Claude tab, to servers that a marketplace plugin or a user-added plugin bundles | Same single proxy as inference |
| Web Fetch in the Claude tab, and remote managed MCP servers | App proxy (the app makes these connections) |
| Local (`stdio`) servers in [`managedMcpServers`](/docs/third-party/claude-desktop/configuration#managedmcpservers) | The app gives the server no proxy variables. Set `HTTPS_PROXY` in the entry's `env`, or have its `envHelper` script print it. In the admin console, use the **Environment helper script** field. |
| Sync of the plugin marketplaces you configure, and `aws` CLI calls the app makes for Bedrock sign-in | App proxy, resolved for the specific host |
| The built-in [GitHub connector](/docs/third-party/claude-desktop/connectors-github#local-connector)'s calls to GitHub | App proxy, resolved for the host that serves the GitHub API (`api.github.com`, `api.<tenant>.ghe.com` for a tenant on `ghe.com`, or your GitHub Enterprise Server instance's own host) when the app starts the connector's server, such as at launch or after a sign-in. If the answer names only SOCKS proxies, the server connects directly. |
| The [local Microsoft 365 connector](/docs/third-party/claude-desktop/connectors-m365-local)'s calls to Microsoft | App proxy, resolved for the Microsoft Graph host when the app starts the connector. In Claude Desktop 20.24353.0 or later, if you set `egressProxyPacUrl` and the connector starts without a proxy, the connector follows the script for each host. |
| Sandbox download from `downloads.claude.ai` | App proxy |
| Telemetry and crash reports to Anthropic, if enabled | App proxy |
| OpenTelemetry export to your collector | App proxy for the app's own events; the same single proxy as inference for Claude Code metrics and logs |
| Commands in the sandboxed shell of tasks on macOS and Windows | The pinned key if one is set (a pinned PAC script is evaluated per request inside the sandbox), otherwise the OS proxy settings |
| Commands in the sandboxed shell of tasks on Linux | None; commands connect directly |
| The sandbox virtual machine's [own update checks](/docs/third-party/claude-desktop/firewall#updates-inside-the-virtual-machine) | None; the checks connect directly, and `allowedEgressHosts` doesn't limit them |
| An [EDR sensor in Claude's virtual machine](https://support.claude.com/en/articles/17828685-run-your-endpoint-detection-and-response-edr-sensor-in-claude-cowork) | None; the app gives the sensor no proxy settings |
| The agent in an [SSH remote Code session](/docs/third-party/claude-desktop/ssh-remote-sessions) | None from the device: not the pinned key, the OS proxy settings, or proxy variables from Claude Code managed settings on the device. The host's own network route applies, with any Claude Code managed settings on the host. See [Inference credentials on the remote host](/docs/third-party/claude-desktop/ssh-remote-sessions#inference-credentials-on-the-remote-host). |
| App update check and download | On macOS and Windows, both the app proxy and the OS proxy settings: the app contacts the update hosts through the app proxy, and the platform's updater follows the OS proxy settings. Allow the [update hosts](/docs/third-party/claude-desktop/firewall#required-egress-paths) on both. To keep updates off a direct path, set the OS proxy on the device, or distribute updates yourself with [`disableAutoUpdates`](/docs/third-party/claude-desktop/configuration#disableautoupdates). On Linux, your package manager's own proxy configuration. |
| `credentialHelper` scripts for [plugin marketplaces](/docs/third-party/claude-desktop/plugin-marketplaces#how-a-marketplace-credential-helper-runs) | App proxy, resolved for the marketplace's host and passed to the script as `HTTPS_PROXY` and `HTTP_PROXY` |
| `inferenceCredentialHelper`, `bootstrapHeadersHelper`, and helper scripts in `managedMcpServers` entries | None injected; the script runs with the app's environment. If it needs a proxy, set one inside the script. |
| [Brokered Microsoft Entra sign-in](/docs/third-party/claude-desktop/entra-broker) (Company Portal on macOS, Web Account Manager on Windows) | The OS proxy settings, which Company Portal and Web Account Manager follow. Set them through the MDM that manages the device. |
| Pages opened in the system browser, as in some sign-in flows | The browser's own settings, which normally track the OS. To pin them, use the browser's own policy (for example, the Chrome or Edge `ProxySettings` policy) or the device's network profile. |
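
For helper scripts that get no proxy injected, such as `inferenceCredentialHelper` or `bootstrapHeadersHelper`, the script can set its own. A minimal sketch, assuming the helper is a shell script; the `use_helper_proxy` name and the proxy address are placeholders.

```bash theme={null}
# Hypothetical helper: set a proxy only where the app's environment didn't provide one.
use_helper_proxy() {
  HTTPS_PROXY=${HTTPS_PROXY:-http://proxy.example.com:8080}   # placeholder address
  HTTP_PROXY=${HTTP_PROXY:-$HTTPS_PROXY}
  NO_PROXY=${NO_PROXY:-localhost,127.0.0.1,::1}
  export HTTPS_PROXY HTTP_PROXY NO_PROXY
}
```

Call `use_helper_proxy` before the script's first network request. It prints nothing, so it doesn't change the script's output.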

## Traffic that bypasses the app proxy

Some traffic doesn't follow the pinned key or the proxy the app resolved. [What is and is not routed](#what-is-and-is-not-routed) says what each kind of traffic follows instead. The following kinds of traffic use the proxy only in some cases:

* **Commands in the sandboxed shell of tasks.** On Linux, these commands (`curl`, `pip`, `npm`, `git`, and the like) connect directly. On macOS and Windows, they follow a PAC script only while the sandbox has [its copy of the script](#pac-script-for-the-sandboxed-shell). On every platform, [`allowedEgressHosts`](/docs/third-party/claude-desktop/web-tools) still applies inside the sandbox and sits in front of any proxy.
* **SOCKS proxies in the sandboxed shell.** On macOS and Windows, the sandboxed shell skips SOCKS proxies. Its commands connect directly to a host for which a PAC script returns only SOCKS proxies, and to every host when the OS proxy settings name only a SOCKS proxy. Have the script return a `PROXY` or `HTTPS` entry for each host that must go through a proxy, or [pin a proxy from managed configuration](#pin-a-proxy-from-managed-configuration).
* **The sandboxed shell when every host is allowed.** With a list of hosts in [`allowedEgressHosts`](/docs/third-party/claude-desktop/web-tools), the shell's commands reach the network only through a filter inside the sandbox, and a program that ignores proxy variables has no route around it. When the list contains `*`, that filter is off and commands make their own connections. On macOS and Windows they get the proxy setting only as `HTTPS_PROXY`, `HTTP_PROXY`, and `NO_PROXY`, so a program that ignores those variables connects directly.
* **Marketplace credential helpers.** Unless the environment that starts Claude Desktop already sets proxy variables, a plugin marketplace's [`credentialHelper`](/docs/third-party/claude-desktop/extensions#how-a-marketplace-credential-helper-runs) script gets `HTTPS_PROXY` and `HTTP_PROXY` for the marketplace's host. They're empty for a direct connection. When a proxy is set, `NO_PROXY` lists `localhost`, `127.0.0.1`, and `::1`. If that host's proxies are all SOCKS proxies, or Claude Desktop can't resolve a proxy, the script gets no proxy variables. The same variables apply to every host the script calls, so if the server that issues your token needs a different proxy, set it inside the script.
* **Programs that ignore proxy variables.** The agent passes `HTTPS_PROXY`, `HTTP_PROXY`, and `NO_PROXY` to programs it launches on the device, such as hooks, but a program that does not honor those variables connects directly if the network allows it.
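
When a marketplace `credentialHelper` script needs a different proxy for its token server, it can override the proxy for that one request and leave the inherited variables alone. In this sketch, the `fetch_token` function, both addresses, and the unauthenticated request are assumptions for illustration.

```bash theme={null}
# Placeholder addresses: replace them with your token server and its proxy.
TOKEN_URL="https://sso.example.corp/token"
TOKEN_PROXY="http://internal-proxy.example.corp:3128"

# Hypothetical helper: --proxy overrides the inherited HTTPS_PROXY for this call only.
fetch_token() {
  curl --fail --silent --show-error --proxy "$TOKEN_PROXY" "$TOKEN_URL"
}
```

If the token server must be reached directly instead, replace the `--proxy` option with `--noproxy '*'`.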

> [!WARNING]
>
> A proxy setting is routing, not enforcement. Nothing on this page prevents a process on the device from connecting directly if the network permits it. If you need a guarantee that traffic leaves only through your proxy, block direct egress at the firewall or secure web gateway and allow only the proxy. On an open network, a misconfigured or unreachable PAC script can quietly result in direct connections.
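
To spot-check that direct egress is blocked, you can make a request that deliberately skips every proxy. The `direct_egress` function is hypothetical, and treating DNS, connection, and timeout failures as "blocked" is an assumption. One probe to one host doesn't prove that the firewall blocks everything.

```bash theme={null}
# Hypothetical probe: request a URL with all proxies disabled.
direct_egress() {
  curl --noproxy '*' --silent --output /dev/null --max-time 5 "$1" && rc=0 || rc=$?
  case "$rc" in
    0) echo open ;;
    6|7|28) echo blocked ;;   # could not resolve, could not connect, timed out
    *) echo "inconclusive (curl exit $rc)" ;;   # for example, a TLS error after connecting
  esac
}

# Example:
# direct_egress https://example.com/
```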

### The agent uses one proxy

The agent sends its own traffic (inference, its remote MCP connections, and in Code sessions its web fetches and plugin installs) through the one proxy resolved for your inference endpoint. Per-host PAC rules are not re-evaluated inside the agent. For a local Code session, the app does ask the PAC script about GitHub's hosts. It then adds the GitHub hosts that the script sends direct to `NO_PROXY`, following the rule in the [`egressProxyPacUrl`](/docs/third-party/claude-desktop/configuration#egressproxypacurl) entry.

The single proxy needs attention only when it is not right for everything the agent reaches. Typically, some hosts (an internal MCP server, a private package registry, a self-hosted plugin marketplace) must be reached directly while the proxy carries only public traffic, or the reverse. Choose from these options, in order of preference:

1. Let the proxy these devices use carry both kinds of traffic. Nothing else needs configuring.
2. Otherwise, list the domains that must connect directly in `NO_PROXY` through Claude Code managed settings (see the next section), using leading-dot suffixes such as `.example.corp`, and accept that everything not listed goes to the proxy.

In the inverse case, your PAC script returns `DIRECT` for the inference endpoint (common when the gateway is on your internal network). The agent then gets no proxy at all, even for hosts the script would proxy. If the agent's other traffic must go through a proxy in that layout, set `HTTPS_PROXY` and a `NO_PROXY` entry for the gateway's domain through Claude Code managed settings.
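
As an illustration of how the app and the agent can diverge, this sketch writes a small PAC script. The `write_pac` function, the gateway host, and the `.example.corp` rule are placeholders.

```bash theme={null}
# Hypothetical helper: write a sample PAC script to the path given as $1.
write_pac() {
  cat > "$1" <<'EOF'
function FindProxyForURL(url, host) {
  // Inference endpoint (placeholder host): proxy only, with no DIRECT fallback.
  if (host == "gateway.example.com") return "PROXY proxy.example.com:8080";
  // Internal hosts: followed per request by the app, but not by the agent.
  if (isPlainHostName(host) || dnsDomainIs(host, ".example.corp")) return "DIRECT";
  return "PROXY proxy.example.com:8080";
}
EOF
}

# Example:
# write_pac ./proxy.pac
```

With this script, the app reaches `.example.corp` hosts directly, while the agent sends them through `proxy.example.com:8080` unless `NO_PROXY` lists that domain.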

## Interaction with Claude Code managed settings

> [!NOTE]
>
> The precedence described here requires Claude Desktop 1.44121.1 or later, the same release as the pinned-proxy keys above.

In Claude Code [managed settings](https://code.claude.com/docs/en/settings#settings-files) on the device (a `managed-settings.json` file or an OS-level Claude Code policy), you can set `HTTPS_PROXY`, `HTTP_PROXY`, or `NO_PROXY` in the `env` block. Those values apply to the agent in the Claude and Code tabs and take precedence over what the app would have supplied. Precedence is per variable:

* A managed `HTTPS_PROXY` replaces the app's proxy, and the app's loopback `NO_PROXY` entries stay in place.
* A managed `NO_PROXY` replaces the app's list. When the app is also supplying the proxy, the app appends its loopback entries to the managed value.
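
The two rules can be modeled for the case where the app has resolved a proxy. This is a simplified sketch with a hypothetical `agent_proxy_vars` function. It ignores `HTTP_PROXY` and assumes the appended loopback entries are the app's default `NO_PROXY` list.

```bash theme={null}
# Assumption: the app's loopback entries equal its default NO_PROXY value.
APP_NO_PROXY="localhost,127.0.0.1,::1,.local"

# Hypothetical model. $1: app proxy, $2: managed HTTPS_PROXY, $3: managed NO_PROXY.
agent_proxy_vars() {
  if [ -z "$3" ]; then
    bypass=$APP_NO_PROXY           # no managed list: the app's entries stay
  elif [ -z "$2" ]; then
    bypass="$3,$APP_NO_PROXY"      # app supplies the proxy: its entries are appended
  else
    bypass=$3                      # both managed: the managed list is used as written
  fi
  echo "HTTPS_PROXY=${2:-$1} NO_PROXY=$bypass"
}

agent_proxy_vars http://proxy.example.com:8080 "" ".example.corp"
# prints HTTPS_PROXY=http://proxy.example.com:8080 NO_PROXY=.example.corp,localhost,127.0.0.1,::1,.local
```

Under this model, a file that sets both variables should list the loopback hosts in `NO_PROXY` itself.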

See Claude Code's [network configuration](https://code.claude.com/docs/en/network-config) page for the variables themselves. For example, this file sets both the proxy and the bypass list:

```json managed-settings.json theme={null}
{
  "env": {
    "HTTPS_PROXY": "http://proxy.example.com:8080",
    "NO_PROXY": "localhost,127.0.0.1,::1,.example.corp"
  },
  "parentSettingsBehavior": "merge"
}
```

When you create a device's first managed settings, include `parentSettingsBehavior`. Without it, those settings can replace Claude Desktop's policy, including the sandbox. In existing settings, leave that key as it is. Follow [Add a key to Claude Code managed settings](/docs/third-party/claude-desktop/code-managed-settings).

`NO_PROXY` matching in the agent follows these rules:

* A bare hostname matches that host exactly. To cover a domain and its subdomains, use a leading dot: `.example.corp` matches `example.corp` and `api.example.corp`.
* IP addresses match literally. CIDR ranges such as `10.0.0.0/8` are not supported.
* `host:port` entries match that host on that port only.
* `*` disables the proxy entirely, but only when `*` is the whole value. Inside a list, `*` is not a wildcard.
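
To try a `NO_PROXY` value before you deploy it, the four rules can be sketched as a function. The `route_for` name is hypothetical, and the sketch assumes a comma-separated list with no spaces and case-sensitive matching, so it may differ from the agent in edge cases.

```bash theme={null}
# Hypothetical model. $1: NO_PROXY value, $2: host, $3: port. Prints direct or proxy.
# The body runs in a subshell so the IFS and globbing changes don't leak.
route_for() (
  list=$1
  host=$2
  port=$3
  if [ "$list" = "*" ]; then   # a wildcard only when it is the whole value
    echo direct
    exit 0
  fi
  set -f    # keep a * inside the list literal
  IFS=,
  for entry in $list; do
    case "$entry" in
      .*) # leading dot: the domain itself and its subdomains
        case ".$host" in *"$entry") echo direct; exit 0 ;; esac ;;
      "$host"|"$host:$port") # exact host or IP, or host on one port
        echo direct; exit 0 ;;
    esac
  done
  echo proxy
)

route_for "localhost,.example.corp" api.example.corp 443   # prints direct
route_for "10.0.0.0/8" 10.0.0.5 443                        # prints proxy
```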

The proxy variables in Claude Code managed settings reach the agent process only. They don't affect the app itself, the sandboxed shell, or the other [traffic that bypasses the app proxy](#traffic-that-bypasses-the-app-proxy).

In Claude Desktop 20.24353.0 or later, there is one exception. While you pin a proxy, these variables also apply to the Git fetches and pushes that the app itself makes for local Code sessions. If Git can't reach a host through your proxy, list the host in `NO_PROXY`.

## TLS-intercepting proxies

If your proxy performs TLS interception, it presents its own certificate authority. The app trusts the operating system's certificate store. On Windows, install that authority's root certificate in the computer's (Local Machine) **Trusted Root Certification Authorities** store, not in a user's own store. Then exit Claude from the system tray and open it again.

On macOS, the app also configures the agent to trust the System keychain in addition to the bundled CA roots, so a corporate CA installed there normally works without extra setup.

To clone a [git plugin marketplace](/docs/third-party/claude-desktop/plugin-marketplaces), the app runs the device's `git`, which reads git's system-level configuration, not the user's own. Any git setting that the clone depends on therefore belongs in the system-level configuration.
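
If a marketplace clone fails certificate verification, one option may be to name a CA file in git's system-level `http.sslCAInfo` setting. This sketch assumes macOS or Linux with `sudo`, and the `set_system_git_ca` function and the file path are hypothetical.

```bash theme={null}
# Hypothetical helper: point system-level git at a CA file, then show where it was saved.
set_system_git_ca() {
  sudo git config --system http.sslCAInfo "$1" &&
    git config --system --show-origin --get http.sslCAInfo
}

# Example with a placeholder path:
# set_system_git_ca /etc/ssl/corp-bundle.pem
```

Git uses this file in place of its default CA bundle, so include the public roots along with your private CA certificates.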

### Check private root and intermediate certificates

In Claude Desktop 19.28495.1 or later, the agent can refuse a private root or intermediate certificate that isn't marked as a certificate authority, or whose extended key usage leaves out server authentication. Sessions then fail with `Unable to connect to API (INVALID_PURPOSE)`, even if **Test connection** passes.

Before devices update, check each private root and intermediate certificate in the chain. Save one certificate by itself in PEM format as `corp-ca.pem`, and run this command in a terminal:

```bash theme={null}
openssl x509 -in corp-ca.pem -noout -text
```

* **The output shows `CA:TRUE`, and any extended key usage includes `TLS Web Server Authentication`**: the certificate keeps working.
* **Any other output**: update one device first. If sessions there fail with `INVALID_PURPOSE`, install a reissued certificate everywhere the old one is installed, both on devices and on your proxy or gateway, and then remove the old copies.
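
If you have several certificates to check, you can apply the same two outcomes in a loop. The function names and messages in this sketch are hypothetical, and it matches on the `openssl` text output rather than reproducing the agent's own verification.

```bash theme={null}
# Hypothetical helper: classify "openssl x509 -text" output read from stdin.
classify_ca_text() {
  text=$(cat)
  case "$text" in
    *CA:TRUE*) ;;
    *) echo "update one device first"; return ;;
  esac
  case "$text" in
    *"TLS Web Server Authentication"*) echo ok ;;
    *"Extended Key Usage"*) echo "update one device first" ;;  # usage list without server auth
    *) echo ok ;;                                              # no extended key usage at all
  esac
}

# Hypothetical helper: check PEM files that each hold one certificate.
check_ca_files() {
  for pem in "$@"; do
    if cert_text=$(openssl x509 -in "$pem" -noout -text); then
      echo "$pem: $(printf '%s\n' "$cert_text" | classify_ca_text)"
    else
      echo "$pem: not a readable certificate"
    fi
  done
}

# Example with placeholder file names:
# check_ca_files corp-root.pem corp-intermediate.pem
```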

### Give the agent a certificate file on macOS

On macOS, if the agent's inference requests or remote MCP connections fail certificate verification even with your CA in the System keychain, give the agent your private CA certificates as a file. This option requires Claude Desktop 4.16336.0 or later.

1. Create one PEM file with the root certificate of every private CA that sessions need. You can include intermediate certificates with their roots. In sessions in the Claude tab, the agent uses this file in place of the CA list that the app gives it. A private CA that you leave out can stop working in those sessions.

2. Put the file at a path that every user of the device can read and only administrators can change.

3. Set `NODE_EXTRA_CA_CERTS` to that path in the `env` block of Claude Code [managed settings](#interaction-with-claude-code-managed-settings). Follow [Add a key to Claude Code managed settings](/docs/third-party/claude-desktop/code-managed-settings).

   ```json /Library/Application Support/ClaudeCode/managed-settings.json theme={null}
   {
     "env": {
       "NODE_EXTRA_CA_CERTS": "/Library/Application Support/ClaudeCode/corp-ca.pem"
     },
     "parentSettingsBehavior": "merge"
   }
   ```

4. Quit and reopen Claude Desktop.

In the Claude tab and in local Code sessions, the agent then trusts the CA certificates in that file. A `NODE_EXTRA_CA_CERTS` value set with `launchctl setenv` has no effect on Claude Desktop.
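
Steps 1 and 2 might look like the following sketch. The `build_ca_file` function and the input file names are hypothetical; the destination path matches the managed settings example in step 3.

```bash theme={null}
# Hypothetical helper: join PEM files into $1 and print how many certificates it holds.
build_ca_file() {
  out=$1
  shift
  # "awk 1" ends every line with a newline, so a file that lacks
  # a final newline can't run into the next certificate.
  awk 1 "$@" > "$out" && grep -c 'BEGIN CERTIFICATE' "$out"
}

# Example with placeholder input names; the installed file is owned by root
# and readable by every user:
# build_ca_file agent-ca.pem corp-root.pem corp-intermediate.pem
# sudo install -o root -g wheel -m 644 agent-ca.pem \
#   "/Library/Application Support/ClaudeCode/corp-ca.pem"
```

Compare the printed count with the number of certificates you meant to include, since a CA that is missing from the file can stop working in Claude tab sessions.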

On macOS, `curl` and `git` commands in a local Code session don't read `NODE_EXTRA_CA_CERTS`. If those commands fail certificate verification, give them a separate PEM file:

1. Create a file that holds the contents of `/etc/ssl/cert.pem` followed by every private CA certificate that `curl`, `git`, `pip`, and Python's `requests` library need. After step 3, those tools use this file in place of a CA file named in git's `http.sslCAInfo` setting, in pip's own settings, or on a `requests` session.
2. Store the file under `/Library/Application Support/ClaudeCode/`, where every user of the device can read it and only administrators can change it.
3. In the `env` block of Claude Code [managed settings](#interaction-with-claude-code-managed-settings), set both `CURL_CA_BUNDLE` and `GIT_SSL_CAINFO` to the file's path. New managed settings can replace Claude Desktop's policy, including the sandbox, so follow [Add a key to Claude Code managed settings](/docs/third-party/claude-desktop/code-managed-settings).
4. Quit and reopen Claude Desktop.
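
A minimal sketch of building and storing that bundle follows. The `build_tool_bundle` function and the `tool-bundle.pem` and `corp-root.pem` file names are placeholders.

```bash theme={null}
# Hypothetical helper. $1: output file, $2: public roots, remaining args: private CAs.
build_tool_bundle() {
  out=$1
  base=$2
  shift 2
  # Public roots first, then the private CAs; "awk 1" keeps a newline between files.
  awk 1 "$base" "$@" > "$out"
}

# Example with placeholder names:
# build_tool_bundle tool-bundle.pem /etc/ssl/cert.pem corp-root.pem
# sudo install -o root -g wheel -m 644 tool-bundle.pem \
#   "/Library/Application Support/ClaudeCode/tool-bundle.pem"
```

The bundle is a snapshot of `/etc/ssl/cert.pem`, so rebuild it when that file or your private CAs change.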

## Troubleshoot

For certificate errors, see [TLS-intercepting proxies](#tls-intercepting-proxies).

### "Can't reach" banner

The app could not get a response from the host the banner names. Behind a proxy this usually means the proxy resolved for that host is unreachable, requires a sign-in the app cannot perform, or does not allow the host.

Use **Copy report for IT** on the banner to capture the details, confirm the device's OS proxy settings (or the pinned key) point at a reachable HTTP proxy, and confirm the proxy allows the inference host listed in [Inference provider hosts](/docs/third-party/claude-desktop/firewall#inference-provider-hosts).
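
To tell the three causes apart, you can ask the proxy for a tunnel to the host and read its response code. The `probe_proxy` function and the gateway URL are hypothetical, and the mapping from codes to causes is an assumption that your proxy's behavior may not match exactly.

```bash theme={null}
# Hypothetical probe. $1: proxy URL, $2: https:// URL of the host in the banner.
probe_proxy() {
  # %{http_connect} is the proxy's status code for the CONNECT request (000 if none).
  code=$(curl --proxy "$1" --silent --output /dev/null --max-time 10 \
    --write-out '%{http_connect}' "$2" || true)
  case "$code" in
    200) echo "tunnel established" ;;
    407) echo "proxy requires sign-in" ;;
    000) echo "no answer from proxy" ;;
    *) echo "proxy refused the host ($code)" ;;
  esac
}

# Example:
# probe_proxy http://proxy.example.com:8080 https://gateway.example.com/
```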

### Confirm which proxy is in effect

Open `main.log` in the app's [logs directory](/docs/third-party/claude-desktop/data-storage) and look for these lines:

* **Key pinned**: at startup, `[egress-proxy] pinned to fixed proxy at proxy.example.com:8080; OS proxy settings ignored` (or `pinned to PAC script at …`)
* **Proxy handed to the agent**: logged the first time and whenever it changes, for example `Resolved system proxy for Code sessions: http://proxy.example.com:8080`
* **Last proxy reused**: a `Keeping system proxy` line, when the OS answer was direct, SOCKS, or missing
* **Proxy not handed to a local Code session**: a line that contains `handing out no proxy`
* **SOCKS answer from the OS**: a `Skipping SOCKS proxy entry` line
* **Proxy variables from Claude Code managed settings**: a line that names the variables set or replaced, and the settings file they came from
* **Proxy handed to the built-in GitHub connector**: a `[github-mcp] bundled server connected` line that lists `HTTPS_PROXY` under `envKeys`

For the sandboxed shell, open `cowork_vm_node.log` in the same directory and look for these lines:

* **Key pinned when the sandbox starts**: `[VM:start] guest egress pinned to fixed proxy at …` (or `PAC script at …`)
* **Sandbox's copy of the script not downloaded**: `[VM:start] PAC fetch from … failed (…); guest connects directly`
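
On macOS or Linux, you can pull these lines from both logs at once. The `proxy_log_lines` function is hypothetical and searches only for the fixed strings listed here, so it won't find the Claude Code managed settings line.

```bash theme={null}
# Hypothetical helper: $1 is the app's logs directory.
# -F matches the strings literally, so the square brackets need no escaping.
proxy_log_lines() {
  grep -F \
    -e '[egress-proxy]' \
    -e 'Resolved system proxy' \
    -e 'Keeping system proxy' \
    -e 'handing out no proxy' \
    -e 'Skipping SOCKS proxy entry' \
    -e '[github-mcp] bundled server connected' \
    -e 'guest egress pinned' \
    -e 'PAC fetch from' \
    "$1/main.log" "$1/cowork_vm_node.log"
}

# Example (substitute your logs directory):
# proxy_log_lines "/path/to/logs"
```

Each match is prefixed with the name of the file it came from.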

### Agent connects directly while the app is proxied

The OS or PAC answer for the inference endpoint was `DIRECT` or SOCKS-only, or it allowed `DIRECT` beside a proxy that accepted no connection when a local Code session started. Adjust the PAC rule for the inference host, or pin `egressProxyUrl`.

### New sessions keep using a proxy after the device leaves its network

Once the app has been given a proxy for the inference endpoint, it keeps handing that proxy to new sessions while the OS or PAC answer is a direct connection, a SOCKS proxy, or no answer. To clear the proxy, quit and reopen Claude Desktop.

Local Code sessions are an exception. If the OS or PAC answer is a direct connection when one starts, the app skips the remembered proxy, provided the inference endpoint accepts a connection and the proxy doesn't. A session that a [corporate launcher](/docs/third-party/claude-desktop/code-launcher) starts doesn't get this check.

### Built-in GitHub connector tools fail after the device changes networks

The connector's server keeps the proxy that the app resolved when the server started. Quit and reopen Claude Desktop.

### The sandboxed shell has no proxy on macOS while the app is proxied

macOS can refuse the download of the shell's [copy of the PAC script](#pac-script-for-the-sandboxed-shell) from a plain `http://` address. The app's [logs](/docs/third-party/claude-desktop/data-storage) then record `PAC fetch from … refused: macOS requires https for this address (App Transport Security)`. Serve the script over `https://`.

### Web fetches or MCP connections fail in Code sessions but inference works

Either the proxy resolved for the inference endpoint does not carry that traffic, or the answer for the inference endpoint was `DIRECT` and the agent has no proxy. See [The agent uses one proxy](#the-agent-uses-one-proxy).