# Offline installation
Source: https://claude.com/docs/third-party/claude-desktop/offline-installation

Install Claude Desktop on 3P in networks that can't reach `downloads.claude.ai`, or replace the standard package with the offline package on Windows or Linux.

Use the offline installer to deploy Claude Desktop on third-party (3P) in networks that can't reach `downloads.claude.ai`.

[Standard installs](/docs/third-party/claude-desktop/installation#install-the-app) fetch the VM workspace bundle and the Claude CLI binary from `downloads.claude.ai`. The offline installer has both components built in and verified against checksums compiled into the application, so sessions can start without any connection to Anthropic. The offline installers are much larger than the standard ones.

## Deploy the offline installer

Check the [system requirements](/docs/third-party/claude-desktop/installation#system-requirements), then follow these steps.

**1. Download the installer**

From a connected machine, download the installer from [your platform's download URL](#offline-installer-download-urls). For Linux, also download and check the package's signature, as described in [Install the offline package on Linux](#install-the-offline-package-on-linux).

**2. Turn off automatic updates**

Set [`disableAutoUpdates`](/docs/third-party/claude-desktop/configuration#disableautoupdates) to `true`. The app can't reach the update feed from an air-gapped network, so you update the fleet by distributing each new offline installer through your MDM. In Claude Desktop 19.28495.1 or later, with `disableAutoUpdates` set to `true`, the app doesn't fall back to `downloads.claude.ai` for a component that the offline installer includes.

**3. Turn off or mirror the model catalog**

Set [`modelCatalogEnabled`](/docs/third-party/claude-desktop/configuration#modelcatalogenabled) to `false`, or point [`modelCatalogUrl`](/docs/third-party/claude-desktop/configuration#modelcatalogurl) at a mirror inside your network. Otherwise the app keeps requesting the [model catalog](/docs/third-party/claude-desktop/telemetry#model-catalog) from `downloads.claude.ai`.

**4. Distribute the installer**

Bring the installer across your network boundary with your usual software-distribution process.

* **Windows devices without the app**: provision the package for all users, as described in [Deploy to Windows devices](/docs/third-party/claude-desktop/installation#deploy-to-windows-devices).
* **Windows devices that already have the standard package**: follow [Replace the standard package with the offline package on Windows](#replace-the-standard-package-with-the-offline-package-on-windows).
* **Linux devices**: follow [Install the offline package on Linux](#install-the-offline-package-on-linux).

With updates and the catalog fetch handled this way, the only egress an air-gapped deployment needs to run sessions is your inference provider. See [Firewall rules](/docs/third-party/claude-desktop/firewall). With these settings, the diagnostic report in Claude Desktop 19.28495.1 or later doesn't test `downloads.claude.ai`.

[Web Fetch in Code sessions](/docs/third-party/claude-desktop/web-tools#web-fetch) checks each domain against Anthropic's blocklist, and fails if it can't reach `api.anthropic.com`. To let it fetch pages without that check, set [`skipWebFetchPreflight`](/docs/third-party/claude-desktop/configuration#skipwebfetchpreflight) to `true`.

### Offline installer download URLs

Each supported platform and architecture has a fixed download URL that serves the current offline installer:

| Platform | Format | Download URL |
| - | - | - |
| Windows (x64) | `.msix` | `https://claude.ai/api/desktop/win32/x64/offline/latest/redirect` |
| Windows (Arm) | `.msix` | `https://claude.ai/api/desktop/win32/arm64/offline/latest/redirect` |
| macOS (Apple silicon) | `.dmg` | `https://claude.ai/api/desktop/darwin/arm64/offline/latest/redirect` |
| macOS (Intel) | `.dmg` | `https://claude.ai/api/desktop/darwin/x64/offline/latest/redirect` |
| Linux (Ubuntu, x64, beta) | `.deb` | `https://claude.ai/api/desktop/linux/x64/offline/latest/redirect` |
| Linux (Ubuntu, Arm, beta) | `.deb` | `https://claude.ai/api/desktop/linux/arm64/offline/latest/redirect` |

Each URL redirects to the installer for the newest version whose rollout has completed. The redirect's `Location` header contains the version number, so tooling can detect a new version by sending a `GET` request to the URL without following the redirect. In a script, replace `claude.ai` in the URL with `api.anthropic.com`, because `claude.ai` can answer a script's request with HTTP 403.
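A minimal sketch of that check follows. It compares the redirect target with the one you saved last time instead of parsing the version number. The function name `new_installer_url` and the state file are hypothetical.

```bash theme={null}
# new_installer_url is a hypothetical helper, not an Anthropic tool.
# Usage: new_installer_url <platform/arch> <state file>
# Returns 0 and prints the URL if it changed, 1 if it didn't, 2 on an error.
new_installer_url() {
  local target="$1" state_file="$2" url
  # Without -L, curl sends a GET request and doesn't follow the redirect.
  url=$(curl -fsS -o /dev/null -w '%{redirect_url}' \
    "https://api.anthropic.com/api/desktop/$target/offline/latest/redirect") || return 2
  [ -n "$url" ] || return 2
  if [ -f "$state_file" ] && [ "$url" = "$(cat "$state_file")" ]; then
    return 1
  fi
  printf '%s\n' "$url"
}
```

For example, run `new_installer_url win32/x64 ./last-url`. Write the printed URL to the state file only after the download succeeds, so that a failed download is tried again.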

If the offline installer for the version the URL serves isn't available yet, the download fails with HTTP 404 rather than falling back to an older installer. This can happen just after a new version appears in the `Location` header. Keep the installer you last downloaded and retry later. On Linux, some versions might never get an offline installer. In that case, the download works again when the next version is released.
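One way to keep the last installer through a failed download is to write to a temporary file and replace the old file only on success. In this sketch, the function name `fetch_installer` and the `.part` suffix are hypothetical.

```bash theme={null}
# fetch_installer is a hypothetical helper, not an Anthropic tool.
# Usage: fetch_installer <platform/arch> <destination file>
fetch_installer() {
  local target="$1" dest="$2"
  local tmp="$dest.part"
  # -L follows the redirect, and -f makes curl fail on HTTP errors such as 404.
  if curl -fsSL -o "$tmp" \
    "https://api.anthropic.com/api/desktop/$target/offline/latest/redirect"; then
    mv -f "$tmp" "$dest"
  else
    # Leave any earlier installer at the destination untouched.
    rm -f "$tmp"
    echo "Download failed. Keeping $dest. Retry later." >&2
    return 1
  fi
}
```

For example, run `fetch_installer darwin/arm64 ./claude-offline.dmg`. The function doesn't download a signature, so for Linux use the steps in [Install the offline package on Linux](#install-the-offline-package-on-linux).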

## Replace the standard package with the offline package on Windows

In an elevated Windows PowerShell session, list the installed and provisioned packages:

```powershell theme={null}
Get-AppxPackage -AllUsers -Name Claude
Get-AppxProvisionedPackage -Online | Where-Object DisplayName -eq 'Claude'
```

* **One installed package, provisioned, with an older `Version` than your offline package**: remove nothing. Have each signed-in user select **☰ > File > Exit** in Claude Desktop. [Back up each user's data](#back-up-user-data-before-a-package-change). Then run `Add-AppxProvisionedPackage -Online -PackagePath <path to offline .msix> -SkipLicense`. Users get the new version after they next sign in to Windows.
* **One installed package, with the same `Version` as your offline package**: follow [Replace a package when the versions match](#replace-a-package-when-the-versions-match). `Add-AppxProvisionedPackage` alone fails with error `0x80073CFB` ("The provided package is already installed") and removes the standard package's provisioning. If the package is provisioned, Anthropic's [`Install-Claude.ps1`](https://downloads.claude.ai/releases/enterprise/intune/Claude-Intune-README.md) prints "Nothing to do.", exits with code 0, and leaves the standard package in place.
* **More than one installed package**: have each user sign out of Windows, sign in, start Claude Desktop, and select **☰ > File > Exit**. Then list the packages again.
* **Anything else, or still more than one**: remove nothing and contact your Anthropic representative.

### Back up user data before a package change

As a precaution before you change the package, back up these folders, where they exist, for every user of the device. They can hold the user's [conversations and settings](/docs/third-party/claude-desktop/data-storage#where-data-lives). Before you copy, run `Get-Process -Name claude -ErrorAction SilentlyContinue` in an elevated Windows PowerShell session, and go on only when it lists nothing.

* `C:\Users\<user>\AppData\Local\Claude-3p`
* `C:\Users\<user>\AppData\Local\Packages\Claude_pzs8sxrjxfjjc\LocalCache`

For the backup:

* **Tool**: use a copy tool that supports paths longer than 260 characters, and check that it copied every file.
* **Size**: each folder can be 10 GB or more.
* **Profiles you can't reach**: the backup doesn't include them. For example, it misses a profile in a container that isn't attached.
* **Protection**: the backup holds full conversations and sign-ins. Encrypt it, restrict access to it, and delete it when you no longer need it.
* **Restore**: contact your Anthropic representative.

### Replace a package when the versions match

Copy the offline `.msix` to each device. Complete these steps on one device first.

> [!WARNING]
>
> Once you remove the standard package, no user has Claude Desktop until you provision the offline package. In that time, Windows can delete each user's `C:\Users\<user>\AppData\Local\Packages\Claude_pzs8sxrjxfjjc` folder, for example when the user signs in. Make sure nobody signs in to Windows, signs out, or restarts the device until provisioning succeeds.

**1. Check where each user's data is**

Do this on each device, before you remove its package. From the system account or an elevated session, look in every user's profile, including users who aren't signed in, for these folders:

* `C:\Users\<user>\AppData\Local\Packages\Claude_pzs8sxrjxfjjc\LocalCache\Local\Claude-3p`
* `C:\Users\<user>\AppData\Local\Packages\Claude_pzs8sxrjxfjjc\LocalCache\Roaming\Claude-3p`

Find the first case that fits the device:

* **At least one user has one of these folders, or the device's Windows build is below 22000 (for example, Windows 10)**: don't remove the package, and contact your Anthropic representative. The `Claude_pzs8sxrjxfjjc` folder can hold [conversations and settings](/docs/third-party/claude-desktop/data-storage#where-data-lives) of Claude Desktop on 3P.
* **You can't look in a user's profile, for example because the user's profile container isn't attached or access is denied**: don't remove the package, and contact your Anthropic representative.
* **Any other device**: go on to the next step. The conversations and settings of Claude Desktop on 3P stay in `C:\Users\<user>\AppData\Local\Claude-3p`, outside the folder that Windows can delete. The `Claude_pzs8sxrjxfjjc` folder can hold data from Claude Desktop used outside 3P. The [backup](#back-up-user-data-before-a-package-change) in a later step covers its `LocalCache` folder.

**2. Quit Claude Desktop**

Have each signed-in user select **☰ > File > Exit**. Removing the package doesn't close an open app, and provisioning fails while the app is open.

List the `claude` processes:

```powershell theme={null}
Get-Process -Name claude -ErrorAction SilentlyContinue
```

Go on only when it lists nothing.

**3. Back up each user's data**

Follow [Back up user data before a package change](#back-up-user-data-before-a-package-change).

**4. Remove the standard package**

Run `Get-Process -Name claude -ErrorAction SilentlyContinue` again, and go on only when it lists nothing.

From the system account, run `Uninstall-Claude.ps1`, one of Anthropic's [Intune scripts](https://downloads.claude.ai/releases/enterprise/intune/Claude-Intune-README.md). Alternatively, run these commands from an elevated session, with the `PackageFullName` that `Get-AppxPackage` listed:

```powershell theme={null}
Get-AppxProvisionedPackage -Online | Where-Object DisplayName -eq 'Claude' | Remove-AppxProvisionedPackage -Online
Remove-AppxPackage -Package <PackageFullName> -AllUsers
```

Run `Get-AppxPackage -AllUsers -Name Claude` again. If it still lists a package, don't provision, don't have users sign out, and contact your Anthropic representative.

**5. Provision the offline package**

Right after the removal, run Anthropic's [Intune script](https://downloads.claude.ai/releases/enterprise/intune/Claude-Intune-README.md) `Install-Claude.ps1 -MsixPath <path to offline .msix>` from the system account, or this command from an elevated session:

```powershell theme={null}
Add-AppxProvisionedPackage -Online -PackagePath <path to offline .msix> -SkipLicense
```

If the command fails with error `0x80070005` ("Access is denied"), or the script prints "ERROR: Access is denied." and exits with code 1, have each signed-in user select **☰ > File > Exit**. Then run it again right away. If it fails again or with another error, don't restart or have users sign out, and contact your Anthropic representative.

**6. Check the result**

Users get the app after they next sign in to Windows. Have a user who has used Claude Desktop and doesn't have administrator rights sign in. Confirm that a conversation and a task start and that earlier conversations are listed. If any of these checks fails, contact your Anthropic representative.

## Install the offline package on Linux

The offline `.deb` supports Ubuntu 22.04 or later, on x64 and Arm. It doesn't support Debian, and there is no RPM package.

The package includes Claude Desktop, the Claude CLI binary, and the VM workspace bundle. It doesn't include the system packages that Claude Desktop uses. `apt` installs those from the package mirror that your devices already use, so check that your mirror has them:

* **For tasks**: the [QEMU and UEFI firmware packages](https://code.claude.com/docs/en/desktop-linux#cowork-requirements). That list also names `virtiofsd`, which is optional with the offline package. If the device has no `virtiofsd`, Claude's virtual machine uses the copy in the package, even if the [readiness check](/docs/third-party/claude-desktop/installation#check-device-readiness) reported `virtiofsd` as missing before the install.
* **For the sandbox in Code sessions**: `bubblewrap` and `socat`
* **For SSH remote sessions**: `openssh-client`
* **For saved sign-ins and keys**: `gnome-keyring`, unless the device has KDE Plasma
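To check several packages at once, you could ask `apt-cache policy` for each package's install candidate on a device that uses your mirror. This sketch assumes that the package lists are current, and the function name `missing_packages` is hypothetical.

```bash theme={null}
# missing_packages is a hypothetical helper, not an Anthropic tool.
# Prints each named package that has no install candidate.
missing_packages() {
  local pkg candidate
  for pkg in "$@"; do
    # LC_ALL=C keeps the "Candidate:" label in English.
    candidate=$(LC_ALL=C apt-cache policy "$pkg" | awk '/Candidate:/ { print $2 }')
    # An unknown package has no candidate line, and an unavailable one shows "(none)".
    if [ -z "$candidate" ] || [ "$candidate" = "(none)" ]; then
      echo "$pkg"
    fi
  done
}
```

For example, run `sudo apt-get update`, then `missing_packages bubblewrap socat openssh-client gnome-keyring`. A package that's already installed counts as a candidate, so run the check on a device that doesn't have the packages yet.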

Check each device's storage too:

* **Disk space**: the package takes about 3 GB. Each user who runs tasks also needs the free space listed under [System requirements](/docs/third-party/claude-desktop/installation#system-requirements), in their home folder.
* **Mount options**: allow programs to run from `~/.config/Claude-3p`. If that folder is on a file system that's mounted with `noexec`, sessions can't start. The app then says to reinstall Claude, which doesn't help.
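The mount check can be sketched with `findmnt`. Because `~/.config/Claude-3p` might not exist before the install, the sketch checks the nearest existing parent folder and assumes that the new folder ends up on the same file system. The function name `is_noexec` is hypothetical.

```bash theme={null}
# is_noexec is a hypothetical helper, not an Anthropic tool.
# Returns 0 if the path is on a noexec mount, 1 if it isn't, 2 on an error.
is_noexec() {
  local dir="$1" options
  # Assumption: a missing folder will share its nearest existing parent's mount.
  while [ ! -e "$dir" ]; do
    dir=$(dirname "$dir")
  done
  options=$(findmnt -n -o OPTIONS --target "$dir") || return 2
  # Put each mount option on its own line and look for an exact match.
  printf '%s\n' "$options" | tr ',' '\n' | grep -qx noexec
}
```

For example, run `is_noexec "$HOME/.config/Claude-3p" && echo "noexec: sessions can't start"` as each user.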

Run the commands in each step in your terminal.

**1. Deliver your configuration**

Deliver [your configuration](/docs/third-party/claude-desktop/installation#choose-a-configuration-delivery-model) to the devices before you install the package. To stop the app from contacting Anthropic, that configuration needs the keys under [Turn off connections to Anthropic](/docs/third-party/claude-desktop/telemetry#turn-off-connections-to-anthropic) too.

* **If you use the [in-app configuration window](/docs/third-party/claude-desktop/in-app-configuration)**: change those settings in the window before you export the file, because the app can ignore the settings in an exported file that you edit.
* **If you use `/etc/claude-desktop/managed-settings.json`**: don't put those keys in the file on their own. The app then [ignores the user's local configuration](/docs/third-party/claude-desktop/configuration-format#which-configuration-source-applies-on-a-device), including its inference provider, and tries to load claude.ai.

**2. Download the package and its signature**

Use a computer that's connected to the internet and has `curl`, `dpkg-deb`, and `gpg` 2.4.1 or later, such as an Ubuntu 24.04 computer. Start in an empty folder. For Arm devices, change `x64` to `arm64` in the first command. If you have both kinds of device, use a folder for each.

```bash theme={null}
arch=x64
url=$(curl -fsS -o /dev/null -w '%{redirect_url}' "https://api.anthropic.com/api/desktop/linux/$arch/offline/latest/redirect")
curl -fo claude-desktop-offline.deb "$url"
curl -fo claude-desktop-offline.deb.asc "$url.asc"
```

You now have both files in the current folder.

**3. Check the signature**

`apt` doesn't check the signature of a file that you download, so check it yourself. On the same computer, import Anthropic's signing key and verify the package:

```bash theme={null}
curl -fsSLO https://downloads.claude.ai/claude-desktop/key.asc
gpg --import key.asc
gpg --assert-signer 31DDDE24DDFAB679F42D7BD2BAA929FF1A7ECACE \
  --verify claude-desktop-offline.deb.asc claude-desktop-offline.deb
```

Go on only if `gpg` prints both of these lines:

```text theme={null}
gpg: Good signature from "Anthropic Claude Code Release Signing <security@anthropic.com>" [unknown]
gpg: asserted signer '31DDDE24DDFAB679F42D7BD2BAA929FF1A7ECACE'
```

`gpg` also warns that the key isn't certified with a trusted signature. You can ignore that warning. Stop if `gpg` says that the key is revoked or expired.
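In a script, one option is to read the machine-readable status lines of `gpg` instead of its messages. This sketch assumes that you already imported the key and that the `.asc` file is next to the `.deb`. The function name `verify_offline_deb` is hypothetical.

```bash theme={null}
# verify_offline_deb is a hypothetical helper, not an Anthropic tool.
# Assumption: the key is imported, and the signature is at <deb>.asc.
verify_offline_deb() {
  local deb="$1" output
  # --status-fd 1 writes the status lines to standard output.
  output=$(gpg --status-fd 1 \
    --assert-signer 31DDDE24DDFAB679F42D7BD2BAA929FF1A7ECACE \
    --verify "$deb.asc" "$deb") || return 1
  # Reject a bad, uncheckable, or expired signature, or an expired or revoked key.
  if printf '%s\n' "$output" |
    grep -Eq '^\[GNUPG:\] (BADSIG|ERRSIG|EXPSIG|EXPKEYSIG|REVKEYSIG) '; then
    return 1
  fi
  printf '%s\n' "$output" | grep -q '^\[GNUPG:\] GOODSIG '
}
```

For example, run `verify_offline_deb claude-desktop-offline.deb && echo "signature OK"`.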

The signature doesn't tell you which package the file is. Run `dpkg-deb -f claude-desktop-offline.deb Version Architecture`. Check that the version is the one you expect and ends in `+offline`, and that the architecture is `amd64` for x64 devices or `arm64` for Arm devices.
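A minimal sketch of the suffix and architecture checks follows. The function name `check_offline_deb` is hypothetical. It prints the version, which you still need to compare with the version you expect.

```bash theme={null}
# check_offline_deb is a hypothetical helper, not an Anthropic tool.
# Usage: check_offline_deb <deb file> <amd64|arm64>
check_offline_deb() {
  local deb="$1" want_arch="$2" version arch
  # With a single field name, dpkg-deb -f prints only the value.
  version=$(dpkg-deb -f "$deb" Version) || return 1
  arch=$(dpkg-deb -f "$deb" Architecture) || return 1
  case "$version" in
    *+offline) ;;
    *) echo "Not an offline package: $version" >&2; return 1 ;;
  esac
  if [ "$arch" != "$want_arch" ]; then
    echo "Wrong architecture: $arch" >&2
    return 1
  fi
  echo "$version"
}
```

For example, run `check_offline_deb claude-desktop-offline.deb amd64` for x64 devices.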

**4. Install the package**

Copy the `.deb` to each device. If other people can change the file before it reaches the device, check the file again on the device:

* **Ubuntu 24.04 or later**: copy the `.asc` file and `key.asc` too, and repeat the `gpg` and `dpkg-deb` checks.
* **Ubuntu 22.04**: `gpg` is too old for that check. Instead, run `sha256sum` on the `.deb` on the computer where you checked the signature and again on the device, and go on only if the two results match. Don't send the first result along with the file, because someone who can change the file could change the result too.
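For Ubuntu 22.04, the comparison on the device can be sketched as follows. It assumes that the expected hash reaches the device through a channel that's separate from the file. The function name `matches_hash` is hypothetical.

```bash theme={null}
# matches_hash is a hypothetical helper, not an Anthropic tool.
# Usage: matches_hash <file> <expected SHA-256 hash>
# Assumption: the expected hash arrived separately from the file.
matches_hash() {
  local file="$1" expected="$2"
  # sha256sum --check reads "<hash>  <file>" lines, and --status reports
  # the result only through the exit code.
  printf '%s  %s\n' "$expected" "$file" | sha256sum --check --status
}
```

For example, run `matches_hash claude-desktop-offline.deb "<hash>" && echo "hashes match"`.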

From the folder that holds the `.deb`, run:

```bash theme={null}
sudo apt install ./claude-desktop-offline.deb
```

If `apt` can't reach a mirror, it stops with `Failed to fetch`. Run this command instead:

```bash theme={null}
sudo apt install --no-install-recommends ./claude-desktop-offline.deb
```

This command skips the packages for tasks, the sandbox, and SSH remote sessions. It also skips `gnome-keyring`, which the app needs to save sign-ins and encrypt saved keys, unless the device has KDE Plasma. Install the skipped packages before people start work. If `apt` still stops with `Failed to fetch`, Claude Desktop needs the package that the message names, so install that package first.

**5. Add users to the `kvm` group**

Tasks need access to the device's virtualization. Run `sudo usermod -aG kvm <username>` for each person who uses the device, then restart the device. Logging out and back in isn't always enough.
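On a shared device, you could first list the users who still need the group. In this sketch, the function name `users_without_kvm` and the user names are hypothetical.

```bash theme={null}
# users_without_kvm is a hypothetical helper, not an Anthropic tool.
# Prints each named user who isn't in the kvm group.
users_without_kvm() {
  local user
  for user in "$@"; do
    # id -nG <user> lists the user's groups, separated by spaces.
    if ! id -nG "$user" | tr ' ' '\n' | grep -qx kvm; then
      echo "$user"
    fi
  done
}
```

For example, run `for u in $(users_without_kvm alice bob); do sudo usermod -aG kvm "$u"; done`. `id` shows the new membership right away, so an empty list doesn't replace the restart.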

**6. Check the result**

* Run `dpkg-query -W claude-desktop`. The version ends in `+offline`.
* Run `ls /usr/bin/bwrap /usr/bin/socat`. If either file is missing, install `bubblewrap` and `socat`. Without them, Code sessions run commands outside the sandbox. On Ubuntu 24.04 or later, AppArmor can also block the sandbox, and shell commands in Code sessions then fail or run outside it. For what to do on your Ubuntu version, see [AppArmor on Ubuntu](/docs/third-party/claude-desktop/code-sandbox#apparmor-on-ubuntu).
* Open Claude Desktop, and start a Code session and a task.
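The first two checks can be sketched as one function for your management agent. The function name `check_offline_install` and its optional folder argument are hypothetical. It doesn't test AppArmor or start a session.

```bash theme={null}
# check_offline_install is a hypothetical helper, not an Anthropic tool.
# Prints each problem that it finds, and returns 1 if there is at least one.
check_offline_install() {
  local bin_dir="${1:-/usr/bin}" version program result=0
  version=$(dpkg-query -W -f '${Version}' claude-desktop) || return 1
  case "$version" in
    *+offline) ;;
    *) echo "Not the offline package: $version"; result=1 ;;
  esac
  # The bubblewrap package provides bwrap.
  for program in bwrap socat; do
    if [ ! -e "$bin_dir/$program" ]; then
      echo "Missing: $bin_dir/$program"
      result=1
    fi
  done
  return "$result"
}
```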

If the app reports missing or damaged files or a download error, [repair the package](#repair-the-offline-package-on-linux).

### Repair the offline package on Linux

If a file in the package is damaged and [`disableAutoUpdates`](/docs/third-party/claude-desktop/configuration#disableautoupdates) is `true`, the app shows one of these messages:

* **Failed to start Claude's workspace**, followed by a message that begins **Claude couldn't install a file from its own package**. The damaged file belongs to the VM workspace bundle.
* A message that begins **Claude Code's files are missing or damaged**. The damaged file belongs to the Claude CLI binary.

If `disableAutoUpdates` isn't `true`, the app first tries to download a replacement from `downloads.claude.ai`. If your network blocks that host, the app shows a download error instead, and the fix is the same.

To list the damaged files, run `dpkg --verify claude-desktop` in a terminal. Then run `sudo apt install --reinstall ./claude-desktop-offline.deb` with the `.deb` of the installed version, and restart the app. If the device gets the package from your own apt repository, run `sudo apt-get install --reinstall claude-desktop` instead.
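For a device that installs from a `.deb` file, the repair can be sketched as follows, with a guard against using a file of another version. It assumes that every line from `dpkg --verify` is a reason to reinstall. The function name `repair_offline_package` is hypothetical.

```bash theme={null}
# repair_offline_package is a hypothetical helper, not an Anthropic tool.
# Usage: repair_offline_package <deb file>
repair_offline_package() {
  local deb="$1" installed available damaged
  installed=$(dpkg-query -W -f '${Version}' claude-desktop) || return 1
  available=$(dpkg-deb -f "$deb" Version) || return 1
  if [ "$installed" != "$available" ]; then
    echo "Installed version is $installed, but the file has $available." >&2
    return 1
  fi
  # Assumption: any listed file needs a reinstall. Decide from the output,
  # not from the exit code.
  damaged=$(dpkg --verify claude-desktop || true)
  if [ -z "$damaged" ]; then
    echo "No damaged files listed."
    return 0
  fi
  printf '%s\n' "$damaged"
  # An absolute path makes apt treat the argument as a file, not a package name.
  sudo apt install --reinstall "$(realpath "$deb")"
}
```

`dpkg --verify` can also list configuration files that you changed on purpose, so read the list before you confirm. Restart the app afterward.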

### Update the offline package on Linux

The offline package doesn't add Anthropic's apt repository, so you deliver each new version. Repeat the steps in [Install the offline package on Linux](#install-the-offline-package-on-linux), or serve the package from your own apt repository:

1. Download the new `.deb` and check its signature.
2. Rename the file with `dpkg-name`, from the `dpkg-dev` package, and add the file to your repository.
3. Sign your repository with your own key, and name that key with `signed-by` in each device's apt source. Don't use `trusted=yes`, because `apt` then accepts your repository without a valid signature.
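Steps 2 and 3 can be sketched for a flat repository, which is one layout among several. The sketch assumes a folder that a web server publishes, `dpkg-scanpackages` from `dpkg-dev`, `apt-ftparchive` from `apt-utils`, and a signing key in your `gpg` keyring. The function name `publish_offline_deb` and the file name `incoming.deb` are hypothetical.

```bash theme={null}
# publish_offline_deb is a hypothetical helper, not an Anthropic tool.
# Usage: publish_offline_deb <checked deb file> <repository folder> <signing key ID>
# Assumption: a flat repository, with every file in one folder.
# The parentheses run the body in a subshell, so cd doesn't affect the caller.
publish_offline_deb() (
  deb="$1" repo="$2" key="$3"
  cp "$deb" "$repo/incoming.deb" || exit 1
  cd "$repo" || exit 1
  # Rename the file to <package>_<version>_<architecture>.deb.
  dpkg-name --overwrite incoming.deb || exit 1
  # --multiversion keeps older versions in the index.
  dpkg-scanpackages --multiversion . > Packages || exit 1
  release=$(apt-ftparchive release .) || exit 1
  # InRelease is the release data with an inline signature.
  printf '%s\n' "$release" |
    gpg --yes --local-user "$key" --clearsign --output InRelease
)
```

A matching apt source on each device could be `deb [signed-by=/etc/apt/keyrings/example-repo.gpg] https://apt.example.com/claude-offline ./`, where the key path and URL are placeholders for your own.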

Keep the offline package in an apt repository of its own. If a device with the standard package can reach this repository, `apt` replaces that package with the same or a newer offline version. The offline package writes an apt pin that blocks standard versions. A pin of your own on `claude-desktop` can override it. If you repackage the file, keep `+offline` in its version.

#### Schedule updates on Linux devices

Each update needs administrator rights. To update devices without a password prompt, add your apt repository to each device's apt sources. Then run these commands as root once a day, from a systemd timer or your management agent:

```bash theme={null}
dpkg --configure -a
apt-get update
apt-get install -y --only-upgrade -o DPkg::Lock::Timeout=600 -o APT::Keep-Downloaded-Packages=false claude-desktop
apt-get clean
```

Run all four commands, even if one fails. Plan for the following:

* **Monitoring**: the commands can succeed without an update when your repository is down, so monitor the version that each device has.
* **Disk space**: keep 6 GB free on each device for an update. If the app is open during the update, about 2.5 GB of that space stays in use until the app restarts.
* **An interrupted update**: the commands finish it the next time they run. If your repository no longer holds the new version, run `sudo apt-get install --reinstall claude-desktop` on the device. This command puts back the version that the device had before the update, so keep that version in your repository until every device has the new one.
* **An interrupted install from a `.deb` file**: run the install command again. Until you do, `apt` installs nothing else, including Ubuntu's security updates.
* **`unattended-upgrades`**: don't add your repository to it. When one download fails, it skips Ubuntu's security updates too.
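If you use a systemd timer, a minimal sketch might look like this. The `-` prefix on each `ExecStart` line tells systemd to go on when that command fails. The function name `write_update_units`, the unit name `claude-offline-update`, and the one-hour random delay are assumptions.

```bash theme={null}
# write_update_units is a hypothetical helper, not an Anthropic tool.
# Usage: write_update_units <unit folder>
# Assumption: the unit name claude-offline-update isn't in use.
write_update_units() {
  local dir="$1"
  # A oneshot service runs its ExecStart lines in order.
  cat > "$dir/claude-offline-update.service" <<'EOF'
[Unit]
Description=Update the Claude Desktop offline package

[Service]
Type=oneshot
ExecStart=-/usr/bin/dpkg --configure -a
ExecStart=-/usr/bin/apt-get update
ExecStart=-/usr/bin/apt-get install -y --only-upgrade -o DPkg::Lock::Timeout=600 -o APT::Keep-Downloaded-Packages=false claude-desktop
ExecStart=-/usr/bin/apt-get clean
EOF
  # Persistent=true runs a missed update after the device starts again.
  # The random delay (an assumption) spreads the load on your repository.
  cat > "$dir/claude-offline-update.timer" <<'EOF'
[Unit]
Description=Daily update of the Claude Desktop offline package

[Timer]
OnCalendar=daily
Persistent=true
RandomizedDelaySec=1h

[Install]
WantedBy=timers.target
EOF
}
```

As root, run `write_update_units /etc/systemd/system`, then `systemctl daemon-reload` and `systemctl enable --now claude-offline-update.timer`. The service reports success even when a command fails, so its status doesn't replace version monitoring.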

To move open apps to the new version, see [Restart open apps after you install a new version](/docs/third-party/claude-desktop/updates#restart-open-apps-after-you-install-a-new-version).

### Switch between the standard and offline packages on Linux

You can install one package over the other. Each user's conversations and settings stay in `~/.config/Claude-3p`.

#### From the standard package to the offline package

1. Choose an offline package whose version is the same as the installed version or newer.
2. Follow [Install the offline package on Linux](#install-the-offline-package-on-linux).
3. Remove Anthropic's apt repository. If the repository stays, `apt` keeps contacting `downloads.claude.ai`.

   ```bash theme={null}
   sudo rm -f /etc/apt/sources.list.d/claude-desktop.list /etc/apt/sources.list.d/claude-desktop.sources /etc/apt/sources.list.d/claude-desktop-updates.sources
   ```
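The version check in step 1 can be sketched with `dpkg --compare-versions`, which uses Debian's version ordering. The function name `offline_deb_is_new_enough` is hypothetical.

```bash theme={null}
# offline_deb_is_new_enough is a hypothetical helper, not an Anthropic tool.
# Returns 0 if the file's version is the same as the installed version or newer.
offline_deb_is_new_enough() {
  local deb="$1" installed available
  installed=$(dpkg-query -W -f '${Version}' claude-desktop) || return 2
  available=$(dpkg-deb -f "$deb" Version) || return 2
  # "ge" means greater than or equal to.
  dpkg --compare-versions "$available" ge "$installed"
}
```

For example, run `offline_deb_is_new_enough claude-desktop-offline.deb && echo "OK to install"` on the device.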

#### From the offline package to the standard package

1. If the device gets the offline package from your own apt repository, remove that apt source.
2. Add Anthropic's apt repository, so that `apt` checks the package's signature. Follow only step 1 under [Install](https://code.claude.com/docs/en/desktop-linux#install).
3. Install the standard package. If `apt` lists the change as a downgrade, confirm it.

   ```bash theme={null}
   sudo apt update && sudo apt install claude-desktop/stable
   ```

The app then downloads its components from `downloads.claude.ai` again. On Ubuntu 24.04 or later, tasks in the standard package need `virtiofsd` from the `universe` component of your mirror.

The offline package turns off unattended upgrades for Claude Desktop. To turn them back on:

1. If you set `CLAUDE_DESKTOP_ADD_REPO` in `/etc/default/claude-desktop`, remove that line.

2. Delete the repository entry that you added, and have the package write its own entry and the setting for unattended upgrades:

   ```bash theme={null}
   sudo rm -f /etc/apt/sources.list.d/claude-desktop.list /etc/apt/sources.list.d/claude-desktop.sources /etc/apt/sources.list.d/claude-desktop-updates.sources && sudo dpkg-reconfigure claude-desktop
   ```

3. Check that `/etc/apt/apt.conf.d/50claude-desktop` exists.

## SSH remote sessions with the offline installer

With the offline installer, neither the device nor the host needs to reach `downloads.claude.ai` to set up a Linux host for an [SSH remote session](/docs/third-party/claude-desktop/ssh-remote-sessions). The offline package includes copies of the two programs that Claude Desktop [puts on a host](/docs/third-party/claude-desktop/ssh-hosts#files-on-the-host): the remote server and the Claude Code engine. Claude Desktop uses those copies without any extra configuration.

* **Linux hosts**: both programs are included for x64 and arm64, with glibc or musl. Claude Desktop uploads them over the SSH connection. Expect an upload of about 3 MB for the remote server and 100 MB for the engine, for each user account on a host and each Claude Desktop version.
* **macOS and Windows hosts**: neither program is included. If `downloads.claude.ai` is blocked, the session fails with a message that the installer doesn't include the programs, so connect to Linux hosts only.
* **Updates of both programs**: the Claude Desktop version determines the version of both programs. With [`disableAutoUpdates`](/docs/third-party/claude-desktop/configuration#disableautoupdates) set, both programs change on your hosts only when you distribute a new installer. Claude Desktop also starts the engine with [`DISABLE_AUTOUPDATER`](https://code.claude.com/docs/en/env-vars) set to `1`, which turns off the engine's background updates.

The host still has to reach your inference endpoint and, if configured, your OTLP collector. See [Host requirements](/docs/third-party/claude-desktop/ssh-hosts#host-requirements).