# Notice about older servers
Source: https://claude.com/docs/third-party/claude-desktop/older-servers

Dismiss the Claude Desktop notice about older servers (Some servers may need an update), and check whether your HTTPS and SSH servers need a change.

The Claude Desktop notice "Claude may stop connecting to some older servers" is an advance warning of a security change. Nothing is broken, and the notice appears even when none of your servers is affected. The notice's **Details** window is titled **Some servers may need an update** or **An upcoming change for some servers**.

The steps apply to Claude for Government and [Claude Desktop on third-party (3P)](/docs/third-party/claude-desktop/overview).

> [!NOTE]
>
> Hosts for [SSH remote sessions](/docs/third-party/claude-desktop/ssh-remote-sessions) have a separate notice, with different requirements and dates. See the [changelog](/docs/cowork/changelog#v19-39161-1).

## Affected connections and dates

In chats and tasks, Claude runs commands such as `curl`, `git`, and `ssh`. After the change, the commands that Claude runs there will no longer connect to HTTPS and SSH servers that support only older encryption methods, such as finite field Diffie-Hellman key exchange or DSA keys.

Have your servers ready by January 4, 2027. That date replaces any other date in the notice or the changelog. The change also applies to 3P with the [Enterprise Admin Console](/docs/third-party/claude-desktop/admin-console), where users don't see the notice.

## Dismiss the notice

To dismiss the notice, click **Done** if the **Details** window is open. Then click the **X** on the notice at the top of the app. The notice can return, for example after an app update.

Whether an administrator can hide the notice depends on your deployment:

* **Claude for Government**: the notice goes away by itself within 24 hours of appearing. The admin portal has no setting that hides it.
* **3P**: an administrator can hide the notice and the app's other deprecation warnings until their last 24 hours. Set [`disableConfigDeprecationWarnings`](/docs/third-party/claude-desktop/configuration#disableconfigdeprecationwarnings) to `true` in the [configuration source that your devices use](/docs/third-party/claude-desktop/configuration-format#which-configuration-source-applies-on-a-device).

## Check your servers

Run the checks from your users' network. Check the servers that your plugins' command-line tools connect to, and the servers on your list of allowed hosts. To find that list, follow the steps for your deployment:

* **Claude for Government**: in the admin portal, go to **Settings > Config > Sessions and access > Allowed network hosts**. [**Allowed network hosts**](/docs/government/config/settings#allowed-network-hosts) can differ by organization and directory group.
* **3P**: find [`allowedEgressHosts`](/docs/third-party/claude-desktop/configuration#allowedegresshosts), or its earlier name `coworkEgressAllowedHosts`, in your configuration. In the Enterprise Admin Console, go to **Organization settings > Desktop 3P > Capabilities > Allowed egress hosts**.

For a wildcard entry, such as `*` or `*.example.com`, check the servers that your users have Claude connect to.
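
For a long list, it can help to separate the entries that you can check directly from the wildcard entries. This is a minimal sketch, assuming that you copied the list into plain text with one entry per line. The helper name `sort_hosts` is hypothetical.

```bash theme={null}
# Assumption: standard input has one allowed-host entry per line.
# sort_hosts is a hypothetical helper name.
sort_hosts() {
  local entry
  # The second test also handles a last line with no trailing newline
  while IFS= read -r entry || [ -n "$entry" ]; do
    case "$entry" in
      '') ;;                                  # skip blank lines
      *'*'*) printf 'review %s\n' "$entry" ;; # wildcard entry
      *) printf 'check %s\n' "$entry" ;;      # specific host
    esac
  done
}

printf '%s\n' 'git.example.com' '*.example.com' | sort_hosts
# check git.example.com
# review *.example.com
```

Each `review` line needs input from your users, because a wildcard doesn't name a server that you can test.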

### Check an HTTPS server

You need a Bash terminal in which the output of `openssl version` starts with `OpenSSL` and shows version 3 or later:

* **Windows**: use Git Bash or Windows Subsystem for Linux (WSL).
* **macOS**: install OpenSSL first, because the built-in `openssl` is LibreSSL, which can give wrong results.
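
One way to confirm both requirements is to test the name and the major version separately. This sketch assumes that `openssl version` prints the library name followed by a dotted version number. The helper name `openssl_is_suitable` is hypothetical.

```bash theme={null}
# Assumption: the argument looks like "OpenSSL 3.0.13 30 Jan 2024".
# openssl_is_suitable is a hypothetical helper name.
openssl_is_suitable() {
  local name version rest
  read -r name version rest <<< "$1"
  # Require the OpenSSL name and a major version of 3 or later
  [ "$name" = OpenSSL ] && [ "${version%%.*}" -ge 3 ] 2>/dev/null
}

if openssl_is_suitable "$(openssl version)"; then
  echo 'This terminal can run the check.'
else
  echo 'Install OpenSSL 3 or later first.'
fi
```

The name test matters because LibreSSL also has version numbers that start with 3.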

In that terminal, run this command with your server's name and port. If your users reach the server through a proxy, add the proxy after `s_client`, as in `-proxy proxy.example.com:8080`.

```bash theme={null}
# Offer only ECDHE suites with AES-GCM for TLS 1.2, and only the P-256, P-384, and P-521 curves
openssl s_client -connect git.example.com:443 \
  -cipher ECDHE+AESGCM -groups P-256:P-384:P-521 \
  </dev/null 2>&1 | grep -E 'Cipher is|sigalg'
```
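
To check several servers, you can wrap the same command in a function that takes an optional proxy. This is a sketch that keeps the command's options unchanged. The helper name `check_https` is hypothetical.

```bash theme={null}
# check_https is a hypothetical helper name.
# Usage: check_https HOST:PORT [PROXY_HOST:PROXY_PORT]
check_https() {
  local target=$1 proxy=${2:-}
  echo "== $target"
  # The -proxy option is added only when a proxy is given
  openssl s_client ${proxy:+-proxy "$proxy"} -connect "$target" \
    -cipher ECDHE+AESGCM -groups P-256:P-384:P-521 \
    </dev/null 2>&1 | grep -E 'Cipher is|sigalg'
}
```

For example, run `check_https git.example.com:443 proxy.example.com:8080` once for each server. The `==` line only labels the server, so a label with nothing under it counts as no output.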

Find the first result in this list that matches your output, and follow its instructions. After each change, run the command again.

* **No output**: the check didn't run or didn't reach the server. Run the command without the `| grep` part to see the error.
* **`Cipher is (NONE)`**: confirm that the port is right and that no firewall or proxy blocks the connection. Then turn on ECDHE cipher suites that use AES-GCM, and turn on the P-384 curve. Keep the server's current cipher suites turned on too. If the server's certificate has a DSA key, replace it with an ECDSA or RSA certificate.
* **A `sigalg` value that starts with `dsa` or `DSA`**: get a certificate from a certificate authority that signs with ECDSA or RSA.
* **`Cipher is` followed by a cipher name**: the server needs no change.
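
The first-match order of this list can be sketched as a small function that reads the command's output. It assumes that OpenSSL prints the signature algorithm as `sigalg: ` followed by the value. The helper name `classify_https` and its labels are hypothetical.

```bash theme={null}
# Assumption: signature lines contain "sigalg: VALUE".
# classify_https and the printed labels are hypothetical names.
classify_https() {
  local output
  output=$(cat)
  if [ -z "$output" ]; then
    echo 'not-reached'
  elif grep -qF 'Cipher is (NONE)' <<< "$output"; then
    echo 'enable-ecdhe'
  # Match only at the start of the value, so that ecdsa-with-SHA256 passes
  elif grep -qiE 'sigalg: *dsa' <<< "$output"; then
    echo 'replace-certificate'
  elif grep -qF 'Cipher is' <<< "$output"; then
    echo 'no-change'
  else
    echo 'review-manually'
  fi
}

echo 'New, (NONE), Cipher is (NONE)' | classify_https
# enable-ecdhe
```

The order matters: a failed handshake still prints `Cipher is`, so the `(NONE)` test must come before the general one.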

### Check an SSH or SFTP server

In a terminal, run this command with your server's name and port:

```bash theme={null}
ssh -o "KexAlgorithms=-diffie-hellman-*,mlkem*,sntrup*" -o "HostKeyAlgorithms=-ssh-dss*,ssh-rsa*" -p 22 git.example.com
```
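
With an OpenSSH client, the leading `-` in each option removes the listed algorithms from the client's defaults. To see which algorithms remain, you can use `ssh -G`, which prints the resolved settings without signing in. This sketch assumes an OpenSSH client, and the helper name `show_offered_algorithms` is hypothetical.

```bash theme={null}
# Assumption: ssh is an OpenSSH client, which prints -G keywords in lowercase.
# show_offered_algorithms is a hypothetical helper name.
show_offered_algorithms() {
  ssh -G -o "KexAlgorithms=-diffie-hellman-*,mlkem*,sntrup*" \
    -o "HostKeyAlgorithms=-ssh-dss*,ssh-rsa*" "$1" |
    grep -E '^(kexalgorithms|hostkeyalgorithms) '
}
```

For example, run `show_offered_algorithms git.example.com`. The lists depend on your client's version, and the server must support at least one entry in each list.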

Find the first result in this list that matches your output, and follow its instructions. After each change, run the command again.

* **`no matching key exchange method found`**: add `ecdh-sha2-nistp521` alongside the server's current key exchange methods.
* **`no matching host key type found`**: add a 384-bit ECDSA host key alongside the server's current keys, and update any client that pins the server's fingerprint. If the server's `HostKeyAlgorithms` setting doesn't allow ECDSA, also add the new key's type to that setting, such as `ecdsa-sha2-nistp384`.
* **`REMOTE HOST IDENTIFICATION HAS CHANGED`**: you can get this warning after a host key is added to the server, but it can also mean that someone is intercepting the connection. If nobody recently added a host key to the server, don't remove or trust any keys, and contact your security team. Otherwise, follow these steps:
  1. On the server itself, not over this connection, get the fingerprint of the host key of the type that the warning names. For example, for an ECDSA key on a Linux or macOS server, run `ssh-keygen -lf /etc/ssh/ssh_host_ecdsa_key.pub`.
  2. Confirm that it matches the fingerprint in the warning. If it doesn't, stop and contact your security team.
  3. On your computer, run `ssh-keygen -R git.example.com` to remove the saved key, using the host name that the warning shows. For a port other than 22, include the port, as in `ssh-keygen -R "[git.example.com]:2222"`.
  4. Run the check again, and trust the server only if the prompt shows the same fingerprint.
* **A prompt to trust the server or enter a password, a successful sign-in, or `Permission denied` followed by sign-in methods such as `(publickey)`**: the server needs no change for chats and tasks.
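
For the `no matching host key type found` result, adding a 384-bit ECDSA host key might look like this sketch. It assumes an OpenSSH server and an account that can write to the key's directory. The helper name `add_ecdsa_host_key` is hypothetical.

```bash theme={null}
# Assumption: the server runs OpenSSH, and you run this on the server.
# add_ecdsa_host_key is a hypothetical helper name.
add_ecdsa_host_key() {
  local path=$1
  # Keep the server's current keys in place
  if [ -e "$path" ]; then
    echo "Not overwriting $path" >&2
    return 1
  fi
  # Host keys have an empty passphrase so that sshd can load them
  ssh-keygen -q -t ecdsa -b 384 -N '' -f "$path" || return 1
  # Print the line to add to sshd_config
  printf 'HostKey %s\n' "$path"
}
```

Once `sshd_config` has a `HostKey` line, OpenSSH loads only the listed keys, so list the server's current keys too. Run `sshd -t` to validate the file before you reload the service.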
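
For the `REMOTE HOST IDENTIFICATION HAS CHANGED` result, steps 2 and 3 can be sketched as one function that removes the saved key only when the fingerprints match. It assumes that you copied both `SHA256:` fingerprints by hand, one from the server itself and one from the warning. The helper name `forget_host_if_verified` is hypothetical.

```bash theme={null}
# Assumption: both fingerprints are SHA256:... strings copied by hand.
# forget_host_if_verified is a hypothetical helper name.
# Usage: forget_host_if_verified HOST PORT FROM_SERVER FROM_WARNING
forget_host_if_verified() {
  local host=$1 port=$2 from_server=$3
  local from_warning=${4%.} # drop a period copied from the warning
  if [ -z "$from_server" ] || [ "$from_server" != "$from_warning" ]; then
    echo 'Fingerprints differ. Stop and contact your security team.' >&2
    return 1
  fi
  # Saved keys for other ports are stored under [host]:port
  if [ "$port" = 22 ]; then
    ssh-keygen -R "$host"
  else
    ssh-keygen -R "[$host]:$port"
  fi
}
```

In the output of `ssh-keygen -lf`, the fingerprint is the second field. An exact string comparison is more reliable than comparing the two values by eye.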

## Switch Azure DevOps and AWS CodeCommit to HTTPS

In chats and tasks, Git over SSH will stop working with Azure DevOps and AWS CodeCommit. If your users work with either service, have them set up HTTPS credentials for the service and change each clone's remote to the repository's `https://` URL.
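
The safest source for the new URL is the repository's page in the service. For many clones, a conversion might look like this sketch. It assumes the URL forms shown in the comments and rejects any other form, including `visualstudio.com` and FIPS endpoints. The helper name `to_https_url` is hypothetical.

```bash theme={null}
# to_https_url is a hypothetical helper name.
to_https_url() {
  local url=$1 org project repo
  case "$url" in
    # Assumed form: git@ssh.dev.azure.com:v3/ORG/PROJECT/REPO
    git@ssh.dev.azure.com:v3/*)
      IFS=/ read -r org project repo <<< "${url#git@ssh.dev.azure.com:v3/}"
      printf 'https://dev.azure.com/%s/%s/_git/%s\n' "$org" "$project" "$repo"
      ;;
    # Assumed form: ssh://[KEY_ID@]git-codecommit.REGION.amazonaws.com/v1/repos/REPO
    ssh://*git-codecommit.*.amazonaws.com/*)
      printf 'https://git-codecommit.%s\n' "${url#*git-codecommit.}"
      ;;
    *)
      echo "Unrecognized URL, copy it from the service: $url" >&2
      return 1
      ;;
  esac
}

to_https_url 'git@ssh.dev.azure.com:v3/your-org/your-project/your-repo'
# https://dev.azure.com/your-org/your-project/_git/your-repo
```

In a clone whose remote is named `origin`, run `new_url=$(to_https_url "$(git remote get-url origin)") && git remote set-url origin "$new_url"`, and then run `git fetch` to test the new credentials.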

If your [list of allowed hosts](#check-your-servers) allows the SSH host for Azure DevOps, also allow the host in the repository's `https://` URL, such as `dev.azure.com` or `your-org.visualstudio.com`. On 3P, if an entry for either service ends in `:22`, allow the HTTPS host on port 443.
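
To find the 3P entries that end in `:22`, a filter such as this sketch may help. It assumes one entry per line and assumes that AWS CodeCommit hosts contain `git-codecommit` and end in `amazonaws.com`. The helper name `list_port_22_entries` is hypothetical.

```bash theme={null}
# Assumptions: one entry per line on standard input, and CodeCommit hosts
# look like git-codecommit.REGION.amazonaws.com.
# list_port_22_entries is a hypothetical helper name.
list_port_22_entries() {
  grep -E '(dev\.azure\.com|visualstudio\.com|git-codecommit.*\.amazonaws\.com):22$'
}

printf '%s\n' 'ssh.dev.azure.com:22' 'git.example.com:22' | list_port_22_entries
# ssh.dev.azure.com:22
```

For each entry that the filter prints, confirm that the matching HTTPS host is allowed on port 443.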