# Deploy plugins from a directory
Source: https://claude.com/docs/third-party/claude-desktop/organization-plugins

Distribute organization plugins to Claude Desktop on 3P by copying them to the system-wide org-plugins directory on each device.

The organization plugins directory (`org-plugins/`) is a system-wide folder that Claude Desktop loads [plugins](/docs/plugins/overview) from. Use it when devices can't reach a git server or an HTTPS file host.

Plugins in this directory are available in the Claude tab. Code sessions don't load these plugins' skills, commands, sub-agents, or hooks, so distribute a plugin through a marketplace if it must reach Code sessions.

> [!NOTE]
>
> For most deployments, use a [plugin marketplace](/docs/third-party/claude-desktop/plugin-marketplaces) instead.

## Deploy a plugin

1. Create the [directory](#plugin-directory-location) on each device, and let only administrators change it.
2. Copy each [plugin's folder](#plugin-structure) into the directory with your MDM or software-distribution tool.
3. Relaunch Claude Desktop. The plugin appears on the **Plugins** page for users to install, unless you [install it automatically](#install-a-plugin-automatically).
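
If your distribution tool runs scripts, steps 1 and 2 might look like the following sketch. The `deploy_plugin` helper is hypothetical, and it doesn't set ownership or permissions, so you still need to restrict the directory to administrators. The demo uses a temporary folder in place of the real directory.

```python
import shutil
import tempfile
from pathlib import Path


def deploy_plugin(source: Path, org_plugins: Path) -> Path:
    """Hypothetical helper: copy one plugin folder into org_plugins."""
    org_plugins.mkdir(parents=True, exist_ok=True)
    target = org_plugins / source.name
    # Remove any earlier copy so that files deleted from the source don't linger.
    if target.is_symlink():
        target.unlink()
    elif target.exists():
        shutil.rmtree(target)
    # symlinks=True copies links as links instead of copying their targets.
    shutil.copytree(source, target, symlinks=True)
    return target


# Demo: a temporary folder stands in for the real org-plugins directory.
with tempfile.TemporaryDirectory() as tmp:
    source = Path(tmp, "build", "code-reviewer")
    (source / ".claude-plugin").mkdir(parents=True)
    (source / ".claude-plugin" / "plugin.json").write_text('{"name": "code-reviewer"}')
    target = deploy_plugin(source, Path(tmp, "org-plugins"))
    copied = sorted(p.relative_to(target).as_posix() for p in target.rglob("*"))
    print(copied)
```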

If a plugin, or a server in its `.mcp.json`, doesn't appear, the **MCP servers** section of the [diagnostic report](/docs/third-party/claude-desktop/installation-troubleshooting#generate-a-diagnostic-report) explains why.

## Plugin directory location

Use the path for each device's platform:

| Platform | Path |
| - | - |
| macOS | `/Library/Application Support/Claude/org-plugins/` |
| Windows | `C:\Program Files\Claude\org-plugins\` |
| Linux (Claude Desktop 18.35363.0 or later) | `/etc/claude-desktop/org-plugins/` |
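
A script that runs on all three platforms could select the path with a lookup like this minimal sketch. The paths come from the table. The `org_plugins_path` helper is hypothetical and keys on Python's `sys.platform` values.

```python
import sys

# Keys are Python's sys.platform values; paths are copied from the table.
ORG_PLUGINS_PATHS = {
    "darwin": "/Library/Application Support/Claude/org-plugins/",
    "win32": "C:\\Program Files\\Claude\\org-plugins\\",
    "linux": "/etc/claude-desktop/org-plugins/",
}


def org_plugins_path(platform: str = sys.platform) -> str:
    """Hypothetical helper: return the org-plugins path for a platform."""
    try:
        return ORG_PLUGINS_PATHS[platform]
    except KeyError:
        raise ValueError(f"No org-plugins path for {platform!r}") from None


print(org_plugins_path("linux"))  # /etc/claude-desktop/org-plugins/
```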

When this directory exists, Claude Desktop treats it as an administrator-provisioned source, so only administrators should be able to create or modify it:

* **macOS**: make `root` the owner of the directory, everything in it, and the `Claude` folder above it. Give group and others no write access to any of them.
* **Windows**: Claude Desktop reads the directory from `Program Files` (not `ProgramData`) so that only administrators can create or modify it.
* **Linux**: make `root` the owner of the directory, everything in it, and the `/etc/claude-desktop` folder above it. Give group and others read access but no write access: mode `755` for folders and for the programs and scripts that a plugin runs, and `644` for other files. To create the folders, run `sudo install -d -m 755 /etc/claude-desktop /etc/claude-desktop/org-plugins` in a terminal.
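
On macOS and Linux, you could audit the owner and write-access rules with a sketch like this one. The `find_unsafe_paths` helper and its `owner_uid` parameter are hypothetical. It doesn't check read access, ACLs, or symlink targets.

```python
import os
import stat
import tempfile
from pathlib import Path


def find_unsafe_paths(org_plugins: Path, owner_uid: int = 0) -> list[Path]:
    """Hypothetical helper: list paths with the wrong owner or extra write access."""
    unsafe = []
    # Check the parent folder, the directory itself, and everything in it.
    for path in [org_plugins.parent, org_plugins, *org_plugins.rglob("*")]:
        info = path.lstat()
        wrong_owner = info.st_uid != owner_uid
        # Skip the mode check for symlinks, which always report 777 on Linux.
        writable = not stat.S_ISLNK(info.st_mode) and bool(
            info.st_mode & (stat.S_IWGRP | stat.S_IWOTH)
        )
        if wrong_owner or writable:
            unsafe.append(path)
    return unsafe


# Demo: the current user stands in for root (uid 0) in a temporary folder.
with tempfile.TemporaryDirectory() as tmp:
    directory = Path(tmp, "org-plugins")
    directory.mkdir()
    directory.chmod(0o755)
    for name, mode in [("safe.json", 0o644), ("loose.json", 0o666)]:
        (directory / name).write_text("{}")
        (directory / name).chmod(mode)
    flagged = [p.name for p in find_unsafe_paths(directory, os.geteuid())]
    print(flagged)  # ['loose.json']
```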

If a plugin's folder is a symlink, Claude Desktop follows it, so protect the link's target, the target's contents, and the folders above it in the same way. Inside a plugin, Claude Desktop skips symlinks that point outside the plugin.
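
To find links that would likely be skipped before you deploy, you could resolve each one and compare it with the plugin's real location. The `escaping_links` helper and the demo file names are hypothetical, and Claude Desktop's own check may differ in detail.

```python
import tempfile
from pathlib import Path


def escaping_links(plugin: Path) -> list[Path]:
    """Hypothetical helper: list symlinks that resolve outside the plugin."""
    # Resolve first, because the plugin's folder can itself be a symlink.
    root = plugin.resolve()
    return [
        path
        for path in root.rglob("*")
        if path.is_symlink() and not path.resolve().is_relative_to(root)
    ]


# Demo with hypothetical file names: one link stays inside, one escapes.
with tempfile.TemporaryDirectory() as tmp:
    plugin = Path(tmp, "code-reviewer")
    plugin.mkdir()
    (plugin / "real.md").write_text("inside")
    Path(tmp, "shared.md").write_text("outside")
    (plugin / "inside.md").symlink_to(plugin / "real.md")
    (plugin / "outside.md").symlink_to(Path(tmp, "shared.md"))
    skipped = [p.name for p in escaping_links(plugin)]
    print(skipped)  # ['outside.md']
```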

## Plugin structure

Each subdirectory of `org-plugins/` is one plugin. The directory name is the plugin's canonical name.

```text
org-plugins/
└── code-reviewer/
    ├── .claude-plugin/
    │   └── plugin.json
    ├── version.json
    ├── .mcp.json
    ├── agents/
    │   └── code-reviewer.md
    ├── commands/
    │   └── find-all-bugs.md
    └── skills/
        └── security-review/
            └── SKILL.md
```

* **`.claude-plugin/plugin.json`**: the manifest. Claude Desktop ignores a folder without one, unless a top-level `SKILL.md` declares `agents` or `mcpServers` in its frontmatter.
* **`version.json`**: the version that [triggers updates](#update-or-withdraw-a-plugin), such as `{"version": "1.2.3"}`
* **`.mcp.json`**: the plugin's [MCP servers](#mcp-servers-in-a-directory-plugin)
* **`agents/`, `commands/`, `skills/`, and `hooks/`**: sub-agents, slash commands, skills, and [hooks](/docs/third-party/claude-desktop/hooks), in the [Claude Code plugin format](https://code.claude.com/docs/en/plugins)
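
The manifest rule can be sketched as a pre-deployment check. Both helpers are hypothetical. The sketch assumes that frontmatter sits between `---` lines with one unindented `key:` per line, so it's an approximation rather than a full YAML parser.

```python
import re
import tempfile
from pathlib import Path


def frontmatter_keys(skill_md: Path) -> set[str]:
    """Hypothetical helper: return the top-level frontmatter keys."""
    lines = skill_md.read_text(encoding="utf-8").splitlines()
    # Assumption: frontmatter starts on the first line and is fenced by "---".
    if not lines or lines[0].strip() != "---":
        return set()
    keys = set()
    for line in lines[1:]:
        if line.strip() == "---":
            return keys
        match = re.match(r"([A-Za-z][\w-]*):", line)  # ignores indented keys
        if match:
            keys.add(match.group(1))
    return set()  # no closing "---", so treat it as having no frontmatter


def looks_like_plugin(folder: Path) -> bool:
    """Hypothetical helper: apply the manifest rule to one folder."""
    if (folder / ".claude-plugin" / "plugin.json").is_file():
        return True
    skill = folder / "SKILL.md"
    return skill.is_file() and bool(frontmatter_keys(skill) & {"agents", "mcpServers"})


# Demo: a bare SKILL.md with no manifest doesn't qualify.
with tempfile.TemporaryDirectory() as tmp:
    Path(tmp, "SKILL.md").write_text("---\nname: security-review\n---\n")
    result = looks_like_plugin(Path(tmp))
    print(result)  # False
```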

To distribute a single skill, place it under `skills/<name>/SKILL.md` in a plugin that has a `plugin.json`.
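
One way to build that wrapper is sketched here. The `wrap_skill` helper and the sample skill text are hypothetical, and the sketch assumes that a manifest with `name` and `version` is enough for your plugin.

```python
import json
import tempfile
from pathlib import Path


def wrap_skill(plugin: Path, skill_name: str, skill_md: str) -> None:
    """Hypothetical helper: create a plugin that holds one skill."""
    manifest_dir = plugin / ".claude-plugin"
    manifest_dir.mkdir(parents=True)
    # Assumption: name and version are enough; name matches the directory name.
    manifest = {"name": plugin.name, "version": "1.0.0"}
    (manifest_dir / "plugin.json").write_text(json.dumps(manifest, indent=2) + "\n")
    skill_dir = plugin / "skills" / skill_name
    skill_dir.mkdir(parents=True)
    (skill_dir / "SKILL.md").write_text(skill_md, encoding="utf-8")


# Demo with placeholder skill text.
with tempfile.TemporaryDirectory() as tmp:
    plugin = Path(tmp, "code-reviewer")
    wrap_skill(plugin, "security-review", "Review the change for security issues.\n")
    files = sorted(
        p.relative_to(plugin).as_posix() for p in plugin.rglob("*") if p.is_file()
    )
    print(files)
```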

### MCP servers in a directory plugin

List the plugin's servers by name in `.mcp.json`:

```json .mcp.json
{
  "mcpServers": {
    "internal-search": { "type": "http", "url": "https://mcp.example.corp", "oauth": true }
  }
}
```

* **Remote servers**: set `type`, not `transport`, to `http` or `sse`. Besides `type`, an entry supports only `url`, `headers`, and `oauth`. Give the final address in `url`, because Claude Desktop [doesn't follow redirects to another address](/docs/third-party/claude-desktop/managed-mcp-servers#troubleshoot-a-managed-server).
* **Local servers**: set `command`, with optional `args` and `env`. Give `command` as a program name on `PATH` or as an absolute path. Use `${CLAUDE_PLUGIN_ROOT}` to refer to the plugin's directory under `org-plugins/`. Claude Desktop skips a local entry that references `${user_config.<key>}`.
* **Tool permissions**: [set them in your managed configuration](/docs/third-party/claude-desktop/plugin-mcp-servers#set-tool-permissions-for-a-plugin-server), because `.mcp.json` can't set a `toolPolicy`.
* **Desktop extensions**: in Claude Desktop 20.10192.0 or later, a plugin can bundle a local server as a `.mcpb` or `.dxt` file. Put the file in the plugin's folder, and give its path relative to that folder in `plugin.json`, such as `"mcpServers": "./internal-search.mcpb"`. Claude Desktop doesn't start a file that requires a setting from the user, such as an API key, or a file that `plugin.json` references by URL. Earlier versions don't start any `.mcpb` or `.dxt` file from this directory.
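
The following sketch shows a local entry next to the remote one and checks both against the `.mcp.json` rules in this list. The `local-index` server, its path, arguments, and environment variable are hypothetical, as is the `check_servers` helper. The check covers only the rules stated here.

```python
import json

REMOTE_KEYS = {"type", "url", "headers", "oauth"}

config = {
    "mcpServers": {
        "internal-search": {"type": "http", "url": "https://mcp.example.corp", "oauth": True},
        # Hypothetical local server that ships inside the plugin.
        "local-index": {
            "command": "${CLAUDE_PLUGIN_ROOT}/bin/local-index",
            "args": ["--read-only"],
            "env": {"LOG_LEVEL": "info"},
        },
    }
}


def check_servers(mcp_json: dict) -> list[str]:
    """Hypothetical helper: return one message per rule that an entry breaks."""
    problems = []
    for name, entry in mcp_json.get("mcpServers", {}).items():
        if "toolPolicy" in entry:
            problems.append(f"{name}: set toolPolicy in managed configuration")
        if "command" in entry:
            # Search the whole entry, including args and env.
            if "${user_config." in json.dumps(entry):
                problems.append(f"{name}: references user_config, so it's skipped")
            continue
        if entry.get("type") not in ("http", "sse"):
            problems.append(f"{name}: type must be http or sse")
        # toolPolicy is excluded here because it's already reported above.
        for key in sorted(set(entry) - REMOTE_KEYS - {"toolPolicy"}):
            problems.append(f"{name}: unsupported key {key}")
    return problems


print(check_servers(config))  # []
```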

Claude Desktop starts the plugin's local servers even when [`isLocalDevMcpEnabled`](/docs/third-party/claude-desktop/configuration#islocaldevmcpenabled) is `false`, except the servers in `.mcpb` and `.dxt` files. To keep those files from starting, see [Restrict MCP servers](/docs/third-party/claude-desktop/extensions#restrict-mcp-servers).

A plugin's local MCP server runs as the user, who shouldn't be able to write to this directory, so have the server keep its caches and logs elsewhere, such as in the user's home folder. A server in a `.mcpb` or `.dxt` file also loses anything it saves in its own folder, because Claude Desktop unpacks the file again after each launch.
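
A server written in Python might choose its location as in this minimal sketch. The `state_dir` helper and the hidden folder layout are hypothetical, so follow your organization's convention if it has one.

```python
import tempfile
from pathlib import Path
from typing import Optional


def state_dir(server: str, kind: str, home: Optional[Path] = None) -> Path:
    """Hypothetical helper: create a per-user folder for caches or logs."""
    # Assumption: a hidden folder in the home directory, such as ~/.internal-search/logs.
    path = (home or Path.home()) / f".{server}" / kind
    path.mkdir(parents=True, exist_ok=True)
    return path


# Demo: a temporary folder stands in for the user's home folder.
with tempfile.TemporaryDirectory() as tmp:
    logs = state_dir("internal-search", "logs", home=Path(tmp))
    relative = logs.relative_to(tmp).as_posix()
    print(relative)  # .internal-search/logs
```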

## Install a plugin automatically

To install a plugin automatically for every user, set `installationPreference` in the plugin's `.claude-plugin/plugin.json`:

```json
{
  "name": "code-reviewer",
  "version": "1.0.0",
  "description": "Internal code review assistant",
  "installationPreference": "required"
}
```

* **`"available"` (default)**: users install the plugin themselves.
* **`"auto_install"`**: the plugin installs automatically. If a user uninstalls it, it stays uninstalled.
* **`"required"`**: the plugin installs automatically, and **Uninstall** is hidden. If a user's copy is removed, it reinstalls at the next sync.

A change takes effect at the next sync, which happens at launch or when a session starts.
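
To change the setting from a script without touching the manifest's other fields, you could use something like this sketch. The three values come from the list above, and the `set_preference` helper is hypothetical.

```python
import json
import tempfile
from pathlib import Path

PREFERENCES = {"available", "auto_install", "required"}


def set_preference(plugin: Path, preference: str) -> dict:
    """Hypothetical helper: update installationPreference in plugin.json."""
    if preference not in PREFERENCES:
        raise ValueError(f"Unknown installationPreference: {preference!r}")
    path = plugin / ".claude-plugin" / "plugin.json"
    # Read, modify, and write back so that the other fields are preserved.
    manifest = json.loads(path.read_text(encoding="utf-8"))
    manifest["installationPreference"] = preference
    path.write_text(json.dumps(manifest, indent=2) + "\n", encoding="utf-8")
    return manifest


# Demo on a temporary plugin folder.
with tempfile.TemporaryDirectory() as tmp:
    Path(tmp, ".claude-plugin").mkdir()
    Path(tmp, ".claude-plugin", "plugin.json").write_text('{"name": "code-reviewer"}')
    updated = set_preference(Path(tmp), "auto_install")
    print(updated)
```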

## Update or withdraw a plugin

To roll out a new version, update the plugin's files and change the `version` string in `version.json`. Users get the change at their next launch, even if the new version number is lower than the old one. Without `version.json`, Claude Desktop uses the folder's modification time instead.
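
Because a lower version also reaches users, the same step works for a rollback. This sketch uses a hypothetical `set_version` helper and assumes that `version.json` holds only the `version` key.

```python
import json
import tempfile
from pathlib import Path
from typing import Optional


def set_version(plugin: Path, version: str) -> Optional[str]:
    """Hypothetical helper: write version.json and return the previous version."""
    path = plugin / "version.json"
    previous = json.loads(path.read_text())["version"] if path.exists() else None
    if version == previous:
        raise ValueError("Change the version string to roll out an update")
    # Assumption: version.json holds no other keys, so overwriting it is safe.
    path.write_text(json.dumps({"version": version}) + "\n")
    return previous


# Demo: publish 1.2.3, then roll back to 1.2.2.
with tempfile.TemporaryDirectory() as tmp:
    set_version(Path(tmp), "1.2.3")
    replaced = set_version(Path(tmp), "1.2.2")
    print(replaced)  # 1.2.3
```

Write `version.json` after the plugin's other files, so that the new version string doesn't appear before the files it describes.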

To withdraw a plugin, remove its folder from `org-plugins/`. Claude Desktop 1.46388.1 or later unregisters each user's copy at the next sync. Earlier versions leave the copy installed.
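
A removal script should handle a plugin folder that is a symlink, as in this sketch with a hypothetical `withdraw_plugin` helper. It removes only the link in that case and leaves the target in place.

```python
import shutil
import tempfile
from pathlib import Path


def withdraw_plugin(org_plugins: Path, name: str) -> bool:
    """Hypothetical helper: remove one plugin; return False if it wasn't there."""
    # Reject names such as ".." or "a/b" that aren't a direct child folder.
    if name in ("", "..") or Path(name).name != name:
        raise ValueError(f"Not a plugin name: {name!r}")
    folder = org_plugins / name
    if folder.is_symlink():
        folder.unlink()  # remove the link, not its target
    elif folder.is_dir():
        shutil.rmtree(folder)
    else:
        return False
    return True


# Demo: the second call finds nothing left to remove.
with tempfile.TemporaryDirectory() as tmp:
    Path(tmp, "code-reviewer").mkdir()
    results = [withdraw_plugin(Path(tmp), "code-reviewer") for _ in range(2)]
    print(results)  # [True, False]
```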