# Overview
Source: https://claude.com/docs/third-party/claude-desktop/overview

Run Claude Desktop against your own cloud inference provider

Claude Desktop on third-party (3P) is a deployment mode of Claude Desktop that routes all model inference through a provider you configure: Google Cloud's Agent Platform, Amazon Bedrock, Microsoft Foundry, Claude Platform on AWS, Claude Models on Google Cloud (Anthropic managed), any compatible gateway you operate, or the Anthropic API directly.

You get the full Claude Desktop experience (the Claude and Code tabs, including file creation, multi-step research, and sub-agent coordination), and the provider you choose handles inference and billing. [Unified Claude](/docs/third-party/claude-desktop/unified-claude) combines chats and longer tasks in one place.

## Who it's for

Claude Desktop on 3P is designed for organizations whose security, regulatory, or contractual requirements prevent them from sending data through Anthropic's first-party products (claude.ai or the Claude API).

How much of your data reaches Anthropic depends on the provider you choose. On Google Cloud's Agent Platform and Amazon Bedrock, the cloud provider processes conversation data in the regions that your configuration allows. On Microsoft Foundry, Anthropic operates the Claude models, and residency depends on the Foundry deployment type. On the Claude API, Claude Platform on AWS, and Claude Models on Google Cloud (Anthropic managed), conversations are sent to Anthropic. Review [Data handling by provider](#data-handling-by-provider) and [Data residency and international deployment](#data-residency-and-international-deployment) before choosing a provider.

If your organization can use Anthropic's first-party products directly, [standard Claude Desktop](/docs/cowork/overview) on a Team or Enterprise plan is simpler to deploy and releases new features more quickly than Claude Desktop on 3P.

## Set up Claude Desktop on 3P

You install the Claude Desktop app and give it a configuration that points to your inference provider.

![Diagram of a deployment. The Enterprise Admin Console, an MDM profile, or a bootstrap server delivers your configuration to Claude Desktop on each user's device. Claude Desktop sends model requests to the inference provider that you choose.](https://mintcdn.com/claude-ai/OfGHVSmx8v2xN56x/images/third-party/diagrams/deployment-parts.svg?fit=max\&auto=format\&n=OfGHVSmx8v2xN56x\&q=85\&s=b496a93345c50a15306aebcfc60f508d)

> [!NOTE]
>
> To try Claude Desktop on 3P before a rollout, [set up a single machine](/docs/third-party/claude-desktop/installation#single-machine-setup).

**1. Check your devices**

Review the [system requirements](/docs/third-party/claude-desktop/installation#system-requirements), then [check device readiness](/docs/third-party/claude-desktop/installation#check-device-readiness).

**2. Prepare your inference provider**

Follow the guide for an [LLM gateway](/docs/third-party/claude-desktop/gateway), [Amazon Bedrock](/docs/third-party/claude-desktop/bedrock), [Amazon Bedrock Mantle](/docs/third-party/claude-desktop/mantle), [Claude Platform on AWS](/docs/third-party/claude-desktop/claude-platform-on-aws), [Google Cloud's Agent Platform](/docs/third-party/claude-desktop/vertex), [Claude Models on Google Cloud (Anthropic managed)](/docs/third-party/claude-desktop/google-cloud-anthropic-managed), [Microsoft Foundry](/docs/third-party/claude-desktop/foundry), or the [Claude API](/docs/third-party/claude-desktop/claude-api).

**3. Allow network access**

Allow the [required hosts](/docs/third-party/claude-desktop/firewall) through your firewall. If you plan to use the Enterprise Admin Console, also allow the [console's sign-in and configuration hosts](/docs/third-party/claude-desktop/admin-console#required-hosts). If your devices use a proxy, see [Network proxy](/docs/third-party/claude-desktop/network-proxy).

**4. Deliver the configuration**

[Choose a delivery model](/docs/third-party/claude-desktop/installation#choose-a-configuration-delivery-model), then follow the guide for the [Enterprise Admin Console](/docs/third-party/claude-desktop/admin-console), [MDM](/docs/third-party/claude-desktop/mdm), or a [bootstrap server](/docs/third-party/claude-desktop/bootstrap). If your provider is the Claude API, use MDM or a bootstrap server.

**5. Install the app**

[Install Claude Desktop](/docs/third-party/claude-desktop/installation#install-the-app) on users' devices, then [verify the deployment](/docs/third-party/claude-desktop/installation#verifying-the-deployment).
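
Steps 3 and 4 can be partly checked before a rollout. The following is a minimal sketch, assuming you copy the real host lists from the firewall and Enterprise Admin Console pages. The provider and delivery labels, the function names, and the use of port 443 are assumptions for illustration, not Claude Desktop configuration values.

```python
import socket
from typing import Iterable, List, Optional

# Hypothetical labels for the three delivery models.
DELIVERY_MODELS = {"admin-console", "mdm", "bootstrap"}


def delivery_problem(provider: str, delivery: str) -> Optional[str]:
    """Return a description of the problem, or None if the pairing is valid."""
    if delivery not in DELIVERY_MODELS:
        return f"unknown delivery model: {delivery}"
    # Step 4: the Claude API needs MDM or a bootstrap server.
    if provider == "claude-api" and delivery == "admin-console":
        return "use MDM or a bootstrap server with the Claude API"
    return None


def hosts_to_allow(
    required: Iterable[str], console: Iterable[str], delivery: str
) -> List[str]:
    """Step 3: add the console hosts only when the console delivers the config."""
    hosts = set(required)
    if delivery == "admin-console":
        hosts.update(console)
    return sorted(hosts)


def unreachable(
    hosts: Iterable[str], port: int = 443, timeout: float = 3.0
) -> List[str]:
    """Return the hosts that don't accept a direct TCP connection.

    Port 443 is an assumption; use the ports on the firewall page.
    """
    failed = []
    for host in hosts:
        try:
            with socket.create_connection((host, port), timeout=timeout):
                pass
        except OSError:  # Covers DNS failures, refusals, and timeouts.
            failed.append(host)
    return failed
```

Run `unreachable` from a device on the same network as your users. It opens direct connections, so it doesn't test a path that goes through a proxy.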

## Architecture

| Component | Standard Claude Desktop | Claude Desktop on 3P |
| - | - | - |
| Model inference | Anthropic API | Your configured provider endpoint (Google Cloud's Agent Platform, Amazon Bedrock, Microsoft Foundry, Claude Platform on AWS, Claude Models on Google Cloud (Anthropic managed), or gateway), or the Anthropic API |
| Web application | Loaded from claude.ai | Bundled inside the desktop app |
| User identity | Anthropic account | A random device identifier, plus an account where the deployment uses one (see [User identity and local data](/docs/third-party/claude-desktop/data-storage)) |
| Conversation storage | Anthropic backend | Local disk on the user's machine, and the remote host for [SSH remote sessions](/docs/third-party/claude-desktop/ssh-remote-sessions) |
| Code execution sandbox | Local VM | Local VM (identical) |
| Configuration | Admin console at claude.ai | OS-native configuration (MDM-managed or per-user), a bootstrap server, or the [Enterprise Admin Console](/docs/third-party/claude-desktop/admin-console) |

### Security posture

* **Conversation content goes only to your configured endpoint.** The app sends prompts, responses, files, and tool outputs only to your configured inference endpoint and stores them only on the local machine. If you enable [SSH remote sessions](/docs/third-party/claude-desktop/ssh-remote-sessions), Claude Code runs those sessions on a remote host, which also receives that content, sends it to your endpoint, and stores it. Remote MCP servers that you configure, and your OpenTelemetry collector if you opt in to exporting content, can also receive content. What happens to content at the endpoint depends on the provider, as described under [Data handling by provider](#data-handling-by-provider).
* **Sandboxed tool execution.** In tasks, shell commands run in a hardened VM, file access is scoped to your allowed folders, and web fetches are scoped to your egress allowlist. For Code sessions, see [Sandbox and file access in Code sessions](/docs/third-party/claude-desktop/code-sandbox).
* **Auditable telemetry.** [Crash reports and product analytics](/docs/third-party/claude-desktop/telemetry#telemetry-categories) are scrubbed of conversation and user data before they are sent to Anthropic, and you can fully disable them with configuration keys. Separately, you can export session activity to your own OpenTelemetry collector. By default the export carries metadata only; prompt and tool content is an explicit opt-in. If you turn on [skill scanning](/docs/third-party/claude-desktop/extensions#skill-scanning), the export also carries records of scan results, and a record's summary can quote the skill or plugin. On Claude Desktop 20.3155.0 or later, the export also carries [users' ratings of Claude's replies](/docs/third-party/claude-desktop/telemetry-export#what-the-export-carries), along with the comments that users type.
* **Centrally managed.** Configuration is delivered through your existing MDM (Jamf, Intune, Workspace ONE, Group Policy), a [bootstrap server](/docs/third-party/claude-desktop/bootstrap), or the [admin console](/docs/third-party/claude-desktop/admin-console). End users can't edit a configuration that MDM delivers, but they can switch away from it to standard Claude Desktop by signing in to claude.ai. On Claude Desktop 2.37337.0 or later, a user who signs in to any organization that uses the admin console can also move the device to that organization's configuration. To prevent both changes, restrict the device to Claude Desktop on 3P in the MDM profile, as described under [Restrict a device to one deployment mode](/docs/third-party/claude-desktop/mdm#restrict-a-device-to-one-deployment-mode).
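
The switching rules under **Centrally managed** depend on the app version and on the MDM restriction. This is a minimal sketch of a fleet audit, assuming versions are dot-separated integers and that your inventory records whether each device is restricted. The function and parameter names are hypothetical.

```python
from typing import List, Tuple


def parse_version(version: str) -> Tuple[int, ...]:
    """Split a dotted version into integers (assumes purely numeric parts)."""
    return tuple(int(part) for part in version.split("."))


# First version that lets a user move to another organization's configuration.
CONSOLE_MOVE_MIN = parse_version("2.37337.0")


def possible_switches(app_version: str, restricted_to_3p: bool) -> List[str]:
    """List what a user could switch an MDM-configured device to.

    restricted_to_3p is a hypothetical inventory field, not an MDM key.
    """
    if restricted_to_3p:
        return []  # The MDM restriction prevents both changes.
    switches = ["standard Claude Desktop"]
    if parse_version(app_version) >= CONSOLE_MOVE_MIN:
        switches.append("admin console configuration")
    return switches
```

Versions are compared as integer tuples because a string comparison would rank a hypothetical `2.9000.0` above `2.37337.0`.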

For a detailed treatment of the threat model, sandbox boundaries, and data flows, request access to the [Claude Cowork Desktop Security Architecture Overview](https://trust.anthropic.com/resources?s=2a7bbzo1lyymvdt551q7kl\&name=claude-cowork-desktop-security-architecture-overview) on Anthropic's Trust Center. For architecture, telemetry, and controls information specific to Claude Desktop on 3P, see the [Claude Desktop Security Overview (Third-party platforms)](https://trust.anthropic.com/resources?s=0c8rx4s7mm5ierz8ppetfs\&name=claude-cowork-security-overview-\(third-party-platforms\)) on the Trust Center.
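
To show what folder scoping means in practice, here is a minimal sketch of that kind of check. It is not the app's enforcement code: the function name is hypothetical.

```python
from pathlib import Path
from typing import Iterable


def path_allowed(path: str, allowed_folders: Iterable[str]) -> bool:
    """Return True if path is an allowed folder or lies inside one."""
    # resolve() collapses ".." segments and follows symlinks before comparing.
    target = Path(path).resolve()
    for folder in allowed_folders:
        root = Path(folder).resolve()
        if target == root or root in target.parents:
            return True
    return False
```

The check compares parsed values instead of string prefixes. A prefix check would wrongly accept `/srv/work-old` for the folder `/srv/work`.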

## Data handling by provider

Once conversation content reaches your inference endpoint, its handling depends on the provider you configured.

For Google Cloud's Agent Platform and Amazon Bedrock, the cloud provider governs data handling. See Google Cloud's [data governance](https://cloud.google.com/vertex-ai/generative-ai/docs/data-governance) and Amazon Bedrock's [data protection](https://docs.aws.amazon.com/bedrock/latest/userguide/data-protection.html) documentation.

Microsoft Foundry offers Claude models in two hosting options, Hosted on Azure and Hosted on Anthropic, and you choose one when you configure the model deployment in Microsoft Foundry. Under both options, Anthropic operates the Claude models and handles conversation data as an independent processor for Microsoft. Your use of Claude through Microsoft Foundry is subject to Anthropic's data use terms.

* Deployments hosted on Azure run inference in an Anthropic-operated service on Azure infrastructure, not in your Azure tenant. Anthropic processes prompts and completions on that infrastructure and stores retained content there, including content that Anthropic's safety systems flag for Anthropic to review. Operational data that contains no prompts or completions, such as safety classifier scores, identifiers, and usage and billing data, is stored on Anthropic's systems outside Azure.
* Deployments hosted on Anthropic send prompts and completions to Anthropic's own infrastructure for inference.

See [hosting options for Claude in Microsoft Foundry](https://platform.claude.com/docs/en/build-with-claude/claude-in-microsoft-foundry#hosting-options) for details.

On Claude Platform on AWS and Claude Models on Google Cloud (Anthropic managed), your users' conversations are sent to Anthropic and governed by Anthropic's [Commercial Terms of Service](https://www.anthropic.com/legal/commercial-terms).

For the Anthropic API, Anthropic processes conversation data under your Anthropic agreement, as described on the [Claude API](/docs/third-party/claude-desktop/claude-api) page. For an [LLM gateway](/docs/third-party/claude-desktop/gateway) you operate, data handling depends on the upstream provider your gateway routes each request to.
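
The rules in this section amount to a lookup, with the gateway as the one indirect case. This is a minimal sketch that restates them, using hypothetical provider labels. It assumes [data sharing](#hipaa) is off on Google Cloud's Agent Platform.

```python
from typing import Iterable, Set

# Keys are hypothetical labels, not Claude Desktop configuration values.
PROCESSOR = {
    "google-agent-platform": "Google Cloud",  # Assumes data sharing is off.
    "bedrock": "AWS",
    "foundry-hosted-on-azure": "Anthropic",  # Runs on Azure infrastructure.
    "foundry-hosted-on-anthropic": "Anthropic",
    "claude-platform-on-aws": "Anthropic",
    "google-cloud-anthropic-managed": "Anthropic",
    "claude-api": "Anthropic",
}


def processors(provider: str, upstreams: Iterable[str] = ()) -> Set[str]:
    """Return who may process conversation content for this provider."""
    if provider != "gateway":
        return {PROCESSOR[provider]}
    # A gateway inherits the handling of every upstream it can route to.
    result = {PROCESSOR[upstream] for upstream in upstreams}
    if not result:
        raise ValueError("list the gateway's upstream providers")
    return result
```

For example, a gateway that normally routes to Amazon Bedrock but falls back to the Claude API has both AWS and Anthropic as processors, so include fallback routes in the upstream list.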

## Data residency and international deployment

**Google Cloud's Agent Platform and Amazon Bedrock:** Inference requests go directly from the user's machine to the regional endpoint you configure. Conversation data goes only to that endpoint, to local disk, to the remote host for SSH remote sessions, and optionally to your configured OpenTelemetry collector. Residency is determined by:

1. The cloud region you select for inference and, on Amazon Bedrock, the [prefix of the inference profile](/docs/third-party/claude-desktop/bedrock#configuration-keys)
2. The physical location of the user's device, where conversations are persisted
3. The physical location of any [SSH remote session](/docs/third-party/claude-desktop/ssh-remote-sessions) host, which sends that session's inference requests and stores its conversation
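
A residency requirement holds only if all three factors meet it. This minimal sketch reports the factors that fall outside an allowed set of geographies. The class, field names, and geography labels are hypothetical, and it assumes you have already mapped your region and inference profile to geographies.

```python
from dataclasses import dataclass, field
from typing import List, Set, Tuple


@dataclass
class UserDeployment:
    """Hypothetical inventory record for one user."""

    inference: Set[str]  # Every geography the region or profile can use.
    device: str  # Where conversations are persisted.
    ssh_hosts: List[str] = field(default_factory=list)


def violations(d: UserDeployment, allowed: Set[str]) -> List[Tuple[str, str]]:
    """Return (factor, geography) pairs that fall outside the allowed set."""
    locations = [("inference", geo) for geo in sorted(d.inference)]
    locations.append(("device", d.device))
    locations.extend(("ssh host", geo) for geo in d.ssh_hosts)
    return [(factor, geo) for factor, geo in locations if geo not in allowed]
```

For example, a user with EU inference and an EU laptop still fails an EU-only requirement if their SSH host is in the US.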

For multi-region organizations, deploy a separate MDM configuration profile for each geography so that each group of users sends inference requests to an endpoint in its own region. Google Cloud's Agent Platform and Amazon Bedrock each offer Claude models in EU, UK, and Asia Pacific regions; consult your provider's model-availability documentation for the current list.
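
One way to keep per-geography profiles consistent is to generate them from shared settings. In this minimal sketch, the `example_*` keys are placeholders, so take the real key names from the [configuration reference](/docs/third-party/claude-desktop/configuration). The AWS regions are illustrative, and model availability in them is an assumption to verify.

```python
import json
from typing import Dict

# Placeholder key, not a real Claude Desktop configuration key.
BASE = {"example_provider": "bedrock"}

# Illustrative regions; confirm model availability with your provider.
REGION_BY_GEOGRAPHY = {
    "eu": "eu-central-1",
    "uk": "eu-west-2",
    "apac": "ap-northeast-1",
}


def build_profiles(
    base: Dict[str, str], regions: Dict[str, str]
) -> Dict[str, Dict[str, str]]:
    """Copy the shared settings once per geography and set its region."""
    return {
        geography: {**base, "example_region": region}  # Placeholder key.
        for geography, region in regions.items()
    }


profiles = build_profiles(BASE, REGION_BY_GEOGRAPHY)
print(json.dumps(profiles, indent=2))
```

There is deliberately no default profile: a geography missing from the map gets no profile instead of an out-of-region endpoint.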

**Microsoft Foundry:** Residency is set by the [hosting option and deployment type](https://platform.claude.com/docs/en/build-with-claude/claude-in-microsoft-foundry#hosting-options) you select when you deploy the model in Microsoft Foundry. Deployments hosted on Azure offer two deployment types: Global Standard, which may run inference in any available region, and US Data Zone Standard, which keeps inference within the United States. Deployments hosted on Anthropic offer Global Standard only. Conversation history is stored on the user's device, and on the remote host for [SSH remote sessions](/docs/third-party/claude-desktop/ssh-remote-sessions).

**Claude Platform on AWS:** Your workspace's AWS region sets the address that Claude Desktop calls, not where inference runs. To keep inference in the United States on Claude 4.6 and later models, set the workspace's [default inference geography](https://platform.claude.com/docs/en/manage-claude/data-residency#workspace-level-restrictions) to `us` and allow only `us`. If you need AWS to be the sole data processor, use [Amazon Bedrock](/docs/third-party/claude-desktop/bedrock).

**Claude Models on Google Cloud (Anthropic managed):** Every workspace uses `global` as its [default inference geography](https://platform.claude.com/docs/en/manage-claude/data-residency#workspace-level-restrictions), and the setting is read-only. To select a region for inference, use [Google Cloud's Agent Platform](/docs/third-party/claude-desktop/vertex).
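
For a US-only inference requirement, the rules for these last three providers can be compared side by side. This is a minimal sketch that restates them, with hypothetical provider labels and parameter names. It covers inference only, not where devices store conversation history.

```python
from typing import FrozenSet, Tuple


def inference_pinned_to_us(
    provider: str,  # Hypothetical label, as are the parameters below.
    hosting: str = "",
    deployment_type: str = "",
    model_version: Tuple[int, int] = (0, 0),
    default_geo: str = "global",
    allowed_geos: FrozenSet[str] = frozenset(),
) -> bool:
    """Return True if the settings keep inference in the United States."""
    if provider == "foundry":
        # Only Azure-hosted deployments offer US Data Zone Standard.
        return hosting == "azure" and deployment_type == "US Data Zone Standard"
    if provider == "claude-platform-on-aws":
        # The workspace's AWS region is absent: it sets only the address called.
        return (
            model_version >= (4, 6)
            and default_geo == "us"
            and allowed_geos == {"us"}
        )
    if provider == "google-cloud-anthropic-managed":
        return False  # The default geography is global and read-only.
    raise ValueError(f"not covered by this sketch: {provider}")
```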

## Public sector and highly regulated environments

This section applies when using Google Cloud's Agent Platform or Amazon Bedrock.

Because inference runs in your cloud tenant, Claude Desktop on 3P operates inside the compliance boundary that your provider and region give you.

The desktop application itself also connects to Anthropic-operated hosts. [Turn off connections to Anthropic](/docs/third-party/claude-desktop/telemetry#turn-off-connections-to-anthropic) lists each connection, what it carries, and how to turn it off. Even with all of them turned off, [some connections to Anthropic can remain](/docs/third-party/claude-desktop/telemetry#connections-to-anthropic-that-remain) for the standard installer's downloads, the Enterprise Admin Console, and optional features. Apart from these connections, your inference provider determines the compliance posture of your deployment.

## HIPAA

For Google Cloud's Agent Platform and Amazon Bedrock, Claude Desktop on 3P does not send user data, prompts, or completions to Anthropic, so Anthropic does not interact with protected health information (PHI) that a user may upload. The app transmits that data only to your cloud service provider and to any remote MCP servers you choose to configure. For a HIPAA-compliant solution, make sure you have a business associate agreement (BAA) in place with your cloud service provider, and review any MCP servers for HIPAA compliance before connecting them to Claude Desktop on 3P.

An exception applies on Google Cloud's Agent Platform: when your organization turns on [data sharing](https://platform.claude.com/docs/en/build-with-claude/claude-models-on-google-cloud/google-managed#data-sharing) for a Claude model, Anthropic gets access to your users' prompts to that model and to the model's responses. Some models, such as Claude Opus 5.6, require data sharing unless your Google Cloud project is approved to use them with zero data retention.

Anthropic's API accessed through Microsoft Foundry (Hosted on Anthropic or Hosted on Azure) is an Eligible Service, as long as you have the HIPAA configuration enabled. Either option requires a BAA with Anthropic. See Anthropic's [Trust Center](https://trust.anthropic.com/resources?s=l1wrssd9hsbi4gak0tp5a6\&name=%5Banthropic%5D-hipaa-ready-offering-implementation-guide) for more detail on implementation.

Claude Code and Cowork through Microsoft Foundry aren't Eligible Services, even with the HIPAA configuration enabled, so keep PHI out of Code and Cowork sessions that use Microsoft Foundry. This includes messages sent from the home screen. [Unified Claude](/docs/third-party/claude-desktop/unified-claude) is on by default, and it starts a task, which is a Cowork session, for each of those messages.

Anthropic's BAA doesn't cover Claude Desktop on Claude Platform on AWS or Claude Models on Google Cloud (Anthropic managed), even with HIPAA readiness enabled. Keep PHI out of sessions that use these providers.
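
The conditions in this section can be collected into one checklist. This minimal sketch lists the stated reasons to keep PHI out of a session, or to review the setup first. All labels and field names are hypothetical, and an empty result means only that none of these conditions applied.

```python
from dataclasses import dataclass
from typing import List


@dataclass
class Setup:
    """Hypothetical description of one deployment and session."""

    provider: str
    session: str = "other"  # "code", "cowork", "home-screen", or "other"
    unified_claude: bool = True  # On by default.
    baa_with_cloud: bool = False
    baa_with_anthropic: bool = False
    hipaa_configuration: bool = False
    mcp_servers_reviewed: bool = False
    data_sharing: bool = False


def phi_flags(s: Setup) -> List[str]:
    """Return the conditions from this section that apply to the setup."""
    flags = []
    if s.provider in ("google-agent-platform", "bedrock"):
        if not s.baa_with_cloud:
            flags.append("no BAA with the cloud service provider")
        if not s.mcp_servers_reviewed:
            flags.append("MCP servers not reviewed")
        if s.provider == "google-agent-platform" and s.data_sharing:
            flags.append("data sharing gives Anthropic access to content")
    elif s.provider == "foundry":
        # With Unified Claude on, a home screen message starts a Cowork session.
        starts_task = s.session == "home-screen" and s.unified_claude
        if s.session in ("code", "cowork") or starts_task:
            flags.append("Code and Cowork aren't Eligible Services")
        if not s.hipaa_configuration:
            flags.append("HIPAA configuration not enabled")
        if not s.baa_with_anthropic:
            flags.append("no BAA with Anthropic")
    elif s.provider in ("claude-platform-on-aws", "google-cloud-anthropic-managed"):
        flags.append("not covered by Anthropic's BAA")
    else:
        flags.append("provider not addressed in this section")
    return flags
```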

## Next steps

* [Installation and setup](/docs/third-party/claude-desktop/installation): Roll out Claude Desktop on 3P to your organization, or configure a single machine for evaluation.
* [Configuration reference](/docs/third-party/claude-desktop/configuration): Every managed-configuration key and what it does.
* [Extensions](/docs/third-party/claude-desktop/extensions): Deploy MCP servers, plugins, skills, and hooks across your fleet.
* [Telemetry](/docs/third-party/claude-desktop/telemetry): What the app sends to Anthropic, how to turn it off, and where to find the firewall rules.