# Set up a plugin marketplace
Source: https://claude.com/docs/third-party/claude-desktop/plugin-marketplaces

Distribute plugins to Claude Desktop on 3P from a git repository or an HTTPS host, install them automatically, and roll out updates.

A plugin marketplace is a catalog file (`marketplace.json`) that lists Claude plugins, and it's the recommended way to distribute your organization's plugins. You host the marketplace [in a git repository](#create-the-marketplace-repository) or [over HTTPS](#host-the-marketplace-over-https-instead-of-git), then [add it to your configuration](#configure-the-marketplace). Claude Desktop keeps each device in sync, in both the Claude and Code tabs.

> [!NOTE]
>
> If devices can't reach a git server or an HTTPS file host, [deploy plugins from a directory](/docs/third-party/claude-desktop/organization-plugins) instead.

## Create the marketplace repository

**1. Install git on each device**

Install Git for Windows on Windows, the Xcode Command Line Tools on macOS, and the `git` package on Linux. In Claude Desktop 20.12914.0 or later, you can skip this step unless an entry sets `credentialKind` to `"userGit"`. Marketplaces that users add in **Code** still need Git.

**2. Add your plugins to a repository**

Put each plugin in its own folder, such as `plugins/expense-policy`. Commit the plugin's files as regular files, because Claude Desktop doesn't fetch git submodules or files stored in Git Large File Storage (LFS).

If the plugin's hooks or MCP servers import npm packages, commit the plugin's `node_modules` folder too, because Claude Desktop doesn't run `npm install` for plugins from your marketplace.
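
You can catch these problems before you publish. The following is a minimal sketch, assuming that your plugins are in a `plugins/` folder and declare npm packages under `dependencies` in `package.json`. The function name `find_unfetched_content` is hypothetical.

```python
import json
from pathlib import Path


def find_unfetched_content(repo: Path) -> list[str]:
    """Hypothetical check: list content that devices wouldn't receive."""
    problems = []

    # Git records submodules in .gitmodules at the repository's root.
    if (repo / ".gitmodules").is_file():
        problems.append(".gitmodules: the repository uses submodules")

    # Git LFS tracks files through filter=lfs in any .gitattributes file.
    for attributes in sorted(repo.rglob(".gitattributes")):
        lines = attributes.read_text(encoding="utf-8").splitlines()
        for number, line in enumerate(lines, start=1):
            if not line.lstrip().startswith("#") and "filter=lfs" in line.split():
                where = attributes.relative_to(repo).as_posix()
                problems.append(f"{where}:{number}: tracked by Git LFS")

    # Assumption: each plugin is a direct child of plugins/.
    for package in sorted(repo.glob("plugins/*/package.json")):
        manifest = json.loads(package.read_text(encoding="utf-8"))
        if manifest.get("dependencies") and not (package.parent / "node_modules").is_dir():
            problems.append(f"{package.parent.name}: node_modules is missing")

    return problems
```

Run the check on a fresh clone, because your working copy can hold a `node_modules` folder that `.gitignore` keeps out of the repository.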

**3. List the plugins**

Create this file at the repository's root, in [Claude Code's marketplace format](https://code.claude.com/docs/en/plugin-marketplaces):

```json .claude-plugin/marketplace.json
{
  "name": "acme-internal",
  "owner": { "name": "Acme IT" },
  "plugins": [
    {
      "name": "expense-policy",
      "source": "./plugins/expense-policy",
      "description": "Answers questions about Acme travel and expense policy"
    }
  ]
}
```

The marketplace `name` can have up to 128 ASCII letters, digits, periods, underscores, and hyphens. It must start with a letter or digit and can't end with a period. The names `unknown`, `org`, and `org-provisioned` are reserved.
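
As a sketch, these naming rules fit in one check. The function name is hypothetical, and reserved names match in any letter case.

```python
import re

# One letter or digit, then up to 127 more allowed characters (128 in all).
NAME_PATTERN = re.compile(r"[A-Za-z0-9][A-Za-z0-9._-]{0,127}")
RESERVED_NAMES = {"unknown", "org", "org-provisioned"}


def is_valid_marketplace_name(name: str) -> bool:
    """Hypothetical check of the marketplace name rules."""
    return (
        NAME_PATTERN.fullmatch(name) is not None
        and not name.endswith(".")
        # Reserved names are rejected in any casing.
        and name.lower() not in RESERVED_NAMES
    )


print(is_valid_marketplace_name("acme-internal"))  # True
print(is_valid_marketplace_name("acme."))  # False
```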

> [accordion] List a plugin from another repository
>
> A plugin's `source` can point at another git repository on your marketplace's git host, `github.com`, `gitlab.com`, or `bitbucket.org`. Give the `source` a full commit SHA in `sha` if your organization doesn't control that repository.
>
> * **Credential**: Claude Desktop uses your [marketplace credential](#marketplace-credentials) for the clone only if the plugin's repository is on the same git host as your marketplace. On a host that many organizations share, such as `github.com`, both repositories must also have the same owner.
> * **Automatic installation**: if your marketplace has a credential and no [pin](#pin-the-marketplace), a plugin without `sha` installs at its newest commit. In other marketplaces, including Anthropic's, the plugin installs automatically only with a full commit SHA in `sha`. Users can still install it themselves.
> * **Updates**: when you push a change to a plugin's own repository, devices don't get it until the marketplace changes, a user refreshes the marketplace, or a user updates the plugin.

## Host the marketplace over HTTPS instead of git

You can serve a marketplace as static files from a web server, artifact repository, or object store, so devices don't need git. The fetch goes through the same proxy and TLS path as the rest of the app.

1. Package each plugin as a zip archive, with the plugin and its `.claude-plugin/plugin.json` at the root.
   * If the plugin's hooks or MCP servers import npm packages, include the plugin's `node_modules` folder, because Claude Desktop doesn't run `npm install` for plugins from your marketplace.
   * Put the files themselves in the archive, not symbolic links. Claude Desktop 20.10192.0 or later replaces a symbolic link with a copy of the file that the link points to, if that file is in the same archive. Earlier versions replace the link with a text file that holds only the path of the other file.
2. List each archive's `url` and `sha256` in `marketplace.json`.
3. Serve the archives and `marketplace.json` from the same HTTPS origin. Claude Desktop sends the [marketplace credential](#marketplace-credentials) only to that origin.

```json marketplace.json
{
  "name": "acme-internal",
  "owner": { "name": "Acme IT" },
  "plugins": [
    {
      "name": "expense-policy",
      "description": "Answers questions about Acme travel and expense policy",
      "source": {
        "source": "archive",
        "url": "https://plugins.acme.example.com/claude/expense-policy-1.3.0.zip",
        "sha256": "9f2c04d1...b8e7 (64-character hex SHA-256 of the zip)"
      }
    }
  ]
}
```
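
One way to produce the archive and its `source` object is the following sketch. The function `package_plugin` and its parameters are hypothetical, and the sketch assumes that the plugin's symbolic links don't form a cycle and that the archive is written outside the plugin's folder.

```python
import hashlib
import os
import zipfile
from pathlib import Path


def package_plugin(plugin_dir: Path, archive: Path, base_url: str) -> dict:
    """Hypothetical helper: zip a plugin and return its archive source."""
    if not (plugin_dir / ".claude-plugin" / "plugin.json").is_file():
        raise FileNotFoundError("missing .claude-plugin/plugin.json")

    with zipfile.ZipFile(
        archive, "w", zipfile.ZIP_DEFLATED, strict_timestamps=False
    ) as bundle:
        # followlinks=True walks into linked folders.
        # Assumption: the links don't form a cycle.
        for folder, subfolders, files in os.walk(plugin_dir, followlinks=True):
            subfolders.sort()  # Keep the entry order stable between runs.
            for name in sorted(files):
                path = Path(folder) / name
                # write() follows a file link and stores the target's contents.
                # Relative names keep the plugin at the archive's root.
                bundle.write(path, path.relative_to(plugin_dir).as_posix())

    return {
        "source": "archive",
        "url": f"{base_url.rstrip('/')}/{archive.name}",
        "sha256": hashlib.sha256(archive.read_bytes()).hexdigest(),
    }
```

Upload the exact file that you hashed. A rebuilt zip can have a different digest even when the plugin's contents are the same, because zip entries store file timestamps.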

Claude Desktop verifies each archive's `sha256` before unpacking it. If an archive fails to download or fails its digest check, Claude Desktop doesn't install that archive, and the marketplace's other plugins stay available. A device that already has the plugin keeps the earlier version. In versions before 19.39161.0, a single failed archive makes the app install nothing from that fetch and retry on the next sync.

A plugin's `source` can also point at a git repository. Claude Desktop clones that repository without a credential, so your perimeter firewall must allow the repository's host. Before Claude Desktop 20.12914.0, the device also needs Git. The plugin installs automatically only when its `source` has a full commit SHA in `sha`.

## Configure the marketplace

Add the marketplace where you manage your configuration:

> [tab] MDM or bootstrap server
>
> Add an entry to [`allowedPluginMarketplaces`](/docs/third-party/claude-desktop/configuration#allowedpluginmarketplaces). This example has one GitHub marketplace and one HTTPS marketplace:
>
> ```json
> [
>   {
>     "source": "github",
>     "repo": "acme-corp/claude-plugins",
>     "ref": "a1b2c3d4e5f6a7b8c9d0e1f2a3b4c5d6e7f8a9b0",
>     "credentialKind": "userGit",
>     "installationPreference": "auto_install"
>   },
>   {
>     "source": "url",
>     "url": "https://plugins.acme.example.com/claude/marketplace.json",
>     "credentialKind": "inferenceCredential",
>     "installationPreference": "available"
>   }
> ]
> ```
>
> In a macOS profile or the Windows registry, [encode the array as a string](/docs/third-party/claude-desktop/configuration-format#value-types). On Windows, use the [same registry hive](/docs/third-party/claude-desktop/mdm#4-deploy-the-configuration) as the rest of your configuration, because the app ignores user policy when machine policy is present.

> [tab] Enterprise Admin Console
>
> In **Organization settings**, go to the [**Plugins** page under **Desktop 3P**](/docs/third-party/claude-desktop/admin-console#plugin-marketplaces). Under **Plugin marketplaces**, click **Add**, fill in the entry, and click **Save changes**.

> [tab] In-app configuration
>
> In the [in-app configuration window](/docs/third-party/claude-desktop/in-app-configuration), go to **Plugins**, click **Add marketplace**, and choose **Blank**, **GitHub repo**, **Git URL**, or **Marketplace URL**. The form validates the entry and exports the encoded JSON for you.
>
> In Claude Desktop 20.3155.0 or later, click **Validate** in the entry to check the marketplace itself. Claude Desktop fetches the marketplace without installing anything, and tells you why it can't load, which of its plugins Claude Desktop would leave out, and which [plugin levels](#set-a-level-for-each-plugin) have no effect.
>
> ![In-app configuration window Plugins section showing the plugin marketplaces card with an open Add marketplace menu offering Blank, GitHub repo, and Git URL, above the organization plugins folder path with two loaded plugins.](https://mintcdn.com/claude-ai/JnLDSb03Rtghdgpj/images/third-party/config-window-plugin-marketplaces.png?fit=max\&auto=format\&n=JnLDSb03Rtghdgpj\&q=85\&s=a9bdd6d5bdbf22716340aedf1cc2d16b)
>
> The Plugins section of the in-app configuration window, with the Add marketplace menu and the organization plugins folder.
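
If you build a macOS profile or registry policy by script, you encode the array as a string yourself. This is a minimal sketch, assuming that the string is the array serialized as JSON; check the [value types](/docs/third-party/claude-desktop/configuration-format#value-types) page for the exact rules. The property list holds only this one key and isn't a complete profile.

```python
import json
import plistlib

entries = [
    {
        "source": "url",
        "url": "https://plugins.acme.example.com/claude/marketplace.json",
        "credentialKind": "inferenceCredential",
        "installationPreference": "available",
    }
]

# Assumption: the string value is the array serialized as compact JSON.
encoded = json.dumps(entries, separators=(",", ":"))

# plistlib escapes XML characters such as & and < inside the string.
# A real profile wraps this key in its own payload structure.
plist_fragment = plistlib.dumps({"allowedPluginMarketplaces": encoded}).decode("utf-8")

print(encoded)
print(plist_fragment)
```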

The marketplace appears as its own section of the **Plugins** page in Claude Desktop, labeled **Managed by your organization**. It replaces a user-added marketplace that has the same `repo`, `url`, or `name`.

Each entry takes these fields:

| Field | Description |
| - | - |
| `source` | Required. `"github"`, `"git"` for another git host, or `"url"` for a marketplace hosted over HTTPS. |
| `repo` | For `github` sources, the repository as `owner/name` |
| `url` | The HTTPS clone URL, or the address of `marketplace.json`. Leave out credentials, any query string, and any `user@` before the host name. |
| `ref` | For git sources, a branch, a tag, or a full 40-character commit SHA |
| `syncRef` | For a [pinned](#pin-the-marketplace) git source, the branch or tag in which the in-app configuration window of Claude Desktop 20.24353.0 or later looks for a newer commit. It doesn't change which version devices get. |
| `path` | For git sources, the subdirectory that holds `.claude-plugin`, if it isn't the root |
| `manifestSha256` | For `url` sources, the hex SHA-256 of `marketplace.json`. Claude Desktop refuses a file with any other digest. |
| `expectedName` | Claude Desktop rejects the fetch unless the `name` in `marketplace.json` matches exactly, so a renamed marketplace can't silently replace another |
| `credentialKind` | [How Claude Desktop authenticates](#marketplace-credentials) |
| `credentialHelper` | The path of your [helper](#how-a-marketplace-credential-helper-runs). Required, and only valid, when `credentialKind` is `"credentialHelper"`. |
| `installationPreference` | [Whether plugins install automatically](#marketplace-installation-preferences) |
| `plugins` | [A level for each plugin](#set-a-level-for-each-plugin). Valid only when `installationPreference` is `"by_plugin"`. |
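
The rules in this table can be sketched as a pre-deployment check. The function `check_entry` is hypothetical and isn't the app's own validation. It assumes that `github` sources require `repo`, and that `git` and `url` sources require `url`.

```python
import re
from urllib.parse import urlsplit


def check_entry(entry: dict) -> list[str]:
    """Hypothetical lint for one allowedPluginMarketplaces entry."""
    source = entry.get("source")
    if source not in ("github", "git", "url"):
        return ["source must be github, git, or url"]

    errors = []
    if source == "github":
        # Assumption: repo is required for github sources.
        if not re.fullmatch(r"[^/]+/[^/]+", entry.get("repo", "")):
            errors.append("repo must be owner/name")
    else:
        # Assumption: url is required for git and url sources.
        parts = urlsplit(entry.get("url", ""))
        if parts.scheme != "https" or not parts.hostname:
            errors.append("url must be an HTTPS address")
        if "@" in parts.netloc or parts.query:
            errors.append("url can't hold credentials or a query string")

    if source == "url":
        # These fields apply to git sources only.
        for field in ("ref", "syncRef", "path"):
            if field in entry:
                errors.append(f"{field} is for git sources")
    elif "manifestSha256" in entry:
        errors.append("manifestSha256 is for url sources")

    # credentialHelper is required with, and valid only with, its kind.
    uses_helper = entry.get("credentialKind") == "credentialHelper"
    if uses_helper != ("credentialHelper" in entry):
        errors.append("credentialHelper and credentialKind don't match")

    if "plugins" in entry and entry.get("installationPreference") != "by_plugin":
        errors.append("plugins needs installationPreference by_plugin")
    return errors
```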

## Marketplace installation preferences

Set `installationPreference` to choose how the marketplace's plugins reach users:

| Value | Behavior |
| - | - |
| `"available"` (default) | Users install the plugins that they want |
| `"auto_install"` | Every plugin installs automatically, including plugins that you add later. A plugin that a user uninstalls stays uninstalled. |
| `"required"` | Every plugin installs automatically, and users can't uninstall or disable it |
| `"by_plugin"` | Each plugin has [a level of its own](#set-a-level-for-each-plugin). Requires Claude Desktop 20.3155.0 or later. |

With `"auto_install"` or `"required"`, Claude Desktop leaves out any plugin whose archive has no `sha256`.

### Set a level for each plugin

In Claude Desktop 20.3155.0 or later, you can give the plugins of one marketplace different levels. Set the entry's `installationPreference` to `"by_plugin"`, and list the plugins under `plugins`, by their names in `marketplace.json` and in the same letter case:

```json
{
  "source": "github",
  "repo": "acme-corp/claude-plugins",
  "ref": "a1b2c3d4e5f6a7b8c9d0e1f2a3b4c5d6e7f8a9b0",
  "credentialKind": "userGit",
  "installationPreference": "by_plugin",
  "plugins": {
    "deploy-guard": "required",
    "expense-policy": "auto_install",
    "old-reports": "not_available",
    "*": "available"
  }
}
```

* **`"available"`, `"auto_install"`, and `"required"`**: these levels do for one plugin what they do for a whole marketplace. `"auto_install"` and `"required"` need the same [pin](#pin-the-marketplace).
* **`"not_available"`**: Claude Desktop hides the plugin, and stops loading it for users who already have it. Claude Desktop also hides a plugin if it can't read the level, for example because the level is misspelled. If you misspell the plugin's name instead, the level has no effect, and the plugin gets the level of `"*"`. To find such names, click **Validate** in the in-app configuration window.
* **`"*"`**: sets the level of every plugin that you don't name. If you leave `"*"` out, users can install those plugins themselves, unless [`marketplace.json` on a trusted origin](#per-plugin-auto-install-from-a-trusted-origin) sets another level.
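
These rules can be modeled roughly as follows. Both function names are hypothetical. The sketch ignores pins, levels from a trusted origin, and an unreadable `"*"` level.

```python
LEVELS = ("available", "auto_install", "required", "not_available")


def plugin_level(entry: dict, name: str) -> str:
    """Hypothetical model of the level that a by_plugin entry gives a plugin."""
    levels = entry.get("plugins", {})
    # An exact, case-sensitive name wins, then "*", then "available".
    if name not in levels:
        return levels.get("*", "available")
    level = levels[name]
    # An unreadable level hides the plugin.
    return level if level in LEVELS else "not_available"


def names_without_effect(entry: dict, marketplace_names: list[str]) -> list[str]:
    """List configured names that match no plugin in marketplace.json."""
    return sorted(set(entry.get("plugins", {})) - set(marketplace_names) - {"*"})


entry = {"plugins": {"deploy-guard": "requierd", "Expense-Policy": "required", "*": "available"}}
print(plugin_level(entry, "deploy-guard"))  # not_available (misspelled level)
print(plugin_level(entry, "expense-policy"))  # available (name differs in case)
```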

> [!WARNING]
>
> Update every device before you set `"by_plugin"`. Earlier versions of Claude Desktop ignore the whole entry: they add no plugins from the marketplace, and a device that already has the marketplace keeps its plugins, including the ones that you set to `"not_available"`. A [Claude apps gateway](https://code.claude.com/docs/en/claude-apps-gateway) fails to start with `"by_plugin"` in its configuration, so don't use the value there.

### Pin the marketplace

A pin sets exactly which version devices get. To pin a git marketplace, set `ref` to a full commit SHA. To pin a `url` marketplace, set `manifestSha256`. An unpinned git marketplace follows the branch or tag in `ref`, or the default branch if you leave `ref` out.
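
The following sketch shows one way to find both kinds of pin values. The function names are hypothetical, and the sketch assumes that `git` is on your `PATH` and that your local `marketplace.json` is byte-for-byte the file that your server returns.

```python
import hashlib
import subprocess
from pathlib import Path


def commit_for_ref(ls_remote_output: str, ref: str) -> str:
    """Find the commit for a full ref name, such as refs/heads/main."""
    refs = {}
    for line in ls_remote_output.splitlines():
        sha, name = line.split("\t", 1)
        refs[name] = sha
    # An annotated tag has its own object ID; the ^{} line holds the commit.
    return refs.get(ref + "^{}") or refs[ref]


def git_pin(repository_url: str, ref: str) -> str:
    """Hypothetical helper: the value for ref in a pinned git entry."""
    result = subprocess.run(
        ["git", "ls-remote", repository_url],
        check=True,
        capture_output=True,
        text=True,
    )
    return commit_for_ref(result.stdout, ref)


def url_pin(manifest: Path) -> str:
    """Hypothetical helper: the value for manifestSha256."""
    # Assumption: the server returns these exact bytes.
    return hashlib.sha256(manifest.read_bytes()).hexdigest()
```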

In Claude Desktop 20.24353.0 or later, the [in-app configuration window](/docs/third-party/claude-desktop/in-app-configuration) can pin a git marketplace for you. When you turn off the marketplace's **Sync automatically** switch, the window sets `ref` to the newest commit. When you turn the switch on again, the window removes the pin. So for a marketplace that needs a pin to install automatically, turning the switch off starts automatic installs, and turning it on stops them.

> [!WARNING]
>
> The plugins of an `"auto_install"` or `"required"` marketplace reach every device without prompting the user, and the plugins' hooks and programs run there. Without a pin, whoever can change the marketplace or runs its server decides what runs on every device. To approve each version before devices get it, set a pin.

Some marketplaces need a pin to install automatically, and behave as `"available"` without one:

| Marketplace | Pin |
| - | - |
| Git repository on a [public host](#public-hosts), if the repository is public or the entry has no credential | Required |
| `url` marketplace on a public host | Required |
| Private git repository with a `"userGit"` or `"credentialHelper"` credential | Optional |
| Git repository or `url` marketplace on any other host | Optional |
| [Some of Anthropic's marketplaces](#anthropic-marketplaces), although they're public | Optional |

Claude Desktop treats a public host that isn't [on its list](#public-hosts) as your organization's own server, so pin an entry on any host where people outside your organization can publish.

> [accordion] Public hosts
>
> Claude Desktop treats these hosts and their subdomains as public:
>
> * **Code hosts**: `github.com`, `gitlab.com`, `bitbucket.org`, `dev.azure.com`, `visualstudio.com`, `codeberg.org`, `sr.ht`, `gitea.com`, `gitee.com`, `huggingface.co`
> * **File hosts**: `githubusercontent.com`, `github.io`, `gitlab.io`, `bitbucket.io`, `codeberg.page`, `jsdelivr.net`, `unpkg.com`, `pages.dev`, `workers.dev`, `r2.dev`, `netlify.app`, `vercel.app`, `web.app`, `firebaseapp.com`, `cloudfront.net`, `digitaloceanspaces.com`, `amazonaws.com`, `amazonaws.com.cn`, `googleapis.com`, `core.windows.net`
>
> On the code hosts, Claude Desktop checks at each fetch that an unpinned repository with a credential is private before it installs plugins automatically. [Anthropic's marketplaces that need no pin](#anthropic-marketplaces) skip this check. On any other host, such as your own GitLab or GitHub Enterprise server, Claude Desktop doesn't check, so the plugins install and update even if anyone can read the repository.

> [accordion] Anthropic's marketplaces that need no pin
>
> The pin is optional for a `github` entry whose `repo` is `anthropics/knowledge-work-plugins`, `anthropics/financial-services`, `anthropics/claude-for-legal`, or `anthropics/life-sciences`, if the entry has no `ref`. Every device then follows the newest version that Anthropic publishes. With a branch or tag in `ref`, the entry needs a full commit SHA instead. `anthropics/claude-plugins-official` always needs a full commit SHA.

> [accordion] Unpinned plugins that start to install after an update to 19.9903.0
>
> Before Claude Desktop 19.9903.0, these `"auto_install"` or `"required"` entries behaved as `"available"` until they had a pin: a Git entry with no credential or a `url` entry on your organization's own server, and a `github` entry with no `ref` for one of Anthropic's four marketplaces.
>
> If your configuration holds one of these entries with no pin, its plugins start to install when a device updates. This includes a `url` entry on your inference gateway's or bootstrap server's origin, if that origin isn't on a public host: every plugin in the marketplace installs, not only the plugins that `marketplace.json` marks. To keep the plugins optional, set the entry's `installationPreference` to `"available"` before devices update. To install one version only, set the pin.
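
To audit your entries, you can approximate the pin rules for Claude Desktop 19.9903.0 or later in code. This is a sketch, not the app's own logic: `needs_pin` and its `repo_is_public` parameter are hypothetical, you supply the repository's visibility yourself, and redirects to a public host aren't modeled.

```python
from urllib.parse import urlsplit

PUBLIC_HOSTS = (
    "github.com", "gitlab.com", "bitbucket.org", "dev.azure.com",
    "visualstudio.com", "codeberg.org", "sr.ht", "gitea.com", "gitee.com",
    "huggingface.co", "githubusercontent.com", "github.io", "gitlab.io",
    "bitbucket.io", "codeberg.page", "jsdelivr.net", "unpkg.com", "pages.dev",
    "workers.dev", "r2.dev", "netlify.app", "vercel.app", "web.app",
    "firebaseapp.com", "cloudfront.net", "digitaloceanspaces.com",
    "amazonaws.com", "amazonaws.com.cn", "googleapis.com", "core.windows.net",
)
NO_PIN_REPOS = {
    "anthropics/knowledge-work-plugins", "anthropics/financial-services",
    "anthropics/claude-for-legal", "anthropics/life-sciences",
}


def is_public_host(host: str) -> bool:
    """Match a listed host or any of its subdomains."""
    return any(host == known or host.endswith("." + known) for known in PUBLIC_HOSTS)


def needs_pin(entry: dict, repo_is_public: bool = True) -> bool:
    """Hypothetical model; repo_is_public is a value that you supply."""
    if entry["source"] == "github":
        if entry["repo"] in NO_PIN_REPOS and "ref" not in entry:
            return False
        host = "github.com"
    else:
        host = urlsplit(entry["url"]).hostname or ""

    if not is_public_host(host):
        return False
    if entry["source"] == "url":
        return True
    # A git repository on a public host needs no pin only if it's private
    # and the entry has a git credential.
    has_credential = entry.get("credentialKind") in ("userGit", "credentialHelper")
    return repo_is_public or not has_credential
```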

### Per-plugin auto-install from a trusted origin

If you serve a `url` marketplace from the origin of your [inference gateway](/docs/third-party/claude-desktop/gateway) or [bootstrap server](/docs/third-party/claude-desktop/bootstrap), you can install individual plugins automatically, without a pin. On any other origin, Claude Desktop ignores the preferences that `marketplace.json` sets for its plugins.

1. Leave the configuration entry's `installationPreference` at `"available"`. With `"auto_install"` or `"required"`, the entry's value applies to every plugin instead. With `"by_plugin"`, a level that [the entry sets for a plugin](#set-a-level-for-each-plugin) replaces the one in `marketplace.json`.
2. In `marketplace.json`, set `installationPreference` beside the plugin's `name` to `"auto_install"` or `"required"`, and give the plugin's archive a `sha256`.

Claude Desktop picks up a newly published version without a configuration change or an app relaunch. A plugin marked `"auto_install"` that the user removes stays removed. Users can't remove or turn off a plugin marked `"required"`, and Claude Desktop installs it again for a user who removed it under an earlier version.
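
The order of precedence between the configuration entry and `marketplace.json` can be sketched as follows. The function names and the gateway address are hypothetical. The sketch assumes that an origin is the scheme, host, and port, and it doesn't check whether the entry's own levels need a pin.

```python
from urllib.parse import urlsplit


def origin(url: str) -> tuple:
    """Assumption: an origin is the scheme, host, and port (443 by default)."""
    parts = urlsplit(url)
    return (parts.scheme, parts.hostname, parts.port or 443)


def effective_level(entry: dict, plugin: dict, trusted_urls: list[str]) -> str:
    """Hypothetical model for one plugin of a url marketplace."""
    preference = entry.get("installationPreference", "available")
    if preference in ("auto_install", "required"):
        return preference  # The entry's value applies to every plugin.

    if preference == "by_plugin":
        levels = entry.get("plugins", {})
        level = levels.get(plugin["name"], levels.get("*"))
        if level is not None:
            return level  # The entry's level replaces the manifest's.

    trusted = origin(entry["url"]) in {origin(url) for url in trusted_urls}
    source = plugin.get("source")
    has_digest = isinstance(source, dict) and "sha256" in source
    marked = plugin.get("installationPreference")
    if trusted and has_digest and marked in ("auto_install", "required"):
        return marked
    return "available"


# Hypothetical gateway address and placeholder digest.
entry = {"source": "url", "url": "https://gateway.acme.example.com/marketplace.json"}
plugin = {
    "name": "expense-policy",
    "installationPreference": "required",
    "source": {"source": "archive", "sha256": "0" * 64},
}
print(effective_level(entry, plugin, ["https://gateway.acme.example.com"]))  # required
```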

## Marketplace credentials

Claude Desktop fetches the marketplaces in `allowedPluginMarketplaces` on the host operating system, outside the sandbox VM. The credential is used only for this fetch and is never passed into the VM or exposed to the model. Devices must be able to reach the marketplace's host, but the host needs no entry in [`allowedEgressHosts`](/docs/third-party/claude-desktop/configuration#allowedegresshosts).

Set `credentialKind` to match your host:

| Value | When to use it | What Claude Desktop sends |
| - | - | - |
| `"anonymous"` (default) | The host needs no sign-in | No credential |
| `"userGit"` | Each user has read access through their own account | The credential from the user's git credential helper, as HTTP Basic for a `url` source |
| `"credentialHelper"` | You supply a token from a script | [What your helper prints](#how-a-marketplace-credential-helper-runs) |
| `"inferenceCredential"` | Your gateway or bootstrap server hosts a `url` marketplace | That server's existing credential |

With `"inferenceCredential"`, a marketplace on your gateway or bootstrap server is private to signed-in members without a separate credential. Claude Desktop sends this credential only when the marketplace is on one of these origins:

* **Your gateway**: Claude Desktop sends the same `Authorization` bearer token as for inference. An API key sent as `x-api-key` doesn't work.
* **Your bootstrap server**: Claude Desktop sends the bootstrap sign-in token or your `bootstrapHeaders` and `bootstrapHeadersHelper` headers.

With no credential to send, Claude Desktop makes no request, and the diagnostic report says why.

### How a marketplace credential helper runs

Claude Desktop runs the executable at `credentialHelper` as the signed-in OS user, at each fetch and update check. The helper must exit with code `0` within 30 seconds, without prompting. A new session waits only 5 seconds for an update check. If a run fails, users keep the version that they have.

Have the helper print one of these forms to stdout:

* **A bare token**: sent as the git password for `x-access-token`, which GitHub, GitLab, and Azure DevOps accept. A `url` source gets `Authorization: Bearer <token>`.
* **`username=<user>` and `password=<token>` lines**: for a host that needs a particular username, such as `x-token-auth` for Bitbucket Data Center or `gitlab+deploy-token-N` for a GitLab deploy token. A `url` source gets HTTP Basic.
* **`authtype=Bearer` and `credential=<token>` lines**: sent as a bearer header
* **A flat JSON object of HTTP headers**: for `url` sources only, such as `{"Authorization": "Bearer …", "X-Tenant": "acme"}`. Claude Desktop sends every header in it on each request to that marketplace. An inference credential helper's `{"token": …}` object doesn't work here.
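
To test a helper before you deploy it, you can run it under similar limits and see which headers its output maps to for a `url` source. This is a sketch with hypothetical function names, and the order in which it tries the forms is an assumption, not the app's parser.

```python
import base64
import json
import subprocess


def url_headers(output: str) -> dict:
    """Hypothetical mapping from helper output to headers for a url source."""
    text = output.strip()
    if text.startswith("{"):
        headers = json.loads(text)
        is_flat = all(isinstance(value, str) for value in headers.values())
        if not is_flat or set(headers) == {"token"}:
            raise ValueError("expected a flat object of HTTP headers")
        return headers

    lines = text.splitlines()
    fields = dict(line.split("=", 1) for line in lines if "=" in line)
    if "username" in fields and "password" in fields:
        pair = f"{fields['username']}:{fields['password']}".encode("utf-8")
        return {"Authorization": "Basic " + base64.b64encode(pair).decode("ascii")}
    if fields.get("authtype") == "Bearer" and "credential" in fields:
        return {"Authorization": "Bearer " + fields["credential"]}
    if len(lines) == 1:
        # Assumption: any other single line is a bare token.
        return {"Authorization": "Bearer " + text}
    raise ValueError("output matches no supported form")


def try_helper(path: str) -> list[str]:
    """Run a helper with no arguments, no stdin, and a 30-second limit."""
    result = subprocess.run(
        [path], stdin=subprocess.DEVNULL, capture_output=True,
        text=True, timeout=30, check=True,
    )
    # Return header names only, so the token stays out of logs.
    return sorted(url_headers(result.stdout))
```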

The helper runs with these limits:

* **Arguments**: the helper gets no arguments and isn't told which marketplace it runs for, so use a separate helper for each credential
* **Path**: each entry takes one `credentialHelper` path. Where device management delivers the configuration, put each operating system's path in that system's profile or registry policy. In the Enterprise Admin Console, give each group of users its own marketplace list with [per-group permission policies](/docs/third-party/claude-desktop/admin-console#per-group-permission-policies). Install the helper in a folder that only administrators can change, such as a folder under `C:\Program Files` on Windows.
* **Proxy**: the executable gets `HTTPS_PROXY` and `HTTP_PROXY` for the marketplace's host. If the server that issues your token needs a different proxy, set it inside the executable.
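
A minimal helper might look like this sketch for macOS or Linux. It assumes a Bitbucket Data Center host and a token that device management writes to a file; the path `/etc/acme/marketplace-token` is hypothetical.

```python
#!/usr/bin/env python3
import sys
from pathlib import Path

# Hypothetical location; the signed-in OS user must be able to read it.
TOKEN_FILE = Path("/etc/acme/marketplace-token")
USERNAME = "x-token-auth"  # The username for Bitbucket Data Center.


def main(token_file: Path = TOKEN_FILE) -> int:
    """Print the credential to stdout and return the exit code."""
    try:
        token = token_file.read_text(encoding="utf-8").strip()
    except OSError as error:
        # Errors go to stderr so that stdout holds only the credential.
        print(f"can't read the token: {error}", file=sys.stderr)
        return 1
    if not token:
        print("the token file is empty", file=sys.stderr)
        return 1
    print(f"username={USERNAME}")
    print(f"password={token}")
    return 0
```

To deploy the script, end the file with `sys.exit(main())` and mark it executable. Because the helper runs as the signed-in user, that user can read the token, so prefer a token with read-only access to the marketplace.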

## Roll out marketplace updates

Publish a new version in the way that matches your marketplace:

* **Git marketplace**: push the change to the branch, or move the tag. If the marketplace is pinned, set `ref` to the new commit SHA and deploy the configuration.
* **`url` marketplace**: publish the new archive, then update its `url` and `sha256` in `marketplace.json`. If the marketplace is pinned, update `manifestSha256` and deploy the configuration. In Claude Desktop 19.39161.0 or later, users can't add plugins from the marketplace while the `manifestSha256` in their configuration doesn't match the file.
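
For a `url` marketplace, the edit to `marketplace.json` and the new pin can come from one step. The following is a sketch with a hypothetical function name, assuming that you upload the written file unchanged.

```python
import hashlib
import json
from pathlib import Path


def publish_archive(manifest: Path, plugin: str, url: str, archive: Path) -> str:
    """Hypothetical helper: update one plugin and return the new manifestSha256."""
    data = json.loads(manifest.read_text(encoding="utf-8"))
    entry = next((item for item in data["plugins"] if item["name"] == plugin), None)
    if entry is None:
        raise KeyError(f"{plugin} isn't listed in {manifest.name}")

    entry["source"] = {
        "source": "archive",
        "url": url,
        "sha256": hashlib.sha256(archive.read_bytes()).hexdigest(),
    }

    # Write bytes so that the OS doesn't translate line endings, then hash
    # the same bytes. Assumption: the server returns this file unchanged.
    payload = (json.dumps(data, indent=2) + "\n").encode("utf-8")
    manifest.write_bytes(payload)
    return hashlib.sha256(payload).hexdigest()
```

Upload the archive before `marketplace.json`, so that no device fetches a file that points at a missing archive.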

A pinned marketplace syncs when the device receives the new pin. An unpinned marketplace syncs at launch, about every 10 minutes, and when a user opens a new session, **Plugins**, or **Settings**.

An update can replace the folders of all the marketplace's plugins on the device. Changes that a user made to the files there are then lost, and so are files that a plugin saved in its own folder. Have your plugins save their data somewhere else, such as in the user's home folder.

To remove a marketplace, delete its entry; Claude Desktop unregisters it and uninstalls its plugins on the next sync.

In Claude Desktop 19.28495.1 or later, you can also withdraw one plugin by taking it out of `marketplace.json`. Once a device fetches the new file, sessions in the Claude tab stop loading the plugin until you list it again. A plugin that you took out earlier stops loading when the device updates to 19.28495.1 or later.

> [accordion] Server load and update delays for unpinned marketplaces
>
> * **What counts as a change**: a new commit, or any changed byte in a hosted `marketplace.json`, so keep timestamps out of that file. A new zip at the same URL goes unseen until `marketplace.json` changes.
> * **What your server gets**: each device asks a git server for the latest commit, or requests `marketplace.json`, at most once every 10 seconds per marketplace. After any change, each device clones the repository again, or downloads the archives of the plugins that it uses. Before Claude Desktop 19.39161.0, each device downloads every archive that `marketplace.json` lists.
> * **When a user opens a plugin's page**: in Claude Desktop 20.10192.0 or later, if the user hasn't added the plugin, and the plugin's files are in an archive or another repository, the device fetches the marketplace again and downloads that plugin to show what it contains. Claude Desktop doesn't install the plugin, and deletes the download afterward.
> * **If the server is slow or an update fails**: a session waits up to 5 seconds for the marketplace's answer and up to 30 seconds in all, then starts with the copy it has. After a check that fails or gets no answer, or a new version that doesn't install, new sessions don't ask that marketplace again for five minutes. In Claude Desktop 19.28495.1 or later, once a marketplace's checks have failed for a day, the **Plugins** page shows "Couldn’t update this marketplace for over a day" under it, with the reason.
> * **With `userGit` or `credentialHelper`**: when a user opens or returns to a new session, or opens **Plugins** or **Settings**, Claude Desktop checks at most once every five minutes. A new skill can be missing from the `/` list until the user sends the first message.

## Move a marketplace to a new source

If you change an entry's `repo`, `url`, or `path`, Claude Desktop treats the entry as a new marketplace and uninstalls the old marketplace's plugins. When the new source contains the same marketplace, follow these steps to keep users' plugins:

1. Update every device to Claude Desktop 3.6556.1 or later.
2. In the new source's `marketplace.json`, keep the marketplace `name` and the plugin names the same as in the old source.
3. In one configuration change, delete the old entry and add the new entry with `expectedName` set to that `name`, in the same letter case.
4. Leave `expectedName` set. Without `expectedName`, a device that hasn't yet loaded the new source removes the old marketplace and uninstalls its plugins.
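
Steps 2 and 3 can be sketched as one function that compares the two `marketplace.json` files and builds the new configuration array. The function name and its parameters are hypothetical.

```python
def move_marketplace(
    entries: list[dict],
    old_entry: dict,
    new_entry: dict,
    old_manifest: dict,
    new_manifest: dict,
) -> list[dict]:
    """Hypothetical helper: swap the old entry for the new one in one change."""
    if old_entry not in entries:
        raise ValueError("the old entry isn't in the configuration")

    # Step 2: the marketplace name and the plugin names must carry over.
    if old_manifest["name"] != new_manifest["name"]:
        raise ValueError("the marketplace names differ")
    old_names = {plugin["name"] for plugin in old_manifest["plugins"]}
    new_names = {plugin["name"] for plugin in new_manifest["plugins"]}
    missing = sorted(old_names - new_names)
    if missing:
        raise ValueError(f"the new source doesn't list: {', '.join(missing)}")

    # Step 3: copy expectedName from the manifest to keep the letter case.
    moved = {**new_entry, "expectedName": new_manifest["name"]}
    return [moved if entry == old_entry else entry for entry in entries]
```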

On the next sync, users' plugins stay installed and run whatever the new source lists under the same names. The new entry's `installationPreference` applies.

* **If a device can't fetch the new source or rejects it**: the plugins from that marketplace stop loading on that device, and the **Plugins** page shows the reason in a banner. They load again once the device fetches the new source. Users may have to reinstall a plugin that a version before 1.44121.0 installed.
* **If Claude Desktop drops an entry in `allowedPluginMarketplaces` as invalid**: the move waits, and the plugins already installed from the old source keep loading, until you fix the entry.

## Troubleshoot a git marketplace that fails to load

When a marketplace fails to load, Claude Desktop shows the reason in a banner on the **Plugins** page. After you fix the cause on the device, click **Retry** in the banner. The marketplace's plugins then appear on the **Plugins** page without an app restart.

> [accordion] Git works in a terminal but fails in Claude Desktop
>
> The clone reads git's system-level configuration and skips settings made with `git config --global`. The separate lookup of a `"userGit"` credential reads both.
>
> Put the settings the clone needs, such as `http.sslBackend`, in the system-level file on each device. On Windows, write each setting with `git config --system <key> <value>` in a terminal opened as an administrator.
>
> * **More than one git on a Windows device**: Claude Desktop runs the first `git` on the user's `PATH`, and each git installation reads its own system-level file. In the user's terminal on the device, `git config --system --show-origin --list` lists the system-level settings of that first `git`, each with the path of the file that holds the setting.
> * **Certificate verification**: setting `http.sslVerify` to `false`, for every address or for the marketplace's address, doesn't turn off certificate verification for the clone.

> [accordion] CRYPT_E_NO_REVOCATION_CHECK (0x80092012)
>
> On Windows, git couldn't check whether a certificate has been revoked, for example because a TLS-inspecting proxy issued the server's certificate without a certificate revocation list (CRL) address. Either have the proxy issue certificates with a CRL address that devices can reach, or run these commands on each device in a terminal opened as an administrator:
>
> ```powershell
> git config --system http.https://github.com/.sslBackend schannel
> git config --system http.https://github.com/.schannelCheckRevoke best-effort
> ```
>
> For a `"source": "git"` entry, replace `https://github.com/` in both commands with `https://`, the host name and any port from the entry's `url`, and a closing slash, such as `https://git.example.com:8443/`. If the error stays after **Retry**, check the address, because git gives no warning when it doesn't match.
>
> With these settings, git clones from that server instead of stopping at this error, and still refuses a certificate that Windows finds revoked. Git's connections to other servers don't change.
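
Because git gives no warning for a mismatched address, it can help to generate the two revocation commands from the entry. This sketch uses a hypothetical function name and only prints the commands; run them as an administrator on each device.

```python
from urllib.parse import urlsplit


def revocation_commands(entry: dict) -> list[str]:
    """Hypothetical helper: build the git config commands for one entry."""
    if entry["source"] == "github":
        prefix = "https://github.com/"
    else:
        # Keep the host name and any port, and drop the repository path.
        parts = urlsplit(entry["url"])
        port = f":{parts.port}" if parts.port else ""
        prefix = f"https://{parts.hostname}{port}/"
    return [
        f"git config --system http.{prefix}.sslBackend schannel",
        f"git config --system http.{prefix}.schannelCheckRevoke best-effort",
    ]


# Hypothetical repository path on the example host.
entry = {"source": "git", "url": "https://git.example.com:8443/it/plugins.git"}
print("\n".join(revocation_commands(entry)))
```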

> [accordion] host git credential helper returned no credential
>
> The entry uses `"userGit"`, and the user's git credential helper returned no credential for the repository's host. Have the user run `git ls-remote <repository URL>` in their own terminal and complete the sign-in, so that their credential helper stores the credential. Then have the user click **Retry** in the banner.

> [accordion] The host's certificate authority is distrusted
>
> Where the system-level configuration names a certificate file in `http.sslCAInfo`, Claude Desktop gives git a copy of that file without the certificate authorities that Claude Desktop distrusts. With Apple's git on macOS, Claude Desktop does the same with git's default certificate file, and git still accepts a certificate that macOS itself trusts. In other cases, such as where git uses the certificate store of Windows or Linux, Claude Desktop doesn't change what git trusts.
>
> Where git uses the copy, a marketplace can stop syncing if its host's certificate chains only to one of these authorities. Plugins that are already installed stay installed. To fix the sync, give the host a certificate from another authority. To keep the host's certificate, set `http.<url>.sslCAInfo` in the system-level configuration to a certificate file that lists the authority.

## Troubleshoot missing plugins

If a marketplace loads but a plugin is missing, doesn't install, or doesn't work, find the symptom:

> [accordion] Plugins don't install or update automatically
>
> Check that the entry has a valid [pin](#pin-the-marketplace) if it needs one. A shortened commit SHA, `manifestSha256` on a git source, or `ref` on a `url` source can make an entry behave as `"available"`.
>
> Claude Desktop also installs and updates nothing automatically from an unpinned git marketplace when `main.log` has one of these messages:
>
> * **"anyone can read its repository"**: the entry has a credential, but the repository is public
> * **"couldn't check its repository"**: the host gave no clear answer on whether the repository is private
> * **"its address leads to a public host"**: the entry has no credential, and its server redirects git to a public host
>
> An unpinned entry with no credential also installs and updates nothing automatically if its server gives no answer.
>
> With either of the first two messages, users keep the plugins that they have, and can still install and update plugins themselves.

> [accordion] A plugin is missing from the Plugins page
>
> * **The plugin's folder is a git submodule**: the **Plugins** page shows "Some plugin files couldn’t load", and can also show "1 configured marketplace couldn’t load". Replace the submodule with the plugin's files, and update `ref` if it pins a commit.
> * **The plugin's `plugin.json` is in Git LFS**: see [A plugin with files in Git LFS doesn't work](#git-lfs)
> * **`main.log` says `archive has no sha256`**: add the archive's digest to `marketplace.json`
> * **The plugin's archive is on another origin**: serve the archive from the same origin as `marketplace.json`
> * **`marketplace.json` sets `metadata.pluginRoot`**: Claude Desktop doesn't add `pluginRoot` to a plugin's path. Write each `source` as `./` followed by the full path from the repository's root, with forward slashes.
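
The last three causes are visible in `marketplace.json` itself, so a script can look for them. This is a sketch with hypothetical names, assuming that an origin is the scheme, host, and port; pass `manifest_url` only for a `url` marketplace.

```python
from typing import Optional
from urllib.parse import urlsplit


def origin(url: str) -> tuple:
    """Assumption: an origin is the scheme, host, and port (443 by default)."""
    parts = urlsplit(url)
    return (parts.scheme, parts.hostname, parts.port or 443)


def lint_manifest(manifest: dict, manifest_url: Optional[str] = None) -> list[str]:
    """Hypothetical check for causes of missing plugins."""
    problems = []
    if "pluginRoot" in manifest.get("metadata", {}):
        problems.append("metadata.pluginRoot isn't added to plugin paths")

    for plugin in manifest["plugins"]:
        name, source = plugin["name"], plugin["source"]
        if isinstance(source, str):
            # A path source starts with ./ and uses forward slashes.
            if not source.startswith("./") or "\\" in source:
                problems.append(f"{name}: write the path as ./ with forward slashes")
        elif source.get("source") == "archive":
            if not source.get("sha256"):
                problems.append(f"{name}: archive has no sha256")
            if manifest_url and origin(source["url"]) != origin(manifest_url):
                problems.append(f"{name}: archive is on another origin")
    return problems
```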

> [accordion] A plugin with files in Git LFS doesn't work
>
> If a repository stores a plugin's file in Git Large File Storage (LFS), Claude Desktop installs a placeholder instead of the file. The **Plugins** page can then show a "Some plugin files couldn’t load" warning. A hook that needs the file stops working, which can let Claude take actions that the hook is meant to block.
>
> A device that fetched the marketplace with Claude Desktop 20.12914.0 or earlier can still have the full file, so the plugin can work for you and fail for other users.
>
> To restore the files:
>
> 1. On the git host's website, open the branch or commit that you use, and look for `filter=lfs` in the `.gitattributes` files.
> 2. Have the repository's owner remove the `filter=lfs` lines, run `git add --renormalize .` in a clone that has the full files, and commit. Without that command, the placeholders stay in the repository.
> 3. After the owner pushes that commit, update any [pinned commit](#pin-the-marketplace), including the plugin's `sha` in `marketplace.json`.
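
To confirm that no placeholders remain, you can scan a fresh clone for Git LFS pointer files. This is a sketch with a hypothetical function name, assuming that the placeholders are standard LFS pointer files. Clone with the `GIT_LFS_SKIP_SMUDGE=1` environment variable so that git doesn't replace the pointers with the full files.

```python
from pathlib import Path

# A standard Git LFS pointer file starts with this line.
POINTER_PREFIX = b"version https://git-lfs.github.com/spec/v1"


def find_lfs_pointers(clone: Path) -> list[str]:
    """Hypothetical check: list files that hold an LFS pointer."""
    pointers = []
    for path in sorted(clone.rglob("*")):
        relative = path.relative_to(clone)
        # Skip git's own data and anything that isn't a file.
        if ".git" in relative.parts or not path.is_file():
            continue
        with path.open("rb") as file:
            # Assumption: each placeholder is a standard pointer file.
            if file.read(len(POINTER_PREFIX)) == POINTER_PREFIX:
                pointers.append(relative.as_posix())
    return pointers
```

An empty list suggests that the commit holds the full files.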