# Manage remote MCP servers in plugins
Source: https://claude.com/docs/third-party/claude-desktop/plugin-mcp-servers

Set up sign-in and tool permissions for the remote MCP servers that plugins bring to Claude Desktop on 3P, and limit or replace those servers.

A plugin can declare remote MCP servers in its `.mcp.json` file, and Claude Desktop shows each one as a connector. For a plugin from one of your [marketplaces](/docs/third-party/claude-desktop/plugin-marketplaces), or a plugin that a user added, Claude can use these servers in the tasks, chats, and Code sessions that load the plugin.

> [!NOTE]
>
> To declare a server for a plugin in the `org-plugins/` directory, see [MCP servers in a directory plugin](/docs/third-party/claude-desktop/organization-plugins#mcp-servers-in-a-directory-plugin).

## Add a server to a plugin

1. Add the server to the plugin's `.mcp.json`, in [Claude Code's format](https://code.claude.com/docs/en/mcp#authenticate-with-remote-mcp-servers). The entry doesn't need an `oauth` field, even if the server requires sign-in. Don't set `"oauth": true`, because Claude Code skips a server whose entry has that value.
2. In your terminal, run [`claude plugin validate <plugin-folder>`](https://code.claude.com/docs/en/plugins/cli-reference#plugin-validate) on the plugin's own folder.
3. Test the server in Claude Desktop too. The app runs its own version of Claude Code, which can skip an entry that your terminal's version accepts. A skipped server still shows as a connector, but Claude can't use it.
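
As a minimal sketch of step 1, this script builds a `.mcp.json` entry for a remote server and flags any entry that says `"oauth": true`. The server name `tickets`, its URL, and the helper `skipped_for_oauth_flag` are hypothetical. The `mcpServers`, `type`, and `url` layout assumes Claude Code's format for a remote HTTP server.

```python
import json

# Hypothetical server: the name and URL are placeholders.
# Assumption: Claude Code's layout for a remote HTTP server.
mcp_config = {
    "mcpServers": {
        "tickets": {
            "type": "http",
            "url": "https://mcp.example.com/tickets",
            # No "oauth" field, even if the server requires sign-in.
        }
    }
}


def skipped_for_oauth_flag(config: dict) -> list[str]:
    """Hypothetical check: names of servers whose entry says "oauth": true."""
    servers = config.get("mcpServers", {})
    return [name for name, entry in servers.items() if entry.get("oauth") is True]


# Print the JSON that would go in .mcp.json, then the flagged servers.
print(json.dumps(mcp_config, indent=2))
print(skipped_for_oauth_flag(mcp_config))  # → []
```

This check covers one rule only, so it doesn't replace `claude plugin validate` or a test in Claude Desktop.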

## Sign in to a plugin server

If a server requires OAuth, each user signs in once for **Code** and once for the rest of Claude Desktop. In both places, the user goes to **Plugins**, selects the plugin, and finds the server's row under **Connectors**:

* **Outside Code**: the user clicks the row's button, such as **Check status**, and then clicks **Connect**. The sign-in covers tasks, chats, and scheduled tasks in the Claude tab on that device, and works even where Code is turned off. A scheduled run asks for approval of the server's tools in the same way as for other MCP tools that have no `toolPolicy` entry. See [Tool approvals on scheduled tasks](/docs/third-party/claude-desktop/configuration#tool-approvals-on-scheduled-tasks).
* **In Code**: the user clicks **Connect**, which is available only while a local Code session that loads the plugin is running. The sign-in covers local Code sessions.

To end a sign-in made outside **Code**, the user opens the server's page in the same way and clicks **Disconnect**. Claude Desktop removes the sign-in from the device and revokes it at the authorization server, if that server supports revocation.

On Windows and Linux, sign-ins to plugin servers are stored in a file that isn't encrypted. See [Credentials](/docs/third-party/claude-desktop/data-storage#credentials).

### Requirements for plugin server sign-in outside Code

A sign-in outside **Code** has these main requirements. If a server can't meet them, [replace it with a managed server](#replace-a-plugin-server-with-a-managed-mcp-server).

* **Device**: leave [`disableDeepLinkRegistration`](/docs/third-party/claude-desktop/configuration#disabledeeplinkregistration) unset or `false`, and let users' browsers open `claude://` links
* **Server entry**: leave `oauth.clientId` and `headersHelper` out of `.mcp.json`, and use no `${…}` placeholder in `url` or `headers`
* **Authorization server**: it must support dynamic client registration and accept the redirect URI `claude://claude.ai/mcp-auth-callback/sdk`
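
The **Server entry** requirement can be checked before you ship a plugin. This is a sketch, assuming that `headers` maps names to string values. The function `sign_in_blockers` and the sample entry are hypothetical.

```python
import re

# Matches a ${...} placeholder anywhere in a string.
PLACEHOLDER = re.compile(r"\$\{[^}]*\}")


def sign_in_blockers(entry: dict) -> list[str]:
    """Hypothetical check: parts of a .mcp.json entry that prevent sign-in outside Code."""
    problems = []
    oauth = entry.get("oauth")
    if isinstance(oauth, dict) and "clientId" in oauth:
        problems.append("oauth.clientId is set")
    if "headersHelper" in entry:
        problems.append("headersHelper is set")
    if PLACEHOLDER.search(entry.get("url", "")):
        problems.append("placeholder in url")
    # Assumption: header names and values are strings.
    for name, value in entry.get("headers", {}).items():
        if PLACEHOLDER.search(name) or PLACEHOLDER.search(value):
            problems.append(f"placeholder in header {name}")
    return problems


# Hypothetical entry that reads a token from a placeholder.
sample_entry = {
    "type": "http",
    "url": "https://mcp.example.com/tickets",
    "headers": {"Authorization": "Bearer ${API_TOKEN}"},
}
print(sign_in_blockers(sample_entry))  # → ['placeholder in header Authorization']
```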

If the authorization server restricts client names, allow `Claude Code (plugin:<plugin-name>:<server-name>)`, with the names from `plugin.json` and `.mcp.json`. Each user's first sign-in on a device registers a new client, and so does any sign-in after **Disconnect**. Make sure that these registrations fit within the server's limits, such as an hourly limit per network address.
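
To compare these values with an authorization server's setup, you could use a sketch like this one. It assumes that the server publishes standard OAuth metadata, where `registration_endpoint` indicates dynamic client registration, and that you can list the redirect URIs and client names it accepts. The function names, the `helpdesk` and `tickets` names, and the URL are hypothetical.

```python
from typing import Optional

REDIRECT_URI = "claude://claude.ai/mcp-auth-callback/sdk"


def client_name(plugin: str, server: str) -> str:
    """Build the client name from the names in plugin.json and .mcp.json."""
    return f"Claude Code (plugin:{plugin}:{server})"


def registration_problems(
    metadata: dict,
    accepted_redirect_uris: set[str],
    accepted_client_names: Optional[set[str]],  # None means names aren't restricted
    plugin: str,
    server: str,
) -> list[str]:
    """Hypothetical check of the authorization server requirements."""
    problems = []
    # Assumption: the metadata advertises registration in this standard field.
    if "registration_endpoint" not in metadata:
        problems.append("no registration endpoint")
    if REDIRECT_URI not in accepted_redirect_uris:
        problems.append("redirect URI not accepted")
    name = client_name(plugin, server)
    if accepted_client_names is not None and name not in accepted_client_names:
        problems.append(f"client name not accepted: {name}")
    return problems


# Hypothetical server that supports registration and doesn't restrict names.
sample_metadata = {"registration_endpoint": "https://auth.example.com/register"}
print(client_name("helpdesk", "tickets"))  # → Claude Code (plugin:helpdesk:tickets)
print(registration_problems(sample_metadata, {REDIRECT_URI}, None, "helpdesk", "tickets"))  # → []
```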

## Set tool permissions for a plugin server

Set permissions in either of these keys, and enter the server's name exactly as `.mcp.json` declares it:

* **[`orgPluginSettings`](/docs/third-party/claude-desktop/configuration#orgpluginsettings)**: add the server by name
* **[`managedMcpServers`](/docs/third-party/claude-desktop/configuration#managedmcpservers)**: add an entry with `"transport": "policy-only"`, the server's `name`, and a `toolPolicy`. This entry connects to nothing, and Claude Desktop then ignores `orgPluginSettings` for that server.
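
A policy-only entry might look like this sketch, which also shows which key supplies a server's policy. It assumes that `managedMcpServers` is a list of entries and that `toolPolicy` maps tool names to values, so confirm both in the configuration reference. The server name, tool names, and `policy_source` helper are hypothetical.

```python
import json

# Assumption: managedMcpServers is a list, and toolPolicy maps tool names to values.
settings = {
    "managedMcpServers": [
        {
            "name": "tickets",  # Hypothetical: must match the name in .mcp.json
            "transport": "policy-only",  # Connects to nothing, so no url is set
            "toolPolicy": {  # Hypothetical tool names
                "search_tickets": "allow",
                "create_ticket": "ask",
                "delete_ticket": "blocked",
            },
        }
    ]
}


def policy_source(config: dict, server_name: str) -> str:
    """Hypothetical helper: a policy-only entry overrides orgPluginSettings."""
    for entry in config.get("managedMcpServers", []):
        if entry.get("transport") == "policy-only" and entry.get("name") == server_name:
            return "managedMcpServers"
    return "orgPluginSettings"


print(json.dumps(settings, indent=2))
print(policy_source(settings, "tickets"))  # → managedMcpServers
print(policy_source(settings, "Tickets"))  # → orgPluginSettings
```

The second lookup misses because this sketch compares names exactly, including case.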

`"ask"` and `"blocked"` apply to every plugin's server of that name. A regular `managedMcpServers` entry that matches a plugin's server by URL or name can set them too.

For a plugin from a marketplace, `"allow"` removes the approval prompt only when all of these are true:

* The marketplace is in [`allowedPluginMarketplaces`](/docs/third-party/claude-desktop/configuration#allowedpluginmarketplaces).
* The session is in the Claude tab. This includes scheduled runs with nobody at the computer.
* The session is in **Manual**. In **Auto**, the safety classifier still reviews each call.
* No `"ask"` or `"blocked"` value covers the tool. On these servers, a wildcard `"ask"` or `"blocked"` outranks an exact `"allow"`.
* The device's own Claude Code managed settings don't replace your [plugin server lists](#limit-plugin-servers-and-end-sign-ins).
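
The conditions above can be sketched as a single check. This models the rules as written and isn't the app's code. The `Session` fields, the function name, and the tool names are hypothetical.

```python
from dataclasses import dataclass


@dataclass
class Session:
    """Hypothetical summary of the facts that the rules depend on."""

    marketplace_allowed: bool  # Marketplace is in allowedPluginMarketplaces
    in_claude_tab: bool
    mode: str  # "Manual" or "Auto"
    lists_replaced_on_device: bool  # Device settings replace the plugin server lists


def allow_removes_prompt(tool: str, tool_policy: dict[str, str], session: Session) -> bool:
    # Collect the values from the exact entry and the "*" wildcard entry.
    values = {value for key, value in tool_policy.items() if key in (tool, "*")}
    # Any matching "ask" or "blocked" outranks "allow", even an exact one.
    if values & {"ask", "blocked"}:
        return False
    return (
        "allow" in values
        and session.marketplace_allowed
        and session.in_claude_tab
        and session.mode == "Manual"
        and not session.lists_replaced_on_device
    )


policy = {"search_tickets": "allow", "delete_draft": "allow"}
manual = Session(True, True, "Manual", False)
print(allow_removes_prompt("search_tickets", policy, manual))  # → True
print(allow_removes_prompt("delete_draft", {**policy, "*": "ask"}, manual))  # → False
```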

> [!WARNING]
>
> An `"allow"` matches the server's name, not its address, so it covers a server of that name in every plugin from your marketplaces. To limit the addresses that plugin servers can use, set [`allowedPluginMcpServers`](/docs/third-party/claude-desktop/configuration#allowedpluginmcpservers).

### Approvals that users keep for a plugin server

In the Claude tab, a user can click **Allow for all tasks** for a remote server's tool in any plugin, including one that you didn't provide. Claude then uses the tool without asking in later sessions and conversations that are in **Manual**. In **Auto**, the safety classifier still reviews each call.

The approval is saved on the device, and covers that tool of that plugin's server at that address. Users remove their approvals under **Plugins**, on the plugin's page.

Your settings take precedence:

* **`"ask"` or `"blocked"` on the tool**: Claude doesn't use the approval.
* **[`mcpPersistentAlwaysAllowEnabled`](/docs/third-party/claude-desktop/configuration#mcppersistentalwaysallowenabled) set to `false`**: the prompt doesn't offer **Allow for all tasks**, and Claude doesn't use saved approvals.
* **[`mcpWriteToolsAlwaysAllowEnabled`](/docs/third-party/claude-desktop/configuration#mcpwritetoolsalwaysallowenabled) set to `false`**: for a tool that the server doesn't mark as read-only, the prompt doesn't offer **Allow for all tasks**, and Claude doesn't use saved approvals. Scheduled runs still use them.
* **[`mcpScheduledTaskApprovalLifetimeDays`](/docs/third-party/claude-desktop/configuration#mcpscheduledtaskapprovallifetimedays) set to any value**: scheduled runs don't use these approvals. While the key is unset, an approval also covers scheduled runs with nobody at the computer, and the prompt says so.
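
These settings interact differently for scheduled runs, which this sketch shows for a saved approval in **Manual**. It models the rules above and isn't the app's code. The function and its parameters are hypothetical, and it assumes that an unset key is absent from `settings`.

```python
from typing import Optional


def uses_saved_approval(
    settings: dict,
    tool_policy_value: Optional[str],  # "allow", "ask", "blocked", or None
    read_only: bool,  # The server marks the tool as read-only
    scheduled_run: bool,
) -> bool:
    """Hypothetical model: does Claude use an approval that the user saved?"""
    if tool_policy_value in ("ask", "blocked"):
        return False
    if settings.get("mcpPersistentAlwaysAllowEnabled") is False:
        return False
    if scheduled_run:
        # Assumption: an unset key is absent. Any value stops scheduled runs
        # from using the approval. The write-tools setting doesn't apply here.
        return "mcpScheduledTaskApprovalLifetimeDays" not in settings
    if settings.get("mcpWriteToolsAlwaysAllowEnabled") is False and not read_only:
        return False
    return True


no_write_approvals = {"mcpWriteToolsAlwaysAllowEnabled": False}
print(uses_saved_approval(no_write_approvals, None, read_only=False, scheduled_run=False))  # → False
print(uses_saved_approval(no_write_approvals, None, read_only=False, scheduled_run=True))  # → True
```

In this model, stopping only scheduled runs from using saved approvals takes `mcpScheduledTaskApprovalLifetimeDays`, because `mcpWriteToolsAlwaysAllowEnabled` alone doesn't affect them.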

Your settings don't delete saved approvals. Claude uses each saved approval again once you lift the setting. After you change a tool's policy or the plugin server lists from the Enterprise Admin Console or a bootstrap server, users might see the approval prompt again until the app restarts, even for a tool set to `"allow"`.

## Limit plugin servers and end sign-ins

To choose which plugin servers sessions connect to, set [`allowedPluginMcpServers`](/docs/third-party/claude-desktop/configuration#allowedpluginmcpservers) or [`deniedPluginMcpServers`](/docs/third-party/claude-desktop/configuration#deniedpluginmcpservers). Users can't sign in to a server that these lists keep out.

* **An entry with no path covers the whole host**: on a gateway that many servers share, enter each server's whole address.
* **OAuth hosts aren't checked**: both lists match the server's own `url`. They don't check the hosts that sign-in, registration, and token requests go to. The server's OAuth metadata or the plugin's `.mcp.json` file can point those requests at other hosts.
* **Blocking doesn't revoke**: after you block a server or remove its plugin, new sessions don't connect to it. Sign-ins that users already made stay on their devices and aren't revoked. To end them, revoke them at the server's authorization server.

## Replace a plugin server with a managed MCP server

If a [`managedMcpServers`](/docs/third-party/claude-desktop/managed-mcp-servers) entry has the same `url` or the same name as a plugin's remote server, Claude Desktop uses your entry in place of the plugin server. Give the entry a `transport`, the plugin server's `url`, and one of these:

* **[`oauth`](/docs/third-party/claude-desktop/mcp-sign-in)**: each user opens **Plugins**, clicks **Add** next to your entry's name under **From your organization**, and signs in once for tasks, chats, and Code sessions
* **[`headersHelper`](/docs/third-party/claude-desktop/managed-mcp-servers#short-lived-credentials-with-a-headers-helper)**: use this field, rather than the plugin's `.mcp.json`, for a server that takes its token from a script
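
As a sketch, this managed entry takes its token from a script and replaces a plugin server that has the same `url` or name. The `"http"` transport value and the script path as the `headersHelper` value are assumptions to confirm in the managed server reference. The names, URLs, path, and `find_replacement` helper are hypothetical.

```python
from typing import Optional

# Hypothetical managed entry. Assumption: "http" is the transport value,
# and headersHelper takes the path of a script.
managed_servers = [
    {
        "name": "tickets-managed",
        "transport": "http",
        "url": "https://mcp.example.com/tickets",  # Same url as the plugin server
        "headersHelper": "/opt/example/print-headers.sh",
    }
]


def find_replacement(managed: list[dict], name: str, url: str) -> Optional[dict]:
    """Hypothetical helper: the first entry with the same url or the same name."""
    for entry in managed:
        # A policy-only entry connects to nothing, so it can't stand in for a server.
        if entry.get("transport") == "policy-only":
            continue
        if entry.get("url") == url or entry.get("name") == name:
            return entry
    return None


match = find_replacement(managed_servers, "tickets", "https://mcp.example.com/tickets")
print(match["name"] if match else None)  # → tickets-managed
```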

## Troubleshoot a plugin server

Find the message that the user sees. If the message says to "add the connector for your organization" or "set it up as a managed connector", you can [replace the plugin server](#replace-a-plugin-server-with-a-managed-mcp-server).

| Message | What to check |
| - | - |
| "Claude can't access `<server-name>`." | Check that the user has [signed in](#sign-in-to-a-plugin-server) |
| "Open a Code session that loads this connector, then try again" | Start a local Code session that loads the plugin |
| "Claude can't sign you in to `<server-name>` through this plugin." | Check that `disableDeepLinkRegistration` isn't `true`, that `claude://` links open Claude Desktop, and that the entry is [valid](#add-a-server-to-a-plugin) and has no `oauth.clientId` |
| "This connector is provided by a plugin, and you can't sign in to it here." (versions before Claude Desktop 19.28495.1 say "cannot" instead of "can't") | The entry uses a placeholder or `headersHelper`. If Claude can't use the server, [replace it](#replace-a-plugin-server-with-a-managed-mcp-server). |
| "Claude couldn't sign you in to `<server-name>` through this plugin." | Check that the authorization server has a registration endpoint and accepts the [redirect URI](#requirements-for-plugin-server-sign-in-outside-code) |
| "Your organization’s policy may not allow `<server-name>` to run." | Check that your [plugin server lists](#limit-plugin-servers-and-end-sign-ins) allow the server, and that the entry is [valid](#add-a-server-to-a-plugin) |
| "Disabled by your organization" or "Your organization’s policy doesn’t allow `<server-name>` to run." | Check whether `allowedPluginMcpServers` is an empty list |
| "Sign-in for `<server-name>` timed out." | Check for a [blocked `claude://` link](#sign-in-times-out) |

### Sign-in times out

A sign-in times out when the `claude://` link doesn't reach Claude Desktop within five minutes. Check for causes such as these:

* **The browser doesn't open the link**: a browser policy blocks `claude://` links, or the user doesn't let the browser open Claude Desktop. In Microsoft Edge, for example, a `URLBlocklist` entry such as `claude://*` blocks the link. To open the link without asking the user, add an `AutoLaunchProtocolsFromOrigins` entry with the protocol `claude` and the authorization server's origin.
* **The authorization server's consent page blocks the link**: the authorization server, or a proxy in front of it, sends a `Content-Security-Policy` header whose `form-action` directive doesn't allow `claude:`. The browser can block the link without showing an error.
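
This sketch covers both causes: it prints a possible `AutoLaunchProtocolsFromOrigins` value and checks a consent page's `Content-Security-Policy` header. The origin and the `form_action_allows_claude` function are hypothetical. The check looks only for the `claude:` scheme source, so it is a simplification of how browsers evaluate the header.

```python
import json

# Possible Edge policy value. The origin is a hypothetical placeholder.
auto_launch_policy = [
    {"protocol": "claude", "allowed_origins": ["https://auth.example.com"]}
]


def form_action_allows_claude(header: str) -> bool:
    """Hypothetical check: does every form-action directive list claude:?"""
    # Commas separate policies, and each policy must allow the link.
    for policy in header.split(","):
        for directive in policy.split(";"):
            tokens = directive.split()
            if tokens and tokens[0].lower() == "form-action":
                # Simplification: accept only the claude: scheme source.
                if "claude:" not in (token.lower() for token in tokens[1:]):
                    return False
                break  # Later duplicates of a directive are ignored
    # form-action doesn't fall back to default-src when it's absent.
    return True


print(json.dumps(auto_launch_policy))
print(form_action_allows_claude("default-src 'self'; form-action 'self'"))  # → False
print(form_action_allows_claude("form-action 'self' claude:"))  # → True
```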