# Scheduled tasks in Claude Desktop on 3P
Source: https://claude.com/docs/third-party/claude-desktop/scheduled-tasks

What scheduled tasks in Claude Desktop on 3P need in order to run, what users are told when a run is late or fails, and the keys that control them

A scheduled task is a prompt that a user saves with a schedule, such as every weekday at 8:00 AM, on the **Scheduled** page in the Claude tab or the Code tab. Claude Desktop on third-party (3P) runs the prompt in a new session at each scheduled time, even when the user is away. A recurring task starts up to ten minutes after its scheduled time, unless the user turns on **Run at the exact time** for the task on the Claude tab's **Scheduled** page.
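
The start window can be sketched in a few lines of Python. This is a minimal model, not the app's scheduler. The function `start_window` is hypothetical.

```python
from datetime import datetime, timedelta

# A recurring task starts up to ten minutes after its scheduled time.
MAX_DELAY = timedelta(minutes=10)


def start_window(scheduled, exact_time):
    """Hypothetical helper: return the earliest and latest start for a recurring run."""
    if exact_time:
        return scheduled, scheduled
    return scheduled, scheduled + MAX_DELAY


eight_am = datetime(2025, 6, 2, 8, 0)
print(*start_window(eight_am, exact_time=True))  # 2025-06-02 08:00:00 2025-06-02 08:00:00
print(*start_window(eight_am, exact_time=False))  # 2025-06-02 08:00:00 2025-06-02 08:10:00
```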

Scheduled tasks run locally, in Claude Desktop on the user's device, which must be awake with the app open. The exception is a deployment that runs every session on a server and none on the device. In that deployment, the server stores and runs the tasks, and this page doesn't cover them.

## What a scheduled task needs to run

A run needs each of the following:

* **The device is awake and Claude Desktop is open**: a task that misses its scheduled time runs once after the device wakes or the app opens. If the task missed several scheduled times, it runs for the latest one only, and the task's **History** shows the earlier ones as one **Skipped** entry. A recurring task doesn't run for a missed time that is more than seven days old, and that time isn't listed.
* **The device can reach your inference provider**: while the device has no network connection, the run waits.
  * **No answer or a server error**: if your provider or gateway doesn't answer, or returns a server error such as 500, 503, or 529, before Claude starts to respond, Claude Desktop restarts the run up to eight times over three to four hours. Retries stop at the task's next scheduled time. The user is notified of the first failure and of the final outcome.
  * **Failures that aren't retried**: Claude Desktop doesn't retry a 401 or 403 response, or a failure after Claude starts to respond.
  * **A 429 response**: in Claude Desktop 20.24353.0 or later, the app retries up to three times, unless the error names a longer-lasting cause, such as a spend limit or a daily quota. Earlier versions don't retry a 429 response.
  * **An overloaded model**: in Claude Desktop 20.10192.0 or later, while the task's model is overloaded, the run first tries [other models on your list](/docs/third-party/claude-desktop/models#when-a-model-is-overloaded).
* **The user is signed in**: where users sign in to your gateway, inference provider, or bootstrap server, runs wait once the sign-in expires. Claude Desktop notifies the user to sign in again, and the runs start after the user does.
* **The task's connectors are signed in**: otherwise the run continues without the connector, and its notification reads **Reconnect** or **Couldn’t use**, followed by the connector's name
* **The task's project isn't paused**: in Claude Desktop 20.3155.0 or later, a user can pause a project that has a [project chat](/docs/third-party/claude-desktop/data-storage#project-chats). The project's scheduled tasks then don't run until the user resumes the project, and the task's **History** says that the project was paused. When the user resumes the project, a one-time task that was due more than a day earlier is turned off and doesn't run.
* **Each step that asks for approval gets an answer**: otherwise the run waits at the prompt, and Claude Desktop notifies the user.
  * **In the Claude tab**: Claude Desktop declines a prompt that goes unanswered for two hours, and then immediately declines every later prompt in that run. The run continues without those steps and reports **Scheduled task skipped a step**. A waiting prompt delays the task's next scheduled run.
  * **In Code**: Claude Desktop denies a prompt that goes unanswered for about 48 minutes, and the run stops. If the prompt is for a connector tool that the user set to always need approval, Claude Desktop denies it after 45 minutes instead, and the run continues without that step.
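
The rules for missed times, retries, and unanswered prompts can be sketched as three small functions. This is one reading of the rules above, not the app's code. The function names are hypothetical. The sketch covers only the statuses named above, and it compares versions numerically, part by part.

```python
from datetime import datetime, timedelta

CATCH_UP_WINDOW = timedelta(days=7)


def catch_up(missed, now):
    """Hypothetical: return (time to run, times grouped as Skipped) for a recurring task."""
    # Times more than seven days old neither run nor appear in History.
    recent = sorted(t for t in missed if now - t <= CATCH_UP_WINDOW)
    if not recent:
        return None, []
    return recent[-1], recent[:-1]


def max_retries(status, app_version, response_started=False, lasting_cause=False):
    """Hypothetical: return the retry cap. status is None when nothing answered."""
    if response_started:
        return 0
    if status is None or status in (500, 503, 529):
        # No answer, or one of the server errors named above.
        return 8
    if status == 429:
        return 3 if app_version >= (20, 24353, 0) and not lasting_cause else 0
    if status in (401, 403):
        # 401 and 403 aren't retried.
        return 0
    return None  # a status that this sketch doesn't cover


def unanswered_prompt(tab, always_ask_connector_tool=False):
    """Hypothetical: return (wait before the prompt is refused, whether the run continues)."""
    if tab == "claude":
        return timedelta(hours=2), True
    if always_ask_connector_tool:
        return timedelta(minutes=45), True
    return timedelta(minutes=48), False  # about 48 minutes


# A daily 8:00 task that missed June 1 through June 10.
missed = [datetime(2025, 6, day, 8, 0) for day in range(1, 11)]
run_for, skipped = catch_up(missed, now=datetime(2025, 6, 10, 9, 0))
print(run_for, len(skipped))  # 2025-06-10 08:00:00 6
print(max_retries(429, (20, 3155, 0)), max_retries(429, (20, 24353, 0)))  # 0 3
```

Versions are tuples of integers because, compared as text, `"20.3155.0"` sorts after `"20.24353.0"`.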

### Runs that a quit or an update interrupts

In Claude Desktop 19.39161.0 or later, a run that a quit or an update interrupted in the last 24 hours can continue when the app next starts, even with nobody at the device. Tasks that a user starts in the Claude tab, and local Code sessions, can continue in the same way. To keep a run, task, or session from continuing, the user clicks **Stop** in it before quitting.
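
A minimal sketch of this check follows. The function `can_continue` is hypothetical. It assumes that earlier versions don't continue interrupted runs, and that the 24 hours count back from the next app start.

```python
from datetime import datetime, timedelta


def can_continue(app_version, interrupted_at, app_started_at, stopped_by_user):
    """Hypothetical: report whether an interrupted run is eligible to continue."""
    if app_version < (19, 39161, 0):
        # Assumption: earlier versions don't continue interrupted runs.
        return False
    if stopped_by_user:
        # The user clicked Stop before quitting.
        return False
    # Assumption: the window is measured from the next app start.
    return app_started_at - interrupted_at <= timedelta(hours=24)


quit_at = datetime(2025, 6, 2, 18, 0)
print(can_continue((19, 39161, 0), quit_at, datetime(2025, 6, 3, 9, 0), False))  # True
print(can_continue((19, 39161, 0), quit_at, datetime(2025, 6, 4, 9, 0), False))  # False
```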

### Keep the device awake and the app open

The user goes to **Settings > Desktop app** and turns on two toggles:

* **Keep computer awake**: while Claude Desktop is open, the device doesn't go to sleep when idle. Closing a laptop's lid still puts it to sleep.
* **Run on startup**: Claude Desktop opens when the user logs in to the device

## Approvals that last across runs

Each run is a new session, so an approval for that run alone ends with it. The built-in browser has [separate rules for sites on your private network](/docs/third-party/claude-desktop/browser#flagged-sites-and-private-networks). For a task to finish unattended, the user answers each prompt once with the option that lasts:

* **Connector tools**: the user chooses **Allow for all scheduled runs** in the Claude tab or **Always allow** in the Code tab. If you set a [time limit](/docs/third-party/claude-desktop/configuration#tool-approvals-on-scheduled-tasks), the option names that limit, for example **Allow for 7 days**.
  * A tool that your [`toolPolicy`](/docs/third-party/claude-desktop/configuration#tool-permissions-for-managed-mcp-servers) sets to `"ask"` has no such option, so each run in which Claude calls the tool waits for the user.
  * By default, a [built-in connector's write tools](/docs/third-party/claude-desktop/built-in-connectors#how-built-in-servers-behave) also make the run wait, with these exceptions:
    * In a task in the Claude tab that runs in **Auto**, the safety classifier decides on most of these calls without asking the user.
    * In Claude Desktop 20.12914.0 or later, most Microsoft 365 write tools don't make the run wait in the Code tab in **Auto** or in bypass permissions mode, even if you set [`mcpScheduledTaskApprovalLifetimeDays`](/docs/third-party/claude-desktop/configuration#mcpscheduledtaskapprovallifetimedays).
    * In the Claude tab, a user's [**Allow for all tasks**](/docs/third-party/claude-desktop/connectors-m365-local-permissions#approvals-that-last-for-write-tools) approval for a Microsoft 365 write tool also covers scheduled runs, unless you set `mcpScheduledTaskApprovalLifetimeDays` or set `mcpPersistentAlwaysAllowEnabled` to `false`.
  * To keep the prompt for a write tool, [set the tool to `"ask"`](/docs/third-party/claude-desktop/built-in-connectors#write-tools-in-auto-mode).
* **Built-in tools**: a lasting approval can also cover a shell command, a file path, or a website. It has no time limit.
* **File deletion in the Claude tab**: the prompt that asks before Claude deletes files in a folder offers **Allow for 30 days**, or for the number of days in your time limit. The approval covers that folder and its subfolders until the date shown. It's offered only for a folder chosen on the task itself, and not when the task's permission mode is [**Auto**](/docs/third-party/claude-desktop/configuration#automodeenabled).
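
The rules for a built-in connector's write tools read most easily as an ordered decision. The sketch below is one reading of them, assuming Claude Desktop 20.12914.0 or later. The function and its parameters are hypothetical, and it treats "most calls" and "most tools" as all of them, so the app can still prompt in cases where it returns `False`.

```python
def write_tool_waits(
    tab,
    mode,
    *,
    policy=None,
    microsoft_365=False,
    allow_for_all_tasks=False,
    lifetime_days_set=False,
    persistent_always_allow=True,
):
    """Hypothetical: does a built-in write tool make a scheduled run wait?

    Assumes version 20.12914.0 or later, and simplifies "most" to "all".
    """
    if policy == "ask":
        # Setting the tool to "ask" keeps the prompt.
        return True
    if tab == "claude" and mode == "auto":
        # The safety classifier decides instead of the user.
        return False
    if microsoft_365 and tab == "code" and mode in ("auto", "bypass"):
        # This holds even when the lifetime key is set.
        return False
    if microsoft_365 and tab == "claude" and allow_for_all_tasks:
        # The approval covers scheduled runs unless either key cancels it.
        return lifetime_days_set or not persistent_always_allow
    return True


print(write_tool_waits("claude", "manual"))  # True
print(write_tool_waits("claude", "auto"))  # False
print(write_tool_waits("claude", "auto", policy="ask"))  # True
```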

The task's page lists these approvals under **Always allowed**, where the user can remove them. An **Allow for all tasks** approval for a [plugin's own server](/docs/third-party/claude-desktop/plugin-mcp-servers#approvals-that-users-keep-for-a-plugin-server) can also answer a prompt in a scheduled run. That approval appears on the plugin's page, not the task's page.
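
As an example of one lasting approval, the following sketch models file deletion: when the option is offered, which paths it covers, and when it ends. The class, the function, and the folder paths are hypothetical. It covers a time limit of `1` to `3650` days.

```python
from dataclasses import dataclass
from datetime import date, timedelta
from pathlib import PurePosixPath


@dataclass(frozen=True)
class DeletionApproval:
    """Hypothetical record of a lasting file deletion approval."""

    folder: PurePosixPath
    expires: date

    def covers(self, path, today):
        # The approval covers the folder and everything below it.
        inside = path == self.folder or self.folder in path.parents
        # The approval lasts until the date shown.
        return inside and today < self.expires


def offer_deletion_approval(folder, task_folders, mode, today, limit_days=None):
    """Hypothetical: return the approval on offer, or None if there is none."""
    if mode == "Auto" or folder not in task_folders:
        return None
    days = 30 if limit_days is None else limit_days
    return DeletionApproval(folder, today + timedelta(days=days))


reports = PurePosixPath("/data/reports")  # hypothetical folder chosen on the task
approval = offer_deletion_approval(reports, {reports}, "Manual", date(2025, 6, 1))
print(approval.expires)  # 2025-07-01
print(approval.covers(reports / "may" / "draft.txt", date(2025, 6, 15)))  # True
print(approval.covers(PurePosixPath("/data/reports-old/a.txt"), date(2025, 6, 15)))  # False
```

The check compares path components instead of string prefixes, so a sibling folder such as `reports-old` isn't covered. It doesn't resolve `..` segments or symbolic links.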

In Claude Desktop 19.56994.0 or later, a scheduled task that exchanges files with a managed MCP server also needs an [approval to exchange those files](/docs/third-party/claude-desktop/managed-mcp-servers#let-a-scheduled-task-exchange-files). The task's page doesn't list that approval.

In Claude Desktop 19.28495.1 or later, an unattended run of a recurring task in the Code tab can pause its own task without asking, in every permission mode. Claude Desktop notifies the user, and the task's page shows **Paused** with **By Claude**. A deny or ask rule for `mcp__scheduled-tasks__update_scheduled_task` still applies. In Claude Desktop 20.12914.0 or later, a run in the Claude tab in **Auto** on macOS and Linux can also pause its own task without asking, if the safety classifier allows it.
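
The conditions differ by tab, which the following sketch sets side by side for an unattended run. The function is hypothetical. In the Code tab, a deny or ask rule for the tool still applies, and in the Claude tab, your `"ask"` and `"blocked"` policies still apply.

```python
def pauses_without_asking(
    tab, app_version, mode, *, recurring=True, os_name="macOS",
    rule=None, classifier_allows=False,
):
    """Hypothetical: can an unattended run pause its own task with no prompt?

    In the Code tab, rule is the rule, if any, for
    mcp__scheduled-tasks__update_scheduled_task. In the Claude tab, it is your policy.
    """
    if tab == "code":
        if rule in ("deny", "ask"):
            return False
        # The permission mode doesn't matter in the Code tab.
        return recurring and app_version >= (19, 28495, 1)
    if rule in ("ask", "blocked"):
        return False
    return (
        app_version >= (20, 12914, 0)
        and mode == "Auto"
        and os_name in ("macOS", "Linux")
        and classifier_allows
    )


print(pauses_without_asking("code", (19, 28495, 1), "Manual"))  # True
print(pauses_without_asking("code", (19, 28495, 1), "Manual", rule="ask"))  # False
```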

### Permission mode of a scheduled task in the Claude tab

In Claude Desktop 19.56994.0 or later, the mode in which a new scheduled task in the Claude tab starts depends on [`autoModeEnabled`](/docs/third-party/claude-desktop/configuration#automodeenabled):

* **`true`**: the task starts in **Auto**, whether Claude creates the task or the user creates it on the **Scheduled** page. A task that Claude creates in a [project chat's thread](/docs/third-party/claude-desktop/data-storage#project-chats) starts in **Manual**.
* **`false` or unset**: the task starts in **Manual**

In earlier versions, every new scheduled task in the Claude tab starts in **Manual**. An update doesn't change the mode of an existing task, and a new task doesn't inherit the mode that the user last picked for a session.
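
These rules can be sketched as one function. The name `starting_mode` and its parameters are hypothetical, and `None` stands for an unset key.

```python
def starting_mode(app_version, auto_mode_enabled, created_by_claude_in_project_thread=False):
    """Hypothetical: return the mode of a new scheduled task in the Claude tab."""
    if app_version < (19, 56994, 0):
        return "Manual"
    if auto_mode_enabled is not True:
        # Covers both false and unset (None).
        return "Manual"
    if created_by_claude_in_project_thread:
        return "Manual"
    return "Auto"


print(starting_mode((19, 56994, 0), True))  # Auto
print(starting_mode((19, 56994, 0), None))  # Manual
```

The mode that the user last picked for a session isn't an input, because it doesn't affect the result.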

Where `autoModeEnabled` is `true`, the user can choose **Auto** or **Manual** under **Permissions** when creating or editing the task. **Auto** needs a [model that supports it](https://code.claude.com/docs/en/permission-modes#eliminate-prompts-with-auto-mode).

In Claude Desktop 20.3155.0 or later, the user can also choose **Skip all approvals** under **Permissions** if you set `skipApprovalsEnabled` to `true`. Scheduled runs then act without most approvals, even when nobody is at the device. See [Tasks that skip all approvals](/docs/third-party/claude-desktop/configuration#tasks-that-skip-all-approvals).
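
A rough sketch of which modes a task can use follows. The function is hypothetical. It leaves out **Skip all approvals** when `disableBypassPermissionsMode` is `true`, and it leaves out **Auto** when the model doesn't support it. A ban on bypass mode in Claude Code's managed settings also turns off **Skip all approvals**, and the sketch doesn't check for it.

```python
def usable_modes(app_version, config, model_supports_auto):
    """Hypothetical: list the permission modes that a task can use."""
    modes = ["Manual"]
    if config.get("autoModeEnabled") is True and model_supports_auto:
        modes.append("Auto")
    # disableBypassPermissionsMode turns off Skip all approvals.
    if (
        app_version >= (20, 3155, 0)
        and config.get("skipApprovalsEnabled") is True
        and config.get("disableBypassPermissionsMode") is not True
    ):
        modes.append("Skip all approvals")
    return modes


print(usable_modes((20, 3155, 0), {"autoModeEnabled": True}, True))  # ['Manual', 'Auto']
```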

## Reminders that Claude sets in a task

In Claude Desktop 20.12914.0 or later, a user working in a task in the Claude tab can ask Claude to remind them of something or to check on something later. Claude can also set a reminder for itself, for example to look again at work that's under way. At the set time, Claude Desktop sends the reminder into the same task, and Claude continues working there, even when the user is away. In Claude Desktop 20.24353.0 or later, Claude can also set reminders in chats and in a scheduled task's run.

* **Approval**: Claude sets a reminder without asking the user. The work that follows runs in the task's permission mode, and its prompts wait for the user.
* **While the app is closed**: a reminder that comes due is sent the next time the app opens
* **Limit**: after 100 reminders in a row with no message from the user, Claude can't set another one in that task
* **Turn reminders off**: set [`scheduledTasksEnabled`](/docs/third-party/claude-desktop/configuration#scheduledtasksenabled) to `false`. Claude then can't set reminders, and those that are waiting aren't sent.

## Where users see what ran

Users can see how each task's latest run went without opening the run:

* **Sidebar**: each scheduled task in the Claude tab that is turned on has its own row, marked when its latest run failed, is waiting for the user, is unread, or is running
* **Scheduled pages in the Claude and Code tabs, and each task's page**: the status of the latest run, such as **Last run failed, will try again**, **Needs input**, **Waiting for you to sign in**, or **Didn’t run**. Code's **Scheduled** page hides a finished one-time task until the user opens the page's sort menu and selects **Include completed**.
* **Notifications**: unless the user has turned them off, Claude Desktop sends a desktop notification when a run finishes, fails, waits for the user, or can't start. In Claude Desktop 20.10192.0 or later, users can turn off only these notifications with the **Scheduled tasks** switch under **Notifications** in **Settings**, and the notification about a finished run can include a line in which Claude says what it found. When a recurring task's run finds nothing new, Claude can end the run without a notification.
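
The notification rules can be sketched as follows, assuming Claude Desktop 20.10192.0 or later. The function, the event names, and the `quiet_finish` flag (Claude chose to end the run without a notification) are hypothetical.

```python
# Hypothetical names for the four events that notify the user.
NOTIFY_EVENTS = {"finished", "failed", "waiting_for_user", "cannot_start"}


def sends_notification(event, *, notifications_on=True, scheduled_tasks_switch=True,
                       recurring=True, quiet_finish=False):
    """Hypothetical: report whether a run event produces a desktop notification."""
    if not (notifications_on and scheduled_tasks_switch):
        return False
    if event == "finished" and recurring and quiet_finish:
        # The run found nothing new, and Claude ended it quietly.
        return False
    return event in NOTIFY_EVENTS


print(sends_notification("failed"))  # True
print(sends_notification("finished", quiet_finish=True))  # False
```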

For a support request, the [diagnostic report](/docs/third-party/claude-desktop/installation-troubleshooting#generate-a-diagnostic-report) has a **Scheduled tasks** section.

## Configuration keys for scheduled tasks

These keys control scheduled tasks for your organization:

* [`scheduledTasksEnabled`](/docs/third-party/claude-desktop/configuration#scheduledtasksenabled): turns scheduled tasks on or off in the Claude and Code tabs
* [`keepAwakeEnabled`](/docs/third-party/claude-desktop/configuration#keepawakeenabled): allows keep-awake, or blocks it and hides its toggles
* [`mcpScheduledTaskApprovalLifetimeDays`](/docs/third-party/claude-desktop/configuration#mcpscheduledtaskapprovallifetimedays): sets how many days a task's approvals of connector tools and file deletion last. For its values and the approvals that it doesn't cover, see [Tool approvals on scheduled tasks](/docs/third-party/claude-desktop/configuration#tool-approvals-on-scheduled-tasks).
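
The following sketch lists these keys with values for a setup that allows scheduled tasks and keep-awake and limits approvals to seven days. The key names come from this page. Check the linked configuration entries for the format that your deployment uses.

```python
config = {
    "scheduledTasksEnabled": True,
    "keepAwakeEnabled": True,  # a boolean
    "mcpScheduledTaskApprovalLifetimeDays": 7,  # a whole number of days from 1 to 3650
}

for key, value in config.items():
    print(key, value)
```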