# Recommended security profiles
Source: https://claude.com/docs/third-party/claude-desktop/security-profiles

Start your Claude Desktop on 3P configuration from a Standard, Restricted, or Locked down example, and see which connections remain when locked down.

A security profile is a set of [configuration keys](/docs/third-party/claude-desktop/configuration) that an administrator can start from for Claude Desktop on third-party (3P). These profiles are examples, not built-in presets. Adjust them for your environment, and add the inference-provider keys for your cloud to the profile you choose.

On a Claude apps gateway, and on Claude Desktop versions earlier than 19.28495.0, write `allowedEgressHosts` under its [earlier name](/docs/third-party/claude-desktop/configuration#earlier-names-of-six-keys), `coworkEgressAllowedHosts`.
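
If you generate configuration with a script, a minimal sketch like this one can pick the key name. The `egress_key_name` helper is hypothetical. It assumes that either condition alone (a gateway, or an older version) calls for the earlier name, and that versions are dot-separated integers.

```python
def egress_key_name(version: str, on_gateway: bool) -> str:
    """Hypothetical helper: return the key name for the egress host allowlist."""
    # Assumption: versions are dot-separated integers, compared field by field.
    parsed = tuple(int(part) for part in version.split("."))
    # Assumption: a gateway or an older version is enough to need the earlier name.
    if on_gateway or parsed < (19, 28495, 0):
        return "coworkEgressAllowedHosts"
    return "allowedEgressHosts"


# Example: write the allowlist under whichever name applies to this deployment.
config = {egress_key_name("19.28495.0", on_gateway=False): ["*.example.corp"]}
```

Comparing integer tuples avoids string-ordering mistakes, such as treating `9.0.0` as newer than `19.28495.0`.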

The Restricted and Locked down profiles allow `~/Claude/Projects`, where Claude Desktop [keeps project files by default](/docs/third-party/claude-desktop/data-storage#data-shared-with-standard-claude-desktop). If your `allowedWorkspaceFolders` list has only `~/Documents/Claude`, add `~/Claude/Projects`. If you don't add it, Claude Desktop 20.24353.0 or later keeps project files in the Documents folder, which a personal iCloud or OneDrive account can sync. Projects that already have files in Documents keep using that folder, and so do new projects if the user's **Storage folder** is `~/Documents/Claude`.
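
A minimal sketch of that update to an existing folder list follows. The `ensure_projects_folder` helper is hypothetical, and it assumes each entry is a `{"path": ...}` object, as in the profile tables.

```python
PROJECTS_PATH = "~/Claude/Projects"


def ensure_projects_folder(folders: list) -> list:
    """Hypothetical helper: return a copy of the list that includes PROJECTS_PATH."""
    # Assumption: paths match as exact strings, so a parent folder such as
    # "~/Claude" is not treated as already covering the projects folder.
    if any(entry.get("path") == PROJECTS_PATH for entry in folders):
        return list(folders)
    return [*folders, {"path": PROJECTS_PATH}]


# Example: a list that has only the Documents folder gains the projects folder.
updated = ensure_projects_folder([{"path": "~/Documents/Claude"}])
```

Running the helper twice gives the same list, so it is safe to apply on every deployment run. It changes only the allowlist and does not move files that are already in Documents.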

## Standard profile

Recommended for most enterprise deployments. Telemetry and auto-updates stay on so Anthropic can diagnose issues and ship fixes; users can extend Claude Desktop with their own connectors.

| Key | Value |
| - | - |
| [`deploymentOrganizationUuid`](/docs/third-party/claude-desktop/configuration#deploymentorganizationuuid) | `<your-org-uuid>` |
| [`autoUpdaterEnforcementHours`](/docs/third-party/claude-desktop/configuration#autoupdaterenforcementhours) | `24` |
| [`isDesktopExtensionSignatureRequired`](/docs/third-party/claude-desktop/configuration#isdesktopextensionsignaturerequired) | `true` |
| [`otlpEndpoint`](/docs/third-party/claude-desktop/configuration#otlpendpoint) | `<your-collector>` |
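
The table above can be sketched as a small script that fills in your values and prints the keys as JSON. The `standard_profile` function is hypothetical, and the flat JSON object is an assumption: convert the output to whatever format your management tool expects.

```python
import json


def standard_profile(org_uuid: str, collector: str) -> dict:
    """Hypothetical helper: return the Standard profile keys as a dictionary."""
    return {
        "deploymentOrganizationUuid": org_uuid,
        "autoUpdaterEnforcementHours": 24,
        "isDesktopExtensionSignatureRequired": True,
        "otlpEndpoint": collector,
    }


# Placeholders from the table; replace them with your own values.
profile = standard_profile("<your-org-uuid>", "<your-collector>")

# Assumption: a flat JSON object. json.dumps writes Python True as JSON true.
print(json.dumps(profile, indent=2))
```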

## Restricted profile

For regulated environments that need to control what users can connect Claude Desktop to, while still letting Anthropic support the deployment.

| Key | Value |
| - | - |
| [`deploymentOrganizationUuid`](/docs/third-party/claude-desktop/configuration#deploymentorganizationuuid) | `<your-org-uuid>` |
| [`deploymentMode`](/docs/third-party/claude-desktop/configuration#deploymentmode) | `3p` |
| [`disableDeploymentModeChooser`](/docs/third-party/claude-desktop/configuration#disabledeploymentmodechooser) | `true` |
| [`disableNonessentialTelemetry`](/docs/third-party/claude-desktop/configuration#disablenonessentialtelemetry) | `true` |
| [`disableNonessentialServices`](/docs/third-party/claude-desktop/configuration#disablenonessentialservices) | `true` |
| [`isLocalDevMcpEnabled`](/docs/third-party/claude-desktop/configuration#islocaldevmcpenabled) | `false` |
| [`isDesktopExtensionEnabled`](/docs/third-party/claude-desktop/configuration#isdesktopextensionenabled) | `false` |
| [`allowedWorkspaceFolders`](/docs/third-party/claude-desktop/configuration#allowedworkspacefolders) | `[{"path":"~/Documents/Claude"},{"path":"~/Claude/Projects"}]` |
| [`allowedEgressHosts`](/docs/third-party/claude-desktop/configuration#coworkegressallowedhosts) | `["*.example.corp"]` |
| [`otlpEndpoint`](/docs/third-party/claude-desktop/configuration#otlpendpoint) | `<your-collector>` |
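
Each profile still needs the inference-provider keys for your cloud. This minimal sketch merges them into the Restricted profile without letting them overwrite a security setting. The `add_provider_keys` helper and the `hypotheticalProviderKey` name are made up for illustration; take the real key names from the configuration reference.

```python
# Keys and values from the Restricted profile table.
RESTRICTED = {
    "deploymentOrganizationUuid": "<your-org-uuid>",
    "deploymentMode": "3p",
    "disableDeploymentModeChooser": True,
    "disableNonessentialTelemetry": True,
    "disableNonessentialServices": True,
    "isLocalDevMcpEnabled": False,
    "isDesktopExtensionEnabled": False,
    "allowedWorkspaceFolders": [
        {"path": "~/Documents/Claude"},
        {"path": "~/Claude/Projects"},
    ],
    "allowedEgressHosts": ["*.example.corp"],
    "otlpEndpoint": "<your-collector>",
}


def add_provider_keys(profile: dict, provider_keys: dict) -> dict:
    """Hypothetical helper: merge provider keys into a copy of the profile."""
    # Refuse the merge if a provider key would replace a profile key.
    overlap = profile.keys() & provider_keys.keys()
    if overlap:
        raise ValueError(f"provider keys overwrite profile keys: {sorted(overlap)}")
    return {**profile, **provider_keys}


# "hypotheticalProviderKey" is a stand-in, not a real configuration key.
config = add_provider_keys(RESTRICTED, {"hypotheticalProviderKey": "<value>"})
```

Failing on overlap makes any change to a profile key a deliberate edit to the profile itself rather than a side effect of the merge.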

## Locked down profile

For air-gapped or maximally restricted environments. **The app's own traffic goes only to your inference endpoint and OTLP collector**, with two exceptions: `downloads.claude.ai` for the VM bundle and Claude CLI binary at session start (unless you deploy the [offline installer](/docs/third-party/claude-desktop/offline-installation)), and GitHub and a repository's `origin` for Code sessions. These connections and responsibilities remain under this profile:

* **Code sessions**: the app reads pull request status from GitHub with the user's own `gh` sign-in, and fetches from `origin`.
* **Virtual machine**: Claude's virtual machine still [checks for its own updates](/docs/third-party/claude-desktop/firewall#updates-inside-the-virtual-machine) directly.
* **Certificate checks**: on Windows, the app has Windows [ask DigiCert whether the certificates that signed the app are revoked](/docs/third-party/claude-desktop/firewall#certificate-checks-on-windows). If you block these requests, have your firewall reject them immediately. The app then runs without the check.
* **Windows Error Reporting**: if the app stops responding or crashes on a device where Windows sends optional diagnostic data, Windows can send Microsoft a dump of the app's memory. The dump can hold conversation text or a credential. To prevent the upload, [exclude the app from Windows Error Reporting](/docs/third-party/claude-desktop/data-storage#windows-error-reporting).
* **Shell commands**: Code sessions on Windows, and on Linux without Claude Code's sandbox dependencies, [run shell commands unsandboxed](/docs/third-party/claude-desktop/code-sandbox#where-the-sandbox-runs), so those commands can reach any host your network allows. To prevent that, [turn off Code](/docs/third-party/claude-desktop/code#turn-off-code) on those devices.
* **Logs and updates**: with this profile, Anthropic receives no telemetry or logs from the app and does not deliver updates, so your team owns log collection and update distribution.
* **Conversation content**: on Microsoft Foundry, the Claude models behind your inference endpoint run in an Anthropic-operated service, so conversation content still reaches Anthropic-operated infrastructure under this profile, as described under [Data handling by provider](/docs/third-party/claude-desktop/overview#data-handling-by-provider). The same is true on the Claude API, Claude Platform on AWS, and Claude Models on Google Cloud (Anthropic managed).
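
For a firewall review, the network conditions above can be sketched as a per-device checklist. The `Device` fields, the `remaining_destinations` function, and the destination labels are hypothetical. The labels are descriptions rather than exact hostnames, so check the firewall page before writing rules.

```python
from dataclasses import dataclass


@dataclass
class Device:
    """Hypothetical description of one managed device."""
    os_name: str                         # assumed values: "windows", "macos", "linux"
    offline_installer: bool = False
    code_enabled: bool = True
    sandbox_dependencies: bool = True    # only considered on Linux
    optional_diagnostics: bool = False   # Windows sends optional diagnostic data
    excluded_from_wer: bool = False      # excluded from Windows Error Reporting


def remaining_destinations(device: Device) -> list:
    """List descriptive labels for connections left under Locked down."""
    found = ["inference endpoint", "OTLP collector", "VM update check"]
    if not device.offline_installer:
        found.append("downloads.claude.ai")
    if device.os_name == "windows":
        found.append("DigiCert revocation check")
        if device.optional_diagnostics and not device.excluded_from_wer:
            found.append("Windows Error Reporting")
    if device.code_enabled:
        found += ["GitHub", "repository origin"]
        # Shell commands run unsandboxed on Windows, and on Linux when the
        # sandbox dependencies are missing.
        unsandboxed = device.os_name == "windows" or (
            device.os_name == "linux" and not device.sandbox_dependencies
        )
        if unsandboxed:
            found.append("any host the network allows")
    return found


# Example: a Windows device with the offline installer and Code turned off.
result = remaining_destinations(
    Device("windows", offline_installer=True, code_enabled=False)
)
```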

| Key | Value |
| - | - |
| [`deploymentMode`](/docs/third-party/claude-desktop/configuration#deploymentmode) | `3p` |
| [`disableDeploymentModeChooser`](/docs/third-party/claude-desktop/configuration#disabledeploymentmodechooser) | `true` |
| [`disableEssentialTelemetry`](/docs/third-party/claude-desktop/configuration#disableessentialtelemetry) | `true` |
| [`disableNonessentialTelemetry`](/docs/third-party/claude-desktop/configuration#disablenonessentialtelemetry) | `true` |
| [`disableNonessentialServices`](/docs/third-party/claude-desktop/configuration#disablenonessentialservices) | `true` |
| [`disableAutoUpdates`](/docs/third-party/claude-desktop/configuration#disableautoupdates) | `true` |
| [`modelCatalogEnabled`](/docs/third-party/claude-desktop/configuration#modelcatalogenabled) | `false` |
| [`isLocalDevMcpEnabled`](/docs/third-party/claude-desktop/configuration#islocaldevmcpenabled) | `false` |
| [`isDesktopExtensionEnabled`](/docs/third-party/claude-desktop/configuration#isdesktopextensionenabled) | `false` |
| [`skillCreationEnabled`](/docs/third-party/claude-desktop/configuration#skillcreationenabled) | `false` |
| [`userPluginMarketplacesEnabled`](/docs/third-party/claude-desktop/configuration#userpluginmarketplacesenabled) | `false` |
| [`userPluginUploadsEnabled`](/docs/third-party/claude-desktop/configuration#userpluginuploadsenabled) | `false` |
| [`scheduledTasksEnabled`](/docs/third-party/claude-desktop/configuration#scheduledtasksenabled) | `false` |
| [`disabledBuiltinTools`](/docs/third-party/claude-desktop/configuration#disabledbuiltintools) | `["WebSearch","WebFetch"]` |
| [`allowedEgressHosts`](/docs/third-party/claude-desktop/configuration#coworkegressallowedhosts) | `[]` |
| [`allowedWorkspaceFolders`](/docs/third-party/claude-desktop/configuration#allowedworkspacefolders) | `[{"path":"~/Documents/Claude"},{"path":"~/Claude/Projects"}]` |
| [`otlpEndpoint`](/docs/third-party/claude-desktop/configuration#otlpendpoint) | `<your-collector>` |
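
To confirm that a deployed configuration still matches this profile, you could compare it against the table. This is a minimal sketch: the `find_drift` helper is hypothetical, and it assumes you have already loaded the configuration into a dictionary with parsed booleans and lists. It skips `otlpEndpoint` because that value differs per organization.

```python
# Fixed keys and values from the Locked down profile table.
# Assumption: the configuration uses allowedEgressHosts, not its earlier name.
LOCKED_DOWN = {
    "deploymentMode": "3p",
    "disableDeploymentModeChooser": True,
    "disableEssentialTelemetry": True,
    "disableNonessentialTelemetry": True,
    "disableNonessentialServices": True,
    "disableAutoUpdates": True,
    "modelCatalogEnabled": False,
    "isLocalDevMcpEnabled": False,
    "isDesktopExtensionEnabled": False,
    "skillCreationEnabled": False,
    "userPluginMarketplacesEnabled": False,
    "userPluginUploadsEnabled": False,
    "scheduledTasksEnabled": False,
    "disabledBuiltinTools": ["WebSearch", "WebFetch"],
    "allowedEgressHosts": [],
    "allowedWorkspaceFolders": [
        {"path": "~/Documents/Claude"},
        {"path": "~/Claude/Projects"},
    ],
}


def find_drift(config: dict) -> list:
    """Hypothetical helper: return sorted profile keys that are missing or differ."""
    # Lists compare in order, so a reordered list is also reported.
    return sorted(
        key
        for key, expected in LOCKED_DOWN.items()
        if key not in config or config[key] != expected
    )


# Example: a configuration where auto-updates were turned back on.
drift = find_drift({**LOCKED_DOWN, "disableAutoUpdates": False})
```

A missing key counts as drift, because an unset key does not guarantee the locked down value. Extra keys, such as your inference-provider keys, are ignored.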