# Control SSH connections and file downloads
Source: https://claude.com/docs/third-party/claude-desktop/ssh-access

Pre-configure SSH connections, allow jump hosts, turn off local Code sessions, and limit which files users download from a host

After you turn on [SSH remote sessions](/docs/third-party/claude-desktop/ssh-remote-sessions), you can give users ready-made connections, control where their Code sessions run, and limit the files that they download.

## Pre-configure SSH connections for users

To put named SSH connections in each user's environment picker, add [`sshConfigs`](/docs/third-party/claude-desktop/configuration#sshconfigs) to the Claude Desktop configuration that you deliver to devices. If users applied the configuration locally, [use Claude Code's managed settings](#connections-in-claude-code-managed-settings) instead.

For example, these keys in [Claude Desktop's Linux configuration file](/docs/third-party/claude-desktop/configuration-format#the-linux-configuration-file), alongside your other settings, allow one domain and add one connection:

```json /etc/claude-desktop/managed-settings.json
{
  "sshHostAllowlist": ["*.dev.example.com"],
  "sshConfigs": [
    {
      "id": "build01",
      "name": "Build server",
      "sshHost": "build01.dev.example.com"
    }
  ]
}
```

**Build server** appears under **Other machines** in the environment picker after the user quits and reopens Claude Desktop. Before Claude Desktop 19.28495.1, it appears under **SSH**.

* **Other formats**: in a `.mobileconfig` or registry policy, write the array as a [JSON string](/docs/third-party/claude-desktop/configuration-format#value-types). In a bootstrap response, the key goes inside the `codeSurface` object and is one of the [keys that require user consent](/docs/third-party/claude-desktop/bootstrap#keys-that-require-user-consent).
* **Allowed hosts**: `sshConfigs` doesn't turn SSH remote sessions on. A connection whose resolved hostname matches no `sshHostAllowlist` entry still appears, but Claude Desktop [refuses to connect to it](/docs/third-party/claude-desktop/ssh-troubleshooting#your-organization-doesn%E2%80%99t-allow-this-ssh-connection).
* **Invalid entries**: Claude Desktop ignores an entry with a missing or invalid field, such as an `sshPort` value in quotes, and keeps the other entries.
* **Default folder**: in Claude Desktop 20.12914.0 or later, add `startDirectory` to an entry to name the folder on the host where new sessions start. The value must begin with `/` or `~/`, such as `~/projects`. Users still confirm that they trust the folder.
* **What users can change**: in the app, users can add their own connections but can't edit or delete a managed one. A connection with the same `id` in the user's own Claude Code settings replaces the managed one.
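
Because Claude Desktop ignores an invalid entry, it can help to check entries before you deliver them. The following minimal sketch checks a list of connections and shapes the valid ones for each delivery format. The list of required fields, the `problems` helper, and the `gpu01` connection are assumptions for illustration, not Claude Desktop's own validation.

```python
import json

# Assumption: these fields are treated as required only because the
# example connection has them.
REQUIRED = ("id", "name", "sshHost")


def problems(entry):
    """Hypothetical helper: return the reasons that an entry looks invalid."""
    found = [f"missing {key}" for key in REQUIRED if not entry.get(key)]
    port = entry.get("sshPort")
    if port is not None and type(port) is not int:
        found.append("sshPort must be a number without quotes")
    start = entry.get("startDirectory")
    if start is not None and not str(start).startswith(("/", "~/")):
        found.append("startDirectory must begin with / or ~/")
    return found


connections = [
    {
        "id": "build01",
        "name": "Build server",
        "sshHost": "build01.dev.example.com",
        "startDirectory": "~/projects",
    },
    # Hypothetical entry whose port is in quotes, so the check rejects it.
    {
        "id": "gpu01",
        "name": "GPU server",
        "sshHost": "gpu01.dev.example.com",
        "sshPort": "2222",
    },
]

for entry in connections:
    for problem in problems(entry):
        print(f"{entry.get('id')}: {problem}")

valid = [entry for entry in connections if not problems(entry)]

# Linux configuration file: the key holds the array itself.
linux_file = {"sshConfigs": valid}
# .mobileconfig or registry policy: the value is the array as a JSON string.
policy_value = json.dumps(valid)
# Bootstrap response: the key goes inside the codeSurface object.
bootstrap_response = {"codeSurface": {"sshConfigs": valid}}
```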

### Connections in Claude Code managed settings

On devices where users applied the configuration locally, [add `sshConfigs` to Claude Code's managed settings](/docs/third-party/claude-desktop/code-managed-settings). If you put the key in Claude Desktop's own profile, registry policy, or Linux file, the app [stops reading the configuration that users applied](/docs/third-party/claude-desktop/mdm#update-keys-and-managed-precedence).

* **Connections from both sources**: the environment picker shows Claude Code's connections and those in your Claude Desktop configuration. Where two have the same `id`, it shows the Claude Desktop one.
* **Invalid entries**: one invalid entry makes Claude Code drop the whole [`sshConfigs`](https://code.claude.com/docs/en/settings-reference#sshconfigs) key from that file or policy, and the app shows no message. The other keys, including `disableDesktopLocalSessions`, still apply.
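
The two sources treat duplicates and invalid entries differently. This sketch models those rules for one Claude Code file or policy and one Claude Desktop configuration, with Claude Code's entries listed first. The `is_valid` test is a simplified stand-in, and the host names and functions are hypothetical.

```python
def is_valid(entry):
    # A simplified stand-in for the real validation rules.
    return all(entry.get(key) for key in ("id", "name", "sshHost"))


def picker_connections(code_entries, desktop_entries):
    """Hypothetical model of the managed connections in the picker."""
    # Claude Code drops the whole key if any entry is invalid.
    code = code_entries if all(map(is_valid, code_entries)) else []
    # Claude Desktop ignores only the invalid entries.
    desktop = [entry for entry in desktop_entries if is_valid(entry)]
    desktop_ids = {entry["id"] for entry in desktop}
    # On a shared id, the Claude Desktop entry wins.
    return [e for e in code if e["id"] not in desktop_ids] + desktop


code_entries = [
    {"id": "build01", "name": "Old build", "sshHost": "old.dev.example.com"},
    {"id": "test01", "name": "Test", "sshHost": "test01.dev.example.com"},
]
desktop_entries = [
    {"id": "build01", "name": "Build server",
     "sshHost": "build01.dev.example.com"},
]

merged = picker_connections(code_entries, desktop_entries)
print(sorted(entry["name"] for entry in merged))  # ['Build server', 'Test']

# One entry without sshHost removes every Claude Code connection.
broken = code_entries + [{"id": "x", "name": "No host"}]
after_error = picker_connections(broken, desktop_entries)
print(sorted(entry["name"] for entry in after_error))  # ['Build server']
```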

## Turn off local Code sessions

To turn off Code sessions that run on the device:

1. Make sure that the [`sshHostAllowlist` that applies on the device](#interaction-with-claude-code-managed-settings-on-the-device) allows the hosts that users need. If SSH remote sessions are off too, users can start neither a local session nor an SSH one.
2. If you pre-configure connections, make the first `sshConfigs` entry an allowed host that every affected user can use. Claude Desktop selects that entry for a user who hasn't selected or added a connection in the app. If both sources define connections, Claude Code's entries come before those in your Claude Desktop configuration.
3. Set [`disableDesktopLocalSessions`](/docs/third-party/claude-desktop/configuration#disabledesktoplocalsessions) to `true`. Choose the place by how devices get their configuration:
   * **Device management**: set the key alongside your other Claude Desktop settings.
   * **A bootstrap server or the Enterprise Admin Console**: set the key in the server's response or in the console. That configuration replaces the value from device management, even where it leaves the key out.
   * **Applied locally by users**: add [Claude Code's key of the same name](https://code.claude.com/docs/en/settings-reference#disabledesktoplocalsessions) to [Claude Code's managed settings](/docs/third-party/claude-desktop/code-managed-settings).

If you set the key in both Claude Desktop's configuration and Claude Code's managed settings, `true` in either one turns local Code sessions off.
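
These rules can be sketched as a small function. It treats an unset key as leaving local sessions on and takes each source as the dictionary that holds the key. In a bootstrap response, that is the `codeSurface` object. The function and its parameters are hypothetical.

```python
KEY = "disableDesktopLocalSessions"


def local_sessions_disabled(device_management, remote_config, code_managed):
    """Hypothetical model. remote_config is None when the device uses no
    bootstrap server and no admin console. For a bootstrap response, pass
    its codeSurface object."""
    # A bootstrap or console configuration replaces the device management
    # value, even where it leaves the key out.
    desktop = device_management if remote_config is None else remote_config
    # true in either place turns local Code sessions off.
    return desktop.get(KEY) is True or code_managed.get(KEY) is True


profile = {KEY: True}
print(local_sessions_disabled(profile, None, {}))          # True
print(local_sessions_disabled(profile, {}, {}))            # False
print(local_sessions_disabled(profile, {}, {KEY: True}))   # True
```

The second call shows the case to watch for: the profile sets the key, but a bootstrap response that omits it leaves local sessions on.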

New Claude Code managed settings can replace Claude Desktop's policy, including the sandbox. To put a key in those settings, follow [Add a key to Claude Code managed settings](/docs/third-party/claude-desktop/code-managed-settings).

## Turn off scripts in HTML previews

In Claude Desktop 19.56994.0 or later, most HTML files open as a preview by default, so a page's scripts run as soon as the user opens the file. To keep HTML previews in SSH remote sessions from running the scripts in the previewed file, set [`disableRemotePreviewScripts`](https://code.claude.com/docs/en/desktop#turn-off-scripts-in-ssh-and-wsl-previews-for-your-organization) to `true` on the device. Follow [Add a key to Claude Code managed settings](/docs/third-party/claude-desktop/code-managed-settings).
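
As a minimal sketch, this adds the key to the text of an existing JSON managed-settings file and keeps the keys that are already there. It assumes that the key sits at the top level of the file. The `add_key` helper and the existing contents are hypothetical, and the sketch prints the result instead of writing a file.

```python
import json


def add_key(existing_text, key, value):
    """Hypothetical helper: return the settings text with one key set."""
    settings = json.loads(existing_text) if existing_text.strip() else {}
    # Assumption: the key belongs at the top level of the file.
    settings[key] = value
    return json.dumps(settings, indent=2) + "\n"


# Hypothetical contents of an existing managed-settings file.
existing = '{"disableDesktopLocalSessions": true}'
updated = add_key(existing, "disableRemotePreviewScripts", True)
print(updated)
```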

## Change the allowlist

Plan for users' sessions before you change [`sshHostAllowlist`](/docs/third-party/claude-desktop/ssh-remote-sessions#allowlist-values):

* **Remove a host**: once a device applies an allowlist that no longer allows the host, Claude Desktop refuses new sessions on that host and new connections to it. Within minutes, it also ends the sessions and terminals that are running there and discards messages that haven't been sent yet. Allowing the host again doesn't restore them. An empty list (`[]`) ends sessions and terminals on every host.

  Claude Desktop ends nothing when it can't be sure of your list: for example, if you delete the whole key, if the list comes from a per-user Windows policy or from a configuration that the user applied locally, or if a Linux configuration file has a key that the installed release doesn't recognize. Removing only a jump host ends nothing either.

  If a device isn't connected to the host when it applies the list, Claude Code on the host continues as it does [through any dropped connection](/docs/third-party/claude-desktop/ssh-disconnects#what-happens-when-claude-desktop-disconnects). To be sure that the work has ended, stop its processes on the host. Versions earlier than Claude Desktop 19.28495.1 don't stop a session that is already running on the host.

* **Replace an entry**: if a [bootstrap server](/docs/third-party/claude-desktop/bootstrap#availability) or the [admin console](/docs/third-party/claude-desktop/admin-console#configuration-updates) delivers the allowlist, add the new entry first. Remove the old entry after Claude Desktop has restarted on users' devices.

  In Claude Desktop 20.24353.0 or later, you can replace the entry in one change, which an open app applies without a restart. Don't combine it with another change that needs a restart, because the app then removes the old entry at once and adds the new entry only at that restart.
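
Before you change the list, you can estimate which hosts lose access at each step. This sketch builds the two lists for an add-first replacement and compares them against known hosts. It follows the matching rules in [Allowlist values](/docs/third-party/claude-desktop/ssh-remote-sessions#allowlist-values), and the host names and helpers are hypothetical.

```python
def allowed(host, allowlist):
    # Matching is case-insensitive and ignores a user@ prefix.
    host = host.rpartition("@")[2].lower()
    for entry in map(str.lower, allowlist):
        if entry == "*" or entry == host:
            return True
        # *.example.com matches example.com and any subdomain at any depth.
        if entry.startswith("*.") and (
            host == entry[2:] or host.endswith(entry[1:])
        ):
            return True
    return False


def hosts_losing_access(hosts, old_list, new_list):
    """Return the hosts that old_list allows and new_list doesn't."""
    return [h for h in hosts if allowed(h, old_list) and not allowed(h, new_list)]


def replacement_steps(current, old_entry, new_entry):
    """Return the list to deliver first and the list to deliver after
    Claude Desktop has restarted on users' devices."""
    first = current + [new_entry]
    second = [entry for entry in first if entry != old_entry]
    return first, second


# Hypothetical hosts and entries.
hosts = ["build01.dev.example.com", "build02.eng.example.com"]
current = ["*.dev.example.com"]
first, second = replacement_steps(current, "*.dev.example.com", "*.eng.example.com")

print(hosts_losing_access(hosts, current, first))  # []
print(hosts_losing_access(hosts, first, second))   # ['build01.dev.example.com']
```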

### Jump hosts and the allowlist

Claude Desktop 3.1623.0 or later checks jump hosts (bastions) against `sshHostAllowlist`, so add the jump hosts before [devices update](/docs/third-party/claude-desktop/telemetry#auto-updates). It checks the jump hosts that the device's `~/.ssh/config` names for the session's host, either in `ProxyJump` or in a `ProxyCommand` written as `ssh -W %h:%p <host>`. Connecting or reconnecting fails if one of these jump hosts isn't listed (see [Your organization doesn't allow this SSH connection](/docs/third-party/claude-desktop/ssh-troubleshooting#your-organization-doesn%E2%80%99t-allow-this-ssh-connection)).

> [!WARNING]
>
> List only jump hosts that you'd also let users run sessions on. Users can start a session on any host that you list, and that session receives your [inference credential](/docs/third-party/claude-desktop/ssh-remote-sessions#inference-credentials-on-the-remote-host), where Claude Desktop passes one.

To find and add the jump hosts, open a terminal on a user's device:

1. Run `ssh -G` with a host that users connect to, for example `ssh -G build01`. Look for a `proxyjump` line, or a `proxycommand` line written as `ssh -W %h:%p <host>`.
2. Run `ssh -G` with each jump host on that line, without any `:port`, and note the `hostname` that it prints.
3. If the output for the first jump host has either kind of line, repeat step 2 for the new line. Ignore such lines for later jump hosts.
4. Add each hostname, or a wildcard that covers it, to the [`sshHostAllowlist` that applies on the device](#interaction-with-claude-code-managed-settings-on-the-device).
5. Have users quit and reopen Claude Desktop.
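
Steps 1 to 3 can be scripted. This minimal sketch runs `ssh -G` and prints the hostnames to add. It assumes that `ssh` is on the `PATH`, handles only the plain `ssh -W %h:%p <host>` form of `proxycommand`, and repeats step 2 for the first jump host's own jump line, as step 3 says. The function names are hypothetical.

```python
import subprocess
import sys


def run_ssh_g(host):
    """Return the text that `ssh -G <host>` prints on this device."""
    result = subprocess.run(
        ["ssh", "-G", host], capture_output=True, text=True, check=True
    )
    return result.stdout


def parse_config(text):
    """Map each keyword in `ssh -G` output to its first value."""
    config = {}
    for line in text.splitlines():
        key, _, value = line.partition(" ")
        config.setdefault(key.lower(), value.strip())
    return config


def strip_port(spec):
    """Remove :port (and IPv6 brackets) from [user@]host[:port]."""
    user, at, host = spec.rpartition("@")
    if host.startswith("["):
        host = host[1:host.index("]")]
    elif host.count(":") == 1:
        host = host.partition(":")[0]
    return user + at + host


def jump_specs(config):
    """Return the jump hosts on a proxyjump or proxycommand line."""
    if config.get("proxyjump", "none") != "none":
        return config["proxyjump"].split(",")
    # Only the plain form is handled, with no extra options.
    words = config.get("proxycommand", "").split()
    if len(words) == 4 and words[:3] == ["ssh", "-W", "%h:%p"]:
        return [words[3]]
    return []


def find_jump_hosts(host, ssh_g=run_ssh_g):
    """Return the resolved hostname of each jump host for `host`."""
    found = []
    config = parse_config(ssh_g(host))
    for _ in range(2):  # The host's line, then the first jump host's line.
        specs = jump_specs(config)
        if not specs:
            break
        configs = [parse_config(ssh_g(strip_port(spec))) for spec in specs]
        for jump in configs:
            if jump["hostname"] not in found:
                found.append(jump["hostname"])
        # Ignore such lines for later jump hosts.
        config = configs[0]
    return found


if __name__ == "__main__":
    for name in sys.argv[1:]:
        print("\n".join(find_jump_hosts(name)))
```

For example, save the script as `jump_hosts.py` (a hypothetical name) and run `python3 jump_hosts.py build01`.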

> [accordion] Other proxy commands and the built-in SSH client
>
> * **Extra options**: a `proxycommand` line still counts with any of `-l`, `-p`, `-J`, `-q`, `-v`, `-N`, `-T`, `-x`, or `-a`. The hosts after `-J` are jump hosts too.
> * **Other programs**: if a `proxycommand` line runs a program other than `ssh`, add nothing for it.
> * **The built-in client**: skip `proxyjump` lines only on devices where the built-in client makes every connection, for example with `sshTransport` set to `builtin`. That client [refuses every `ProxyJump`](/docs/third-party/claude-desktop/ssh-clients#ssh-configuration-on-the-device), even a listed one.
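
To pick the jump hosts out of a `proxycommand` line with extra options, you could use a sketch like this one. It handles only options that are written as separate words. It raises an error for any other form, including a full path to `ssh`, so that you can check the line by hand. The function is hypothetical and isn't Claude Desktop's parser.

```python
import shlex
from pathlib import PurePosixPath

WITH_VALUE = {"-l", "-p", "-J", "-W"}  # Options that take an argument.
FLAGS = {"-q", "-v", "-N", "-T", "-x", "-a"}  # Options that take none.


def proxycommand_jump_hosts(command):
    """Hypothetical helper: return the jump hosts in a proxycommand value."""
    words = shlex.split(command)
    if not words or PurePosixPath(words[0]).name != "ssh":
        return []  # Another program: add nothing for it.
    if words[0] != "ssh":
        raise ValueError(f"check by hand, unhandled form: {command}")
    via, destinations, forwards = [], [], False
    tokens = iter(words[1:])
    for word in tokens:
        if word in WITH_VALUE:
            value = next(tokens, "")
            if word == "-J":
                via.extend(value.split(","))
            elif word == "-W":
                forwards = value == "%h:%p"
        elif word in FLAGS:
            continue
        elif word.startswith("-"):
            raise ValueError(f"check by hand, unhandled option: {word}")
        else:
            destinations.append(word)
    if not forwards or len(destinations) != 1:
        raise ValueError(f"check by hand, unhandled form: {command}")
    return via + destinations


# Hypothetical host names.
print(proxycommand_jump_hosts("ssh -q -l ops -J edge -W %h:%p gw1"))  # ['edge', 'gw1']
print(proxycommand_jump_hosts("nc %h %p"))  # []
```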

### Interaction with Claude Code managed settings on the device

Claude Code has its own `sshHostAllowlist` setting. On devices where users applied the configuration locally, deploy the allowlist in a [Claude Code managed-settings file](https://code.claude.com/docs/en/settings#settings-files) or OS policy. To turn SSH off there, write an empty list, `[]`. Don't write a word in place of the list: in Claude Desktop 20.10192.0 or later, a word such as `"none"` counts as the name of a host.

Claude Desktop looks for `sshHostAllowlist` in this order, and SSH remote sessions are off if it finds none:

1. A Claude Desktop configuration that an administrator delivers through one of these:
   * Machine-scoped device management (`HKLM` policy on Windows, a configuration profile on macOS, `/etc/claude-desktop` on Linux)
   * The [Enterprise Admin Console](/docs/third-party/claude-desktop/admin-console)
   * A [bootstrap server that the app trusts](/docs/third-party/claude-desktop/bootstrap#keys-that-require-user-consent) (a `bootstrapUrl` set through device management or covered by `trustBootstrapDelivery`)
2. Claude Code's managed settings on the device.
3. A Claude Desktop configuration that the user applied locally in the [in-app configuration window](/docs/third-party/claude-desktop/in-app-configuration#apply-locally-or-export-for-a-fleet). User-scope registry policy (`HKCU`) counts as applied locally.
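
The lookup order can be sketched as follows, assuming that the first source that holds the key decides the list and that later sources aren't merged in. The functions and the sample configurations are hypothetical.

```python
KEY = "sshHostAllowlist"


def find_allowlist(admin_desktop, code_managed, local_desktop):
    """Hypothetical model: return the list that applies, or None."""
    # Assumption: the first source that holds the key wins outright.
    for source in (admin_desktop, code_managed, local_desktop):
        if KEY in source:
            return source[KEY]
    return None


def ssh_enabled(*sources):
    # SSH remote sessions are off with no list or with an empty list.
    return bool(find_allowlist(*sources))


local = {KEY: ["*.dev.example.com"]}
print(ssh_enabled({}, {}, local))         # True
print(ssh_enabled({}, {KEY: []}, local))  # False
print(ssh_enabled({}, {}, {}))            # False
```

In the second call, an empty list in Claude Code's managed settings takes priority over the list that the user applied locally.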

Until a Claude Desktop managed profile governs the device's configuration, the user chooses which configuration the app uses. A list from another organization's admin console, or from a bootstrap server that your organization doesn't run, can then take priority over the list in Claude Code's managed settings.

To control which configuration the app uses, first read [Keep a device on its managed profile](/docs/third-party/claude-desktop/admin-console-sign-in#keep-a-device-on-its-managed-profile). Then deploy a machine-scoped Claude Desktop profile:

1. In the profile, set [`forceLoginOrgUUID`](/docs/cowork/hipaa-setup#what-each-claude-desktop-key-does) to your Claude organization's ID, so that users can't move the device to another organization's admin console configuration by signing in.
2. Put your inference provider keys or bootstrap keys in the same profile, or configure your inference provider in the admin console.

With this profile, the app stops reading the configuration that users applied, including its inference provider and its other settings.
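
As a sketch, this prints the contents of such a profile in the Linux file's format for a device that uses a bootstrap server. The organization ID and URL are placeholders, and writing `forceLoginOrgUUID` as a single string is an assumption to check against the key's reference.

```python
import json

profile = {
    # Placeholder ID. Assumption: the key accepts a single string.
    "forceLoginOrgUUID": "00000000-0000-0000-0000-000000000000",
    # Placeholder URL. Your inference provider keys could go here instead.
    "bootstrapUrl": "https://bootstrap.example.com/config",
}

profile_text = json.dumps(profile, indent=2)
print(profile_text)
```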

### Devices that move to an admin console organization

A device with a managed profile or registry policy [moves to the Enterprise Admin Console's configuration](/docs/third-party/claude-desktop/admin-console-migration#devices-with-a-managed-profile) when its user signs in to an organization that uses the console and chooses that organization.

After the move, these keys from the profile or its bootstrap server don't apply, even where the console leaves them unset:

| Key | What applies after the move | What happens at each launch, until the app downloads the console's configuration |
| - | - | - |
| `sshHostAllowlist` | The console's list or, if that is unset (**Not set**), the list in Claude Code's managed settings on the device | The list in Claude Code's managed settings on the device applies |
| `sshConfigs` | The console's connections, together with those in Claude Code's managed settings on the device | The console's connections are missing |
| `disableDesktopLocalSessions` | The console's value, together with the value in Claude Code's managed settings on the device | Local Code sessions stay off if the last download turned them off |
| `sshTransport`, `sshClientPath` | The console's values, or the [default](/docs/third-party/claude-desktop/ssh-clients#choose-the-ssh-client) for a key that it leaves unset | No client is pinned. Windows devices use the built-in client, and macOS and Linux devices use their OpenSSH client, whatever the console sets |

`sshHostSandboxUnavailable` from the profile or its bootstrap server also stops applying, even where the console leaves it unset.

To prevent the move, or to allow it only to your organization, follow [Keep a device on its managed profile](/docs/third-party/claude-desktop/admin-console-sign-in#keep-a-device-on-its-managed-profile). If you allow the move, set the SSH settings that you rely on in the console too.
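
To see which SSH settings you still need to set in the console, you can compare the keys on both sides. This sketch assumes that you can represent the profile and the console's configuration as flat dictionaries. The function and the sample values are hypothetical.

```python
# Keys from the profile or its bootstrap server that stop applying.
DROPPED_KEYS = (
    "sshHostAllowlist",
    "sshConfigs",
    "disableDesktopLocalSessions",
    "sshTransport",
    "sshClientPath",
    "sshHostSandboxUnavailable",
)


def keys_to_set_in_console(profile, console):
    """Hypothetical helper: return keys whose profile value would be lost."""
    # Assumption: both configurations are flat dictionaries of keys.
    return [
        key for key in DROPPED_KEYS
        if key in profile and console.get(key) != profile[key]
    ]


profile = {
    "sshHostAllowlist": ["*.dev.example.com"],
    "disableDesktopLocalSessions": True,
    "sshTransport": "builtin",
}
console = {"sshHostAllowlist": ["*.dev.example.com"]}

print(keys_to_set_in_console(profile, console))
# ['disableDesktopLocalSessions', 'sshTransport']
```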

> [accordion] Devices that used the admin console before their profile arrived
>
> A device that used the admin console before its profile arrived moves back to the console at its first launch on Claude Desktop 2.37337.0 or later, unless its user has signed out of the app since then. It moves with no new sign-in and without asking the user, even if the stored sign-in has expired.
>
> To prevent that, add `disableDeploymentModeChooser` to the profile before devices update. `forceLoginOrgUUID` prevents the move only to organizations that the key leaves out.

> [accordion] Windows devices that get sshClientPath from the console
>
> On a Windows device, Claude Desktop connects with the client named in the console's `sshClientPath` only if that client is Microsoft's OpenSSH. With `sshTransport` set to `system-openssh`, SSH connections fail under any other client.

## File downloads from the remote host

Users can download files from a remote session's folders to their device. Set [`remoteFileDownloads`](/docs/third-party/claude-desktop/configuration#remotefiledownloads) to choose which files they can download from an SSH host and from a Code session in WSL. The key requires Claude Desktop 5.1231.0 or later. Earlier versions don't read the value and offer at most what `limited` allows.

| Value | Files that users can download |
| - | - |
| `limited` | `.pdf`, `.docx`, `.xlsx`, and `.pptx` files up to 25 MiB, images up to 10 MiB, and text files up to 1 MiB |
| `all` | Files of any size and of any type that Claude Desktop doesn't refuse |
| `none` | No files |
| Unset or empty | The same as `limited` or `all`, [depending on the device](#downloads-when-remotefiledownloads-is-unset) |

Under `limited` and `all`, Claude Desktop refuses a fixed list of file types that an operating system can run or act on when opened, such as `.exe` and `.jar`. Claude Desktop decides by the file's extension. Scripts such as `.py` and `.sh` aren't on the list. Users can download scripts such as `.js`, `.ps1`, and `.bat` only under `all`, and only in Claude Desktop 19.28495.1 or later.
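
The table and the extension rules can be sketched as one check, assuming Claude Desktop 19.28495.1 or later. The image and text extensions are assumptions, the refused list holds only the two examples named here, and each size limit is treated as inclusive. The function is hypothetical.

```python
from pathlib import PurePosixPath

MIB = 1024 * 1024
DOCUMENTS = {".pdf", ".docx", ".xlsx", ".pptx"}
IMAGES = {".png", ".jpg"}             # Assumption: sample image types.
TEXT = {".txt", ".md", ".py", ".sh"}  # Assumption: sample text types.
REFUSED = {".exe", ".jar"}            # Partial: the real list is longer.
LIMITS = ((DOCUMENTS, 25 * MIB), (IMAGES, 10 * MIB), (TEXT, 1 * MIB))


def can_download(mode, path, size_bytes):
    """Hypothetical model of the limited, all, and none values."""
    extension = PurePosixPath(path).suffix.lower()
    if mode == "none" or extension in REFUSED:
        return False
    if mode == "all":
        return True
    # limited: only the listed types, each up to its size limit.
    for extensions, limit in LIMITS:
        if extension in extensions:
            return size_bytes <= limit  # Assumption: the limit is inclusive.
    return False


print(can_download("limited", "report.pdf", 20 * MIB))  # True
print(can_download("limited", "notes.txt", 2 * MIB))    # False
print(can_download("limited", "setup.ps1", 1024))       # False
print(can_download("all", "setup.ps1", 1024))           # True
print(can_download("all", "tool.exe", 1024))            # False
```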

> [!WARNING]
>
> Where Claude Desktop is the only program on a device that can reach the host, `all` gives users a way to take files off the host in bulk. On such devices, set the key to `limited` [where users can't change it](#deploy-remotefiledownloads-through-device-management).
>
> Claude Desktop's logs and telemetry keep no list of the files that were downloaded. `ssh.log` in the device's [logs directory](/docs/third-party/claude-desktop/data-storage#where-data-lives) names the hosts that Claude Desktop connects to and, under `all`, records each copy's size and duration.

`none` isn't a security boundary. In Claude Desktop, users can still open the files that they can't download, and Claude can still read them. To limit which files a user can reach, review the [SSH user's rights on the host](/docs/third-party/claude-desktop/ssh-remote-sessions#account-that-a-remote-session-runs-under).

### Downloads when remoteFileDownloads is unset

With the key unset, Claude Desktop applies `limited` on a device where it finds one of these signs of an administrator, or can't check for them:

* A Claude Desktop profile or policy in a [managed location](/docs/third-party/claude-desktop/configuration-format#where-claude-desktop-reads-configuration-on-a-device), even a per-user one, whichever keys it holds.
* Configuration from a [bootstrap server](/docs/third-party/claude-desktop/bootstrap) or the [Enterprise Admin Console](/docs/third-party/claude-desktop/admin-console).
* A file, profile, or policy in one of [Claude Code's policy locations](https://code.claude.com/docs/en/managed-settings#where-each-mechanism-stores-the-policy) on the device. [Server-managed settings](https://code.claude.com/docs/en/server-managed-settings) don't count, and neither do managed settings on the SSH host or in the WSL distribution.
* A `SOFTWARE\Policies\Claude` or `SOFTWARE\Policies\ClaudeCode` registry key in `HKLM` or `HKCU`, or the directory for Claude Code's `managed-settings.json`, even if the key or directory is empty.

> [!WARNING]
>
> On a device with none of these signs, an unset key means `all` (`limited` before Claude Desktop 6.6395.0), even if your organization manages the device. Examples are a device where users applied the configuration locally, and one to which a script copied the local configuration file. Enrolling a device in MDM isn't a sign by itself.
>
> To limit downloads on such a device, [set the key](#set-remotefiledownloads) to `limited`.

With the key unset, an open app goes from `all` to `limited` at the next download after a profile, a policy, or Claude Code's managed settings appear on the device. After you remove every sign of an administrator from the device, the app keeps `limited` until its next launch.
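
The value that a freshly launched app applies with the key unset can be sketched like this. The function and its parameters are hypothetical, and detecting the signs on a real device is left out.

```python
def parse_version(text):
    """Turn '6.6395.0' into (6, 6395, 0) so versions compare numerically."""
    return tuple(int(part) for part in text.split("."))


def unset_download_mode(admin_sign_found, could_check, version):
    """Hypothetical model of the value when remoteFileDownloads is unset."""
    # A sign of an administrator, or a failed check, means limited.
    if admin_sign_found or not could_check:
        return "limited"
    # With no signs, the value depends on the Claude Desktop version.
    return "all" if parse_version(version) >= (6, 6395, 0) else "limited"


print(unset_download_mode(True, True, "19.28495.1"))   # limited
print(unset_download_mode(False, True, "19.28495.1"))  # all
print(unset_download_mode(False, True, "5.1231.0"))    # limited
```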

### Set remoteFileDownloads

You can set the key in these places:

* **Device management**: users can't edit a machine-scoped profile or policy. Read [Deploy remoteFileDownloads through device management](#deploy-remotefiledownloads-through-device-management) first.
* **Enterprise Admin Console**: the console's value applies unless the device has a profile or policy of only [app-behavior keys](/docs/third-party/claude-desktop/mdm#update-keys-and-managed-precedence) that holds this key. On a Windows device with no [machine policy](#deploy-remotefiledownloads-through-device-management) (`HKLM`), a per-user policy (`HKCU`) counts as such a policy. Whoever can write to `HKCU` can then set `all` over the console's `none`.
* **Bootstrap response**: put the key inside the `codeSurface` object.
* **[In-app configuration window](/docs/third-party/claude-desktop/in-app-configuration)**: in Claude Desktop 5.11492.0 or later, the key appears under **Code surface** while Code is enabled. The user can change the value there.

A new value from device management, the console, or a bootstrap server applies without a relaunch.

Claude Desktop ignores letter case and treats a mistyped value as `none`. On Windows, a mistyped value in a machine policy also makes Claude Desktop refuse WSL sessions, even where machine policy sets [`disableWslSessions`](/docs/third-party/claude-desktop/configuration#disablewslsessions) to `false`.
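
Because a typo blocks all downloads, it can help to check the value before you deploy it. This sketch models how a string value is read and flags mistyped ones. Both helpers are hypothetical.

```python
VALUES = {"limited", "all", "none"}


def read_value(raw):
    """Hypothetical model: return the value that applies, or None if unset."""
    if not raw:
        return None  # Unset or empty: the device decides.
    value = raw.lower()  # Letter case is ignored.
    return value if value in VALUES else "none"


def is_mistyped(raw):
    """Return True for a non-empty value that isn't recognized."""
    return bool(raw) and raw.lower() not in VALUES


print(read_value("Limited"), is_mistyped("Limited"))  # limited False
print(read_value("limted"), is_mistyped("limted"))    # none True
```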

### Deploy remoteFileDownloads through device management

A profile or policy, even one that holds only `remoteFileDownloads`, also [changes how WSL sessions and shell commands in Code sessions work](/docs/third-party/claude-desktop/mdm#what-a-profile-or-policy-changes-on-a-device) on the device.

1. Update all devices to Claude Desktop 5.1231.0 or later. On earlier versions for Windows and Linux, a profile or policy with this key [can turn off other settings](/docs/third-party/claude-desktop/mdm#keys-that-an-earlier-version-does-not-recognize), including your inference provider or bootstrap keys.
2. If you deploy the key as Windows machine policy (`HKLM`), move everything in the per-user policy (`HKCU`) into the machine policy. While machine policy holds this key, Claude Desktop applies nothing from a per-user policy.
3. Set the key. If a profile or policy holds your inference provider or bootstrap keys, set the key in that same profile or policy.

The profile's other keys decide which value applies:

* **Only [app-behavior keys](/docs/third-party/claude-desktop/mdm#update-keys-and-managed-precedence)**: the profile's value takes precedence over the value from the Enterprise Admin Console, a bootstrap server, or the in-app configuration window. The user's or the console's configuration stays in place.
* **Any other key, such as an inference provider or bootstrap key**: set the same value in the bootstrap response or the console too. A bootstrap server or console that leaves `remoteFileDownloads` out overrides the profile's value, and the key then counts as unset.
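
These two cases can be sketched for a profile that holds `remoteFileDownloads`. The set of app-behavior keys here holds only this key as an assumption, each configuration is a flat dictionary, and the function and URL are hypothetical.

```python
KEY = "remoteFileDownloads"
# Assumption: a partial set. The real list of app-behavior keys is longer.
APP_BEHAVIOR_KEYS = {KEY}


def effective_value(profile, remote_config):
    """Hypothetical model. remote_config is None when the device uses no
    bootstrap server and no console. None as a result means unset."""
    if set(profile) <= APP_BEHAVIOR_KEYS:
        return profile[KEY]  # The profile's value takes precedence.
    if remote_config is not None:
        return remote_config.get(KEY)  # Leaving the key out means unset.
    return profile[KEY]


only_key = {KEY: "limited"}
with_bootstrap = {KEY: "limited", "bootstrapUrl": "https://bootstrap.example.com"}

print(effective_value(only_key, {KEY: "all"}))            # limited
print(effective_value(with_bootstrap, {}))                # None
print(effective_value(with_bootstrap, {KEY: "limited"}))  # limited
```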