# SSH remote sessions on Amazon Bedrock
Source: https://claude.com/docs/third-party/claude-desktop/ssh-bedrock

Sign in to Amazon Bedrock with an AWS profile on the SSH host, and let users resume Claude Code sessions that are saved on the host.

On Amazon Bedrock, the [Claude Code engine](/docs/third-party/claude-desktop/ssh-remote-sessions#how-a-remote-session-works) in an [SSH remote session](/docs/third-party/claude-desktop/ssh-remote-sessions) can sign in with an AWS profile on the host. Users can also [resume a Claude Code session that is saved on the host](#resume-a-session-that-is-saved-on-the-host).

## Amazon Bedrock with a named profile

With a [named profile](/docs/third-party/claude-desktop/bedrock#named-profile), the device's AWS credentials stay on the device. Claude Desktop sends the host the profile's name and the folder that holds the AWS files, and nothing else from the profile. The engine signs in to AWS with the profile of that name on the host, in the AWS Region that your Claude Desktop configuration sets.

Your `inferenceCustomHeaders` and your telemetry collector's endpoint and headers still go to the host. Session titles, tasks, and the connection test still use the profile on the device.

> [!NOTE]
>
> Signing in with the host's profile requires Claude Desktop 7.37095.0 or later, and a Linux or macOS host.

In Claude Desktop 20.12914.0 or later, the steps below also apply to an AWS profile on [Claude Platform on AWS](/docs/third-party/claude-desktop/claude-platform-on-aws#use-an-aws-profile), with that provider's permissions in place of those for Amazon Bedrock. With in-app AWS sign-in (IAM Identity Center) on either provider, users [sign in on the host](/docs/third-party/claude-desktop/ssh-remote-sessions#sign-in-on-the-host-with-aws-or-google) instead.

### Set up the profile on each host

First set [`inferenceBedrockProfile`](/docs/third-party/claude-desktop/configuration#inferencebedrockprofile) to the profile's name. If no name is set and the folder is `~/.aws`, SSH sessions are refused unless a [launcher](#named-profiles-and-corporate-launchers) starts Claude Code. Then take these steps on each host, for each user who connects to it.

**1. Add the profile**

Create a profile with that name in a `config` file, a `credentials` file, or both, in `~/.aws` or [the folder that `inferenceBedrockAwsDir` names](#use-another-folder-for-the-aws-files). The engine signs in only through this profile, so the profile must name its own source of credentials. An instance role on the host isn't enough by itself.

Claude Code runs as the user and must be able to read the files. If security software keeps it out of `~/.aws`, agree on an exception or another folder with your security team.
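
To check a host, you can look for the profile in both files. The following is a minimal sketch, not Claude Desktop's own check. The function name and the profile name `corp-bedrock` are hypothetical, and the set of AWS keys that it treats as a source of credentials is an assumption.

```python
import configparser
from pathlib import Path

# Assumption: these standard AWS profile keys indicate a source of credentials.
SOURCE_KEYS = {
    "aws_access_key_id",
    "credential_process",
    "sso_session",
    "sso_start_url",
    "role_arn",
}


def profile_sources(aws_dir, profile):
    """Hypothetical helper: return the source keys that `profile` sets in aws_dir."""
    # `config` prefixes named profiles with "profile "; `credentials` doesn't.
    config_section = "default" if profile == "default" else f"profile {profile}"
    found = set()
    for filename, section in (("config", config_section), ("credentials", profile)):
        parser = configparser.ConfigParser(interpolation=None, strict=False)
        parser.read(Path(aws_dir) / filename)  # a missing file is skipped
        if parser.has_section(section):
            found |= SOURCE_KEYS & set(parser.options(section))
    return found
```

Run it as the user, for example `profile_sources(Path.home() / ".aws", "corp-bedrock")`. An empty result means that the profile is missing, unreadable, or names none of these keys. A result that isn't empty doesn't prove that sign-in works: `role_arn`, for example, still needs credentials to assume the role with.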

**2. Limit the profile's permissions**

Give the profile access to Amazon Bedrock only. The `aws` commands that Claude runs on the host use the same profile. Then [protect the AWS files](#protect-the-aws-files-on-the-host).
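
As a starting point, this sketch prints an IAM policy that allows only the Amazon Bedrock actions that the Claude Code IAM configuration lists.

```python
import json

# The Amazon Bedrock actions from the Claude Code IAM configuration.
BEDROCK_ONLY_POLICY = {
    "Version": "2012-10-17",
    "Statement": [
        {
            "Effect": "Allow",
            "Action": [
                "bedrock:InvokeModel",
                "bedrock:InvokeModelWithResponseStream",
                "bedrock:ListInferenceProfiles",
                "bedrock:GetInferenceProfile",
            ],
            # Placeholder: narrow this to the ARNs of the models you approve.
            "Resource": "*",
        }
    ],
}

print(json.dumps(BEDROCK_ONLY_POLICY, indent=2))
```

Because Claude's `aws` commands use the same profile, any other action that you add here is also available to those commands.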

**3. Check network access**

Make sure that the host can reach the [AWS hosts that the profile signs in through](/docs/third-party/claude-desktop/firewall#inference-provider). On a host that reaches AWS only through a proxy, a profile that assumes a role doesn't sign in, even if it works in a terminal on that host.
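
A direct TCP connection ignores proxy settings, so it can show whether the host reaches AWS without one. This is a rough sketch: the helper names are hypothetical, and the two host names are assumed examples, not the full list that your profile needs.

```python
import socket


def example_hosts(region):
    """Assumption: the Regional STS and Bedrock runtime endpoints, as examples only."""
    return [
        f"sts.{region}.amazonaws.com",
        f"bedrock-runtime.{region}.amazonaws.com",
    ]


def can_connect(host, port=443, timeout=5.0):
    """Return True if a direct TCP connection opens, with no proxy involved."""
    try:
        with socket.create_connection((host, port), timeout=timeout):
            return True
    except OSError:  # covers DNS failures, refusals, and timeouts
        return False
```

If `can_connect` returns `False` for a host while `aws` commands work in a terminal, the host likely reaches AWS only through a proxy.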

**4. Sign in, if the profile needs it**

Have the user sign in to AWS from a terminal on the host. Single sign-on needs version 2 of the AWS CLI on the host. Claude Desktop can't sign in on the host or renew that sign-in, so when it expires, turns fail until the user signs in there again.
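
For a single sign-on profile, a small script that the user runs on the host could test the sign-in and renew it only when needed. This sketch assumes that version 2 of the AWS CLI is on the `PATH` and that the profile is in `~/.aws`. The function name is hypothetical.

```python
import subprocess


def ensure_signed_in(profile, run=subprocess.run):
    """Hypothetical helper: return True once `profile` has working credentials."""
    check = ["aws", "sts", "get-caller-identity", "--profile", profile]
    if run(check, capture_output=True).returncode == 0:
        return True  # the current sign-in still works

    # Interactive step: output isn't captured, so the user sees the prompts.
    run(["aws", "sso", "login", "--profile", profile])
    return run(check, capture_output=True).returncode == 0
```

The `run` parameter exists only so that you can test the logic without calling AWS.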

### Protect the AWS files on the host

The files on the host decide which AWS account receives the engine's requests and which `credential_process` program runs, outside the sandbox.

* Use regular files, not links, in a folder of their own directly under the home directory, such as `~/.aws`. Keep project files out of that folder.
* Let only the user who signs in read or write the files and their folder.
* Keep sessions from starting in the home directory itself with [`allowedWorkspaceFolders`](/docs/third-party/claude-desktop/ssh-policy#managed-configuration-on-the-remote-host).
* Prefer credentials that expire.
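
The first two points can be checked with a short audit. This is a minimal sketch with a hypothetical function name. It assumes that it runs as the user who signs in, and it looks only at symbolic links, owners, and mode bits, not at hard links or access control lists.

```python
import os
import stat
from pathlib import Path


def audit_aws_dir(aws_dir, home):
    """Hypothetical helper: return a list of problems with the AWS files."""
    aws_dir = Path(aws_dir)
    problems = []
    if aws_dir.parent != Path(home):
        problems.append(f"{aws_dir} isn't directly under {home}")

    for path in (aws_dir, aws_dir / "config", aws_dir / "credentials"):
        try:
            info = path.lstat()  # lstat reports on a link itself, not its target
        except FileNotFoundError:
            continue  # the profile can be in either file
        if stat.S_ISLNK(info.st_mode):
            problems.append(f"{path} is a link")
            continue
        if path != aws_dir and not stat.S_ISREG(info.st_mode):
            problems.append(f"{path} isn't a regular file")
        if info.st_uid != os.getuid():
            problems.append(f"{path} belongs to another user")
        if info.st_mode & 0o077:  # any group or other permission bit
            problems.append(f"{path} is open to other users")
    return problems
```

For example, `audit_aws_dir(Path.home() / ".aws", Path.home())` returns an empty list when the user owns a folder with mode `700` and files with mode `600`.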

If the profile names a `credential_process` program, the safest place for the program is one that the user can't write to, because Claude Code runs the program outside the sandbox. At the least, keep the program where no other user can change it, and outside the folder the session was opened in, every folder in `allowedWorkspaceFolders`, and the [other places](https://code.claude.com/docs/en/sandbox-reference#filesystem-isolation) where the sandbox lets commands write.
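
The minimum placement rules can be sketched as follows, for Python 3.9 or later. The function name is hypothetical, and you supply the list of folders where commands can write. As a simplifying assumption, it checks owners and modes for the program and its immediate folder only.

```python
import os
import stat
from pathlib import Path


def placement_problems(program, writable_dirs):
    """Hypothetical helper: list reasons the program's location is unsafe."""
    program = Path(program)
    named = program.parent.resolve() / program.name  # the path as the profile names it
    real = named.resolve(strict=True)  # the file that a link would lead to
    problems = []

    # A link inside a writable folder could be repointed, so check both paths.
    for path in sorted({named, real}):
        for folder in writable_dirs:
            if path.is_relative_to(Path(folder).resolve()):
                problems.append(f"{path} is inside {folder}")

    # Assumption: only root and the current user are acceptable owners.
    for path in (real, real.parent):
        info = path.stat()
        if info.st_uid not in (0, os.getuid()):
            problems.append(f"another user owns {path}")
        if info.st_mode & (stat.S_IWGRP | stat.S_IWOTH):
            problems.append(f"other users can write to {path}")
    return problems
```

Pass the session's folder, every folder in `allowedWorkspaceFolders`, and the sandbox's other writable places as `writable_dirs`.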

Claude Code blocks some writes to the AWS files. The block is Claude Code's own check, not a file permission. Claude can read the files, and other programs that run as the user can change them.

* **File tools**: Claude's file-editing tools are blocked for everything under the folder that holds the AWS files, but not for the folders above it.
* **Shell commands**: where [Claude Code's sandbox](/docs/third-party/claude-desktop/ssh-policy#sandbox-status-on-the-remote-host) runs, it keeps sandboxed shell commands from writing to the `config` and `credentials` files. Don't rely on that in a session that can write to their folder, such as one opened in the home directory.

### Use another folder for the AWS files

Set [`inferenceBedrockAwsDir`](/docs/third-party/claude-desktop/configuration#inferencebedrockawsdir) to a folder under the user's home directory, such as `~/corp-aws`, and not to the home directory itself. The key applies to both the host and the device, so the device's files must be in that folder too. With another folder and no `inferenceBedrockProfile`, the engine uses the profile `default`.

Keep a single sign-on profile in `~/.aws`, on the host and on the device, because `aws sso login` saves its token in `~/.aws/sso/cache` no matter which folder holds the profile. If that profile is in another folder, the engine doesn't sign in on a host that reaches AWS only through a proxy.

Whichever folder you use, each folder name in its path on the host, including the home directory's, can hold only letters, digits, and `. _ @ + = : ~ -`. Otherwise, the session is refused with `Couldn't start Claude Code on <host>`.
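
To find names that break this rule before a user sees the error, you could test the folder's full path on the host. This sketch uses a hypothetical function name and example paths.

```python
import re
from pathlib import PurePosixPath

# Letters, digits, and . _ @ + = : ~ -
ALLOWED_NAME = re.compile(r"[A-Za-z0-9._@+=:~-]+")


def bad_folder_names(path):
    """Hypothetical helper: return the folder names with a disallowed character."""
    parts = PurePosixPath(path).parts
    return [p for p in parts if p != "/" and not ALLOWED_NAME.fullmatch(p)]


print(bad_folder_names("/home/alice/corp-aws"))        # []
print(bad_folder_names("/home/alice smith/corp-aws"))  # ['alice smith']
```

Pass the expanded path rather than `~/corp-aws`, so that the home directory's name is checked too.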

### Keep sessions from using the profile on a host

Check existing hosts before you update Claude Desktop: if a host already has a profile with the configured name, the engine uses that profile as it is. Signing in with the host's profile has no configuration key of its own, and applies to every Linux or macOS host that `sshHostAllowlist` allows.

To keep new sessions from using the host's profile, use one of these options:

* **On one host**: keep the host's name off [`sshHostAllowlist`](/docs/third-party/claude-desktop/ssh-remote-sessions#enable-ssh-remote-sessions) and outside its wildcards. New SSH sessions and connections under that name are then refused.
* **On a host that names a launcher**: turn on `claudeCodeProcessWrapperEnabled`, so that the launcher starts Claude Code.
* **For the whole deployment**: set `inferenceBedrockAwsDir` to a folder outside the user's home directory, and move the device's AWS files there. SSH sessions are then refused unless a launcher on the host starts Claude Code. This option doesn't suit a single sign-on profile, which must stay in `~/.aws`.

Deliver these keys where users can't change them. Don't count on these options to end an engine that is already running. Stop its processes on the host, and revoke its credentials in AWS.

### Named profiles and corporate launchers

With `claudeCodeProcessWrapperEnabled` on, a [launcher](/docs/third-party/claude-desktop/code-launcher) that the host names starts Claude Code. If the key is off or unset, or Claude Desktop finds no launcher on the host, a new session signs in with the host's profile. To keep sessions on a launcher:

1. Name the launcher on every host that `sshHostAllowlist` allows.
2. Turn on `claudeCodeProcessWrapperEnabled` in the device's [managed profile](/docs/third-party/claude-desktop/admin-console-migration#devices-with-a-managed-profile), so that users can't turn it off.
3. To refuse sessions where no launcher is found, also [set `inferenceBedrockAwsDir` to a folder outside the user's home directory](#keep-sessions-from-using-the-profile-on-a-host).

Use your own controls on the host to keep Claude Code from running without your launcher. Claude Desktop learns about the launcher from the host itself, as the account that signed in, so it can't make sure that a host that reports no launcher has none, or that the launcher is your organization's.
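
The rules on this page for a new session on a Linux or macOS host can be summarized as one decision. This is a sketch of the documented behavior, not Claude Desktop's code. The function, its parameters, and its return values are hypothetical.

```python
from pathlib import PurePosixPath


def new_session_outcome(host_allowed, wrapper_enabled, launcher_found,
                        home, aws_dir, profile):
    """Hypothetical model: how a new SSH session signs in, if it starts."""
    if not host_allowed:  # not on sshHostAllowlist
        return "refused"
    if wrapper_enabled and launcher_found:  # claudeCodeProcessWrapperEnabled
        return "launcher"

    home, aws_dir = PurePosixPath(home), PurePosixPath(aws_dir)
    if aws_dir == home:
        raise ValueError("don't set the folder to the home directory itself")
    # A folder outside the home directory is refused.
    if home not in aws_dir.parents:
        return "refused"
    if profile:  # inferenceBedrockProfile
        return f"profile:{profile}"
    # With no name, ~/.aws is refused, and another folder uses `default`.
    return "refused" if aws_dir == home / ".aws" else "profile:default"
```

In this model, turning on the key without naming a launcher on the host falls through to the host's profile, which is why a folder outside the home directory is needed to refuse those sessions.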

## Resume a session that is saved on the host

On Amazon Bedrock, users can pick up a Claude Code session that is saved on a Linux or macOS host and continue it in Claude Desktop. This requires Claude Desktop 6.28899.6 or later. Have the user take these steps:

1. In **Code**, start a new session on the SSH host, in the folder that the earlier session ran in.
2. Before sending anything, type `/resume` in the message box. Select **Trust workspace** if Claude Desktop asks.
3. Select a session and send a message.

The session resumes with the model and effort level that were selected when the user typed `/resume`. For errors, see [Resume is missing or fails on an SSH host](/docs/third-party/claude-desktop/ssh-troubleshooting#resume-is-missing-or-fails-on-an-ssh-host).

### Where resuming a saved session is available

The device, the host, and the saved session must all use Amazon Bedrock. Check these conditions:

* **The device sends requests straight to Amazon Bedrock.** [`inferenceProvider`](/docs/third-party/claude-desktop/configuration#inferenceprovider) is `bedrock` or `mantle`, and [`inferenceBedrockBaseUrl`](/docs/third-party/claude-desktop/configuration#inferencebedrockbaseurl) is unset or names Amazon's own Bedrock endpoint.
  * A VPC endpoint for `bedrock-runtime` counts. With Claude Desktop 7.37095.0 or later, so does one for `bedrock-runtime-fips` or `bedrock-mantle`.
  * A proxy or gateway address doesn't count, and hides `/resume`. Identity provider sign-in needs a proxy address, so it doesn't qualify.
* **The device doesn't use preinstalled programs.** [`sshHostProgramsPreinstalled`](/docs/third-party/claude-desktop/ssh-hosts#preinstall-the-remote-server-and-claude-code-on-ssh-hosts) is unset or `false`.
* **The engine has a credential on the host.** The credential kind [works on a remote host](/docs/third-party/claude-desktop/ssh-remote-sessions#inference-credentials-on-the-remote-host), or a [launcher that the host's managed settings name](#resume-through-a-corporate-launcher) starts Claude Code and supplies the credential.
* **The host's Claude Code managed settings, if it has any, hold the session to Amazon Bedrock.** They must contain an [`allowedProviders`](https://code.claude.com/docs/en/settings-reference#allowedproviders) list with only `bedrock` and `mantle`, or contain no such list and set `"parentSettingsBehavior": "merge"`.
* **The whole session ran on Amazon Bedrock.** Claude Desktop leaves out a session that holds a reply from another provider, or that was ever opened under a Claude sign-in.
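
The condition on the host's managed settings has three cases, which this sketch spells out. The function name is hypothetical.

```python
BEDROCK_PROVIDERS = {"bedrock", "mantle"}


def holds_to_bedrock(settings):
    """Hypothetical helper: `settings` is the parsed JSON, or None if the host has none."""
    if settings is None:
        return True  # the condition applies only to a host with managed settings
    if "allowedProviders" in settings:
        providers = set(settings["allowedProviders"])
        # A list that holds more than the two providers doesn't qualify.
        return providers <= BEDROCK_PROVIDERS
    return settings.get("parentSettingsBehavior") == "merge"


print(holds_to_bedrock({"allowedProviders": ["bedrock", "mantle"]}))  # True
print(holds_to_bedrock({"parentSettingsBehavior": "merge"}))          # True
print(holds_to_bedrock({}))                                           # False
```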

Users can't list or select sessions on a host that [`sshHostAllowlist`](/docs/third-party/claude-desktop/configuration#sshhostallowlist) doesn't allow. If you set [`allowedWorkspaceFolders`](/docs/third-party/claude-desktop/configuration#allowedworkspacefolders), they also can't list or select sessions in a folder whose real location on the host is outside that list, or in any folder if the list is empty.
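
"Real location" matters for symbolic links: a link inside an allowed folder that points outside it doesn't qualify. A minimal sketch for Python 3.9 or later, with a hypothetical function name, for entries whose paths contain no links. Subfolders of an entry count:

```python
from pathlib import Path


def folder_allowed(folder, allowed):
    """Hypothetical helper: `allowed` is the paths in allowedWorkspaceFolders, or None if unset."""
    if allowed is None:
        return True  # no list, so no folder limit
    real = Path(folder).resolve()  # follow links to the real location
    entries = [Path(entry).expanduser() for entry in allowed]  # ~ is the SSH user's home
    # Entries include their subfolders.
    # any() over an empty list is False, so an empty list allows nothing.
    return any(
        real.is_relative_to(entry)
        for entry in entries
    )
```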

### Resume through a corporate launcher

To use `/resume` with a [launcher](/docs/third-party/claude-desktop/code-launcher), name the launcher in the host's Claude Code managed settings, and set [`claudeCodeProcessWrapperEnabled`](/docs/third-party/claude-desktop/configuration#claudecodeprocesswrapperenabled) to `true` on the device. On Amazon Bedrock, `/resume` isn't available with a launcher that isn't named in those settings and locates Claude Code itself.

The launcher must do the following:

* **Answer `auth status --json` within 33 seconds** (15 seconds before Claude Desktop 7.37095.0), by passing those arguments on and printing no `{` or `}` of its own to standard output. Claude Desktop checks the provider this way before it lists sessions, when the user selects one, and at the first message.
* **Pass on every option and environment variable that it receives**, apart from the credential that it sets. Some of them hold the session to Amazon Bedrock, and keep the engine from using a system prompt or tool definitions that the session file records. Claude Desktop can't always tell if a launcher drops them.
* **Send requests straight to Amazon Bedrock.** A resumed session doesn't start if the launcher points them at a proxy or gateway, for example in `ANTHROPIC_BEDROCK_BASE_URL`.
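
A launcher that meets these requirements can be small. The launcher receives the full Claude Code command as its arguments, so in this sketch, which takes no arguments of its own, the first argument is the path to Claude Code. `fetch_credential` and the profile name `corp-bedrock` are hypothetical stand-ins for your own credential source.

```python
import os
import sys


def fetch_credential():
    """Hypothetical: replace with your source. It must be fast and print nothing to the terminal or stdout."""
    return {"AWS_PROFILE": "corp-bedrock"}


def build_exec(argv, environ, credential):
    """Return the program, argument list, and environment for os.execve."""
    # argv[1] is the path to Claude Code, and the rest are its options.
    claude, options = argv[1], argv[2:]
    env = dict(environ)     # pass on every variable that was received
    env.update(credential)  # change only the credential, and set no proxy address
    return claude, [claude, *options], env


if __name__ == "__main__" and len(sys.argv) > 1:
    # Replace this process, so standard output comes from Claude Code alone.
    os.execve(*build_exec(sys.argv, os.environ, fetch_credential()))
```

Because the launcher forwards its arguments without inspecting them, `auth status --json` needs no special case. Don't write to the terminal or standard output before Claude Code starts.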

### What Claude Desktop copies from the host

Resuming a session brings its conversation from the host to the user's device:

* **When the user lists sessions**: Claude Desktop fetches the first and the last 64 KiB of each session file that passes its Amazon Bedrock check. For the folder's other session files, only the name, the project folder's name, the size, and the time reach the device.
* **When the user selects a session**: before the user sends anything, Claude Desktop copies the whole conversation, with the conversation's subagent files and every `agent-*.jsonl` file in the same project folder, which it doesn't check. The copy goes to [Claude Code's store on the device](/docs/third-party/claude-desktop/data-storage#removing-data), as for every SSH session.
* **Afterward**: the copy follows the host's file. What someone later adds to that conversation in a terminal reaches the device too, unchecked.
* **From the first message**: the engine sends the earlier conversation to Amazon Bedrock, including tool results.
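
To see roughly what a listing exposes from one session file that passes the check, you can read the same two ranges yourself. This is an illustrative sketch with a hypothetical function name, not Claude Desktop's code. It assumes plain byte ranges and doesn't repeat bytes that fall in both.

```python
import os

CHUNK = 64 * 1024  # 64 KiB


def head_and_tail(path):
    """Hypothetical helper: return the first and last 64 KiB, without overlap."""
    with open(path, "rb") as f:
        head = f.read(CHUNK)
        size = f.seek(0, os.SEEK_END)  # seek returns the new position
        f.seek(max(len(head), size - CHUNK))  # never start before the head ends
        tail = f.read()
    return head, tail
```

The two ranges cover up to 128 KiB together, so a file of that size or smaller would reach the device whole at listing time.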

Other Claude Code sessions on the device, in Claude Desktop or in a terminal, can read the copy under whatever provider or sign-in they use. The conversation can leave Amazon Bedrock that way.

`allowedWorkspaceFolders` applies to the folder that the user picks. A terminal session isn't bound by that list, so file contents from elsewhere on the host can be in a conversation that reaches the device.

To stop the copying, have the user delete the session in Claude Desktop. That removes the copy from the device and leaves the host's file, with the turns that Claude Desktop added. [Automatic deletion](/docs/third-party/claude-desktop/data-storage#delete-idle-ssh-and-wsl-sessions) with `codeSessionRetentionDays` leaves the session and the copy in place, unless you also set `codeSessionRetentionIncludeSshAndWsl` to `true`.
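
The two retention keys work together roughly as in this sketch. The function and the 30-day value are hypothetical.

```python
def ssh_copy_deleted(settings, idle_days):
    """Hypothetical model: is an SSH session's copy deleted automatically?"""
    days = settings.get("codeSessionRetentionDays")
    # A session qualifies once it has been idle for the period plus 7 days.
    if days is None or idle_days < days + 7:
        return False
    return settings.get("codeSessionRetentionIncludeSshAndWsl") is True


print(ssh_copy_deleted({"codeSessionRetentionDays": 30}, 45))  # False
print(ssh_copy_deleted({"codeSessionRetentionDays": 30,
                        "codeSessionRetentionIncludeSshAndWsl": True}, 45))  # True
```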

> **How many session files Claude Desktop reads for a list**
>
> Claude Desktop first runs `claude auth status` on the host, which opens no session. Claude Desktop 7.37095.0 or later then skips the sessions that it already has for this host, and checks up to 60 of the folder's other session files, from the newest.
>
> Names, sizes, and times reach the device for up to the folder's 200 newest session files (more if the folder's path on the host is over 200 characters long), and up to 20 for each of the folder's worktrees.

### Security limits of a resumed session

`/resume` has no configuration key of its own. Users get it when Claude Desktop updates, [wherever its conditions hold](#where-resuming-a-saved-session-is-available). Review these limits:

* **The Amazon Bedrock check is only as trustworthy as the session file that it reads.** The check can't tell one AWS account or Region from another, so a session from an account with its own retention rules can continue in another account.
* **The engine treats a resumed conversation as its own earlier turns.** Like `claude --resume`, it also acts on what the file records without asking the user. For example, it sets up the session's scheduled prompts again, so they run when they are due.
* **Claude Desktop doesn't vouch for what a session file holds.** A user can select, by its title alone, a conversation that they have never seen.
* **The first message can run in Auto mode on a conversation that the user hasn't read**, and Auto mode is no guard against what the file holds. A resumed session starts in the mode that the new session would have started in, except that Bypass permissions becomes Accept edits. The user can change the mode afterward.

Take these precautions:

* **Give each person their own SSH user.** People who share one see each other's sessions. If a user selects a colleague's session, Claude Desktop copies it to that user's device and then writes to the colleague's file.

* **Keep `~/.claude` on the host writable by the SSH user alone.** Claude Desktop checks a session file's owner and mode, nothing finer, and only where the host can tell who owns a file. On such a host, it refuses a file that another user owns, or that the file's group or everyone can write. It checks when the user selects the session and again at the first message.

* **Have users end a session where it ran before they resume it**, with `/exit` in a terminal. The session continues in the same file, so messages can drop out of a conversation that is open in two places. Claude Desktop warns `This session may be open somewhere else` when it sees another process on the host, but it doesn't always see one.

* **Keep the host's conditions in place after a session is resumed.** Keep [what holds the session to Amazon Bedrock](#where-resuming-a-saved-session-is-available) in any managed settings that the host has or gets, and keep the launcher passing on every option and variable. Otherwise, a resumed conversation is no longer held to Amazon Bedrock, and no message says so.

  Claude Desktop checks which provider the host uses up to the first message, and again only if the host's address is edited.

* **Don't move a device back to an earlier release once its user has resumed a session this way.** An earlier release starts a resumed session without these checks.
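
To find session files that the owner and mode check would refuse, you could run a similar check on the host as the SSH user. This is a sketch, not Claude Desktop's code. The function names are hypothetical, and it assumes that session files are the `*.jsonl` files under `~/.claude`.

```python
import os
import stat
from pathlib import Path


def refusal_reason(path, uid):
    """Hypothetical helper: why the file would be refused, or None."""
    info = os.stat(path)
    if info.st_uid != uid:
        return "another user owns it"
    if info.st_mode & (stat.S_IWGRP | stat.S_IWOTH):
        return "its group or everyone can write it"
    return None


def refused_files(claude_dir):
    """Map each refused file under claude_dir to its reason."""
    # Assumption: session files end in .jsonl.
    reasons = {p: refusal_reason(p, os.getuid()) for p in Path(claude_dir).rglob("*.jsonl")}
    return {p: why for p, why in reasons.items() if why}
```

Call it as `refused_files(Path.home() / ".claude")`. Like the check that it mirrors, it doesn't look at access control lists or at who can write to the folders above a file.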