# Configure the SSH client on users' devices
Source: https://claude.com/docs/third-party/claude-desktop/ssh-clients

Choose or pin the SSH client that Claude Desktop uses for remote sessions, and see how it applies SSH configuration and host keys

Claude Desktop connects to the host of an [SSH remote session](/docs/third-party/claude-desktop/ssh-remote-sessions) through the device's OpenSSH client or the app's built-in SSH client.

> [!NOTE]
>
> For Windows devices, also see [Prepare Windows devices for SSH remote sessions](/docs/third-party/claude-desktop/ssh-windows).

## Device requirements

Each device needs the OpenSSH client (`ssh` and `ssh-keygen`). To make the connection, the client must be OpenSSH 7.6 or later, and Windows devices need [a newer version](/docs/third-party/claude-desktop/ssh-windows#check-the-client-version).

Unless you [pin an installation](#pin-an-openssh-installation), Claude Desktop runs the first `ssh` on the user's `PATH`. On macOS and Linux, [it can also run `/usr/bin/ssh`](#when-claude-desktop-runs-the-system-ssh).
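
To check these requirements on a macOS or Linux device, you can find the first `ssh` on the `PATH` and read its version. The following is a minimal sketch, assuming `ssh -V` prints a banner such as `OpenSSH_9.6p1`. The function names are hypothetical, and this is not how Claude Desktop itself checks the version.

```python
import re
import shutil
import subprocess
from typing import Optional, Tuple

MINIMUM_VERSION = (7, 6)  # macOS and Linux; Windows needs a newer version


def parse_openssh_version(banner: str) -> Optional[Tuple[int, int]]:
    """Hypothetical helper: return (major, minor) from an `ssh -V` banner."""
    # Assumption: the banner contains "OpenSSH_<major>.<minor>",
    # optionally with "for_Windows_" before the number.
    match = re.search(r"OpenSSH_(?:for_Windows_)?(\d+)\.(\d+)", banner)
    return (int(match.group(1)), int(match.group(2))) if match else None


def check_device() -> str:
    """Hypothetical helper: describe the first ssh on this user's PATH."""
    ssh = shutil.which("ssh")
    if ssh is None or shutil.which("ssh-keygen") is None:
        return "ssh or ssh-keygen is missing from PATH"
    # `ssh -V` writes its banner to standard error.
    result = subprocess.run([ssh, "-V"], capture_output=True, text=True)
    version = parse_openssh_version(result.stderr + result.stdout)
    if version is None:
        return f"{ssh}: not recognized as OpenSSH"
    status = "ok" if version >= MINIMUM_VERSION else "too old"
    return f"{ssh}: OpenSSH {version[0]}.{version[1]} ({status})"


if __name__ == "__main__":
    print(check_device())
```

Run it as the user, because the result depends on that user's `PATH`. Comparing integer tuples keeps version 10.0 ordered after 7.6, which a string comparison would get wrong.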

### Allow the sign-in helper

With Claude Desktop 4.16336.0 or later on macOS and Linux, `ssh` shows its prompts through a helper program in the app. If you use an application allowlist, let Claude Desktop and `ssh` start the helper:

* **macOS**: allow `Claude.app/Contents/Helpers/claude-ssh-askpass`.
* **Linux**: allow `claude-ssh-askpass` in the `resources` folder of the app's installation.

Without the helper, the app can't ask the user to trust a host key that isn't on record, and `ssh` refuses that host.
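
To get the full path for an allowlist rule, join the helper's location to the directory where you install the app. This is a sketch with hypothetical function names. On Linux, replace `/path/to/claude-install` with the app's installation folder.

```python
import os
import sys
from pathlib import Path


def helper_path(platform: str, install_dir: Path) -> Path:
    """Hypothetical helper: build the sign-in helper's path for a platform."""
    if platform == "darwin":
        # install_dir is the folder that contains Claude.app.
        return install_dir / "Claude.app/Contents/Helpers/claude-ssh-askpass"
    # On Linux, install_dir is the app's installation folder.
    return install_dir / "resources" / "claude-ssh-askpass"


def is_executable(path: Path) -> bool:
    """Check that the file exists and has execute permission for this user."""
    return path.is_file() and os.access(path, os.X_OK)


if __name__ == "__main__":
    # Replace the Linux placeholder with the app's installation folder.
    base = Path("/Applications" if sys.platform == "darwin" else "/path/to/claude-install")
    path = helper_path(sys.platform, base)
    print(path, "executable" if is_executable(path) else "not executable")
```

The check covers file permissions only. An allowlist can still block a file that passes it.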

### Wrapper scripts for ssh

If you put a wrapper script first on the `PATH` or name one in `sshClientPath`, check the rule for your platform:

* **macOS and Linux**: with Claude Desktop 4.16336.0 or later, the script must leave `ssh`'s standard error untouched, or [sign-ins that need a prompt fail](/docs/third-party/claude-desktop/ssh-troubleshooting#claude%E2%80%99s-ssh-sign-in-helper-isn%E2%80%99t-working-on-this-computer).
* **Windows**: the program must be an `.exe` file. Claude Desktop doesn't run a `.bat`, `.cmd`, or `.ps1` wrapper.
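
On macOS and Linux, one way to leave standard error untouched is to end the wrapper with `exec`, so the real `ssh` replaces the script and inherits its file descriptors. This sketch writes such a wrapper. The `install_wrapper` function is hypothetical, and `/usr/bin/ssh` as the real client is an assumption.

```python
import shlex
from pathlib import Path

WRAPPER_TEMPLATE = """#!/bin/sh
# Site-specific setup goes here. Don't redirect or pipe standard error.
exec {real_ssh} "$@"
"""


def install_wrapper(destination: Path, real_ssh: str = "/usr/bin/ssh") -> None:
    """Hypothetical helper: write an ssh wrapper that passes everything through."""
    # Assumption: real_ssh is an absolute path. A bare "ssh" could resolve
    # back to the wrapper itself when the wrapper is first on the PATH.
    script = WRAPPER_TEMPLATE.format(real_ssh=shlex.quote(real_ssh))
    destination.write_text(script)
    destination.chmod(0o755)  # owner can write; everyone can read and run
```

A line such as `ssh "$@" 2>&1` or `ssh "$@" 2>>ssh.log` redirects standard error and breaks the rule.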

## Choose the SSH client

On macOS and Linux, the device's OpenSSH client is the default, so authentication uses the Kerberos (GSSAPI), certificate, and `ssh_config` support of your own OpenSSH build. On Windows, [the default depends on the host](/docs/third-party/claude-desktop/ssh-windows#prepare-windows-devices-for-the-openssh-client).

To use one client for every host, set [`sshTransport`](/docs/third-party/claude-desktop/configuration#sshtransport) (Claude Desktop 1.52386.0 or later). A change applies only to new connections. Sessions that are already connected keep their client.

| Value | Client that makes the connection |
| - | - |
| Unset or `auto` | The platform's default |
| `system-openssh` | The device's OpenSSH client |
| `builtin` | The built-in client, which the app also calls the built-in library |
| Any other value, such as a misspelling | The built-in client |

With `builtin`, the app still runs the device's OpenSSH tools to evaluate the user's SSH configuration, look up host keys, and run the session's terminal.

The app also uses the built-in client in these cases, and in [further cases on Windows](/docs/third-party/claude-desktop/ssh-windows#when-windows-devices-use-the-built-in-client):

* **The device can't start the OpenSSH client**: if `sshTransport` is unset or `auto` and `sshClientPath` is unset, the built-in client makes every connection until Claude Desktop restarts.
* **Claude Desktop is installed from the Microsoft Store**: the built-in client connects unless `sshTransport` is `system-openssh`.

> [accordion] Use the OpenSSH client with the Microsoft Store app
>
> With `system-openssh`, the Microsoft Store app can't ask for a password, a one-time code, or a key passphrase. Use a sign-in method that needs no prompt, such as a key held by the SSH agent.
>
> The app also can't ask about a host key that isn't on record, so have users connect to each host once from a terminal before they add it in the app.
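
The rules in this section can be modeled as one decision function. This is a sketch for reasoning about a device, not Claude Desktop's code: the function, its parameters, and its return values are hypothetical, and it leaves out the further Windows cases.

```python
from typing import Optional


def choose_client(
    transport: Optional[str],
    platform: str,
    client_path_set: bool = False,
    openssh_starts: bool = True,
    microsoft_store: bool = False,
) -> str:
    """Hypothetical model of which client makes a new connection."""
    if transport == "system-openssh":
        return "openssh"
    if transport not in (None, "auto"):
        # `builtin`, and any other value such as a misspelling.
        return "builtin"
    # From here on, sshTransport is unset or `auto`.
    if microsoft_store:
        return "builtin"
    if not openssh_starts and not client_path_set:
        return "builtin"  # until Claude Desktop restarts
    if platform == "windows":
        return "depends on the host"  # assumption: Windows details omitted
    return "openssh"


print(choose_client("system_openssh", "linux"))  # prints "builtin"
```

The last line shows why the exact value matters: an underscore in place of the hyphen selects the built-in client.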

### Pin an OpenSSH installation

Set [`sshClientPath`](/docs/third-party/claude-desktop/configuration#sshclientpath) (Claude Desktop 1.46388.1 or later) to the absolute path of the `ssh` program. For Windows, first [check which clients you can name](/docs/third-party/claude-desktop/ssh-windows#check-the-client-version).

Set `sshClientPath` everywhere you manage settings. If a bootstrap server or the Enterprise Admin Console leaves it out, the value from device management is canceled. From a bootstrap server, return each platform's path only to devices of that platform.
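
A bootstrap server might pick the path per platform as in this sketch. The paths, the platform names, and the function are placeholders, so match them to your own server.

```python
# Hypothetical absolute paths to a pinned OpenSSH installation.
PINNED_SSH = {
    "macos": "/opt/example/openssh/bin/ssh",
    "linux": "/opt/example/openssh/bin/ssh",
    "windows": r"C:\Program Files\OpenSSH\ssh.exe",
}


def ssh_client_path(platform: str) -> str:
    """Hypothetical helper: return the sshClientPath value for one platform."""
    if platform not in PINNED_SSH:
        # Fail instead of omitting sshClientPath, because an omitted value
        # cancels the one from device management.
        raise ValueError(f"no pinned ssh for platform {platform!r}")
    return PINNED_SSH[platform]


print(ssh_client_path("windows"))
```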

* **A program that can't be used**: SSH connections fail if the pinned program is missing or, on macOS and Linux, can't be run. Claude Desktop never runs another `ssh` program in its place. On Windows, if the program exists but can't be started, the built-in client can still make the connection.
* **Other OpenSSH tools**: Claude Desktop takes `ssh-keygen` and `ssh-add` from the pinned program's directory when they exist there. Otherwise, it takes `ssh-keygen` from the user's `PATH`, and `ssh-add` from the operating system's own OpenSSH or else the `PATH`.
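
The lookup order for the other tools can be sketched as follows for macOS and Linux. The function is hypothetical, and `/usr/bin` as the location of the operating system's own OpenSSH is an assumption.

```python
import shutil
from pathlib import Path
from typing import Optional


def find_tool(
    name: str,
    pinned_ssh: Path,
    system_dir: Path = Path("/usr/bin"),  # assumption: system OpenSSH location
    search_path: Optional[str] = None,  # None means the user's PATH
) -> Optional[str]:
    """Hypothetical model of the lookup for ssh-keygen and ssh-add."""
    sibling = pinned_ssh.parent / name
    if sibling.is_file():
        return str(sibling)  # the pinned program's directory comes first
    if name == "ssh-add":
        system_tool = system_dir / name
        if system_tool.is_file():
            return str(system_tool)  # only ssh-add tries the system copy
    return shutil.which(name, path=search_path)
```

Installing `ssh-keygen` and `ssh-add` next to the pinned `ssh` keeps all three tools on the same OpenSSH build.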

> [accordion] When Claude Desktop runs the system ssh
>
> While `sshClientPath` is unset, Claude Desktop on macOS and Linux also runs `/usr/bin/ssh` in cases such as these:
>
> * **The first `ssh` on the `PATH` is a script**: the script makes the connection, and `/usr/bin/ssh` runs the commands, file transfers, and terminals on that connection.
> * **macOS denies the first `ssh` access to the local network**: this can happen to an `ssh` that isn't Apple's. Claude Desktop 2.9939.2 or later then connects with `/usr/bin/ssh`, and uses that program's authentication and `ssh_config` support. If the first `ssh` is a script, the script doesn't run for that connection.
> * **The device is a Mac**: `/usr/bin/ssh` reads the user's SSH configuration, without making a connection.
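
To find devices where the first `ssh` on the `PATH` is a script, you can look for a `#!` line at the start of the file. This sketch uses a hypothetical function, and treating `#!` as the sign of a script is an assumption, since Claude Desktop's own test isn't described here.

```python
import shutil


def looks_like_script(path: str) -> bool:
    """Hypothetical helper: report whether a file starts with a #! line."""
    # Assumption: a wrapper script begins with an interpreter line.
    with open(path, "rb") as program:
        return program.read(2) == b"#!"


if __name__ == "__main__":
    first_ssh = shutil.which("ssh")  # first match on this user's PATH
    if first_ssh is None:
        print("no ssh on PATH")
    else:
        kind = "script" if looks_like_script(first_ssh) else "binary"
        print(f"{first_ssh}: {kind}")
```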

## SSH configuration on the device

Claude Desktop applies the host's entry in the user's `~/.ssh/config`:

* **OpenSSH client**: `ssh` reads the entry itself, so settings such as `ProxyJump`, certificate host keys, and GSSAPI authentication apply. The app still connects only to the resolved hostname that passed `sshHostAllowlist`. If an identity file has a passphrase, the app asks for it once the host's key is verified.
* **Built-in client**: the hostname, port, user, identity file, SSH agent, and `ProxyCommand` apply. The app skips an identity file that has a passphrase, so load that key into the SSH agent or use an unencrypted key.

For hosts behind a bastion, configure a `ProxyJump` or `ProxyCommand`. `ProxyJump` [works only with the OpenSSH client](/docs/third-party/claude-desktop/ssh-troubleshooting#host-needs-the-openssh-client).
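
As a sketch, these `~/.ssh/config` entries reach the same host through a bastion in both ways. The host aliases, hostnames, user, and key file are hypothetical.

```ssh-config
# Hypothetical names: replace them with your own.

# OpenSSH client only
Host devbox
    HostName devbox.internal.example.com
    User alice
    IdentityFile ~/.ssh/id_ed25519
    ProxyJump bastion.example.com

# Either client: ssh -W forwards standard input and output to the target
Host devbox-proxy
    HostName devbox.internal.example.com
    User alice
    IdentityFile ~/.ssh/id_ed25519
    ProxyCommand ssh -W %h:%p bastion.example.com
```

Run `ssh -G devbox` to print the settings that OpenSSH resolves for the entry, including the hostname, without connecting.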

### Host key checks with the OpenSSH client

Distribute your host keys or a host certificate authority to devices, so that each host's key is on record before users connect. OpenSSH's own host key checking applies:

* **A key that isn't on record**: where the app can show a prompt, it shows the fingerprint and asks the user whether to trust the key. It doesn't ask if the user's own SSH configuration accepts new keys automatically, as `StrictHostKeyChecking accept-new` does. The app records a trusted key in the user's `known_hosts` file.
* **A key that differs from the one on record**: the key is refused, whatever the entry's `StrictHostKeyChecking` says. The exception is a host where another SSH setting turns that check off, such as `NoHostAuthenticationForLocalhost yes` for a host on a loopback address.
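
If users may see the trust prompt, you can publish each host's fingerprint for them to compare. This sketch computes OpenSSH's SHA-256 fingerprint from a public key line. The function is hypothetical.

```python
import base64
import hashlib


def sha256_fingerprint(public_key_line: str) -> str:
    """Hypothetical helper: fingerprint a "<type> <base64 key> [comment]" line."""
    key_blob = base64.b64decode(public_key_line.split()[1])
    digest = hashlib.sha256(key_blob).digest()
    # OpenSSH prints the digest as Base64 without "=" padding.
    return "SHA256:" + base64.b64encode(digest).decode("ascii").rstrip("=")
```

On the host, `ssh-keygen -lf` with the path of the public host key file prints the same fingerprint.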

### Refuse unknown host keys

With the OpenSSH client, you can stop the app from asking users to trust a key that isn't on record:

1. Distribute the host keys in the client's system-wide `known_hosts` file, such as `/etc/ssh/ssh_known_hosts`, or distribute a host certificate authority.
2. Set `StrictHostKeyChecking yes`, for example under `Host *`, in the client's system-wide configuration file, such as `/etc/ssh/ssh_config`. That file also governs other uses of the client, such as `git` over SSH.
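
The steps above might produce files like these. The hostnames are hypothetical, and the values in angle brackets are placeholders for your own public keys.

```text
# /etc/ssh/ssh_known_hosts (hypothetical hosts, placeholder keys)
devbox.internal.example.com ssh-ed25519 <base64-host-public-key>
@cert-authority *.internal.example.com ssh-ed25519 <base64-ca-public-key>
```

```ssh-config
# /etc/ssh/ssh_config
Host *
    StrictHostKeyChecking yes
```

A narrower pattern, such as `Host *.internal.example.com`, limits the effect on other uses of the client, but `Host` matches the name given to `ssh`, so it doesn't match a short alias.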

Where the setting applies, `ssh` refuses a host whose key it can't verify. The user sees a "Couldn't connect to" message, with [SSH host key verification failed](/docs/third-party/claude-desktop/ssh-troubleshooting#ssh-host-key-verification-failed) under **View details**.

A user can override the setting, because `ssh` reads `~/.ssh/config` before the system-wide file and uses the first value it finds. `ssh` also accepts a key that the user adds to their own `known_hosts` file.

### Host key checks with the built-in client

Have users connect once from a terminal before they add a host in the app. The built-in client needs the host's key in the device's `~/.ssh/known_hosts` as a plain entry. It doesn't prompt to accept a new key, and doesn't evaluate `@cert-authority` entries.

* **Unchecked hosts**: a host connects with its key unchecked when its entry sets `StrictHostKeyChecking no`, sets `UserKnownHostsFile` to `none` or `/dev/null`, and sets no `RevokedHostKeys`. The app shows no password or one-time code prompt for that host, so users need a key or the SSH agent to sign in.
* **Hosts reached through a `ProxyCommand`**: these hosts get the same check as a host reached directly. Before Claude Desktop 2.9939.0, the built-in client skipped host key verification for them.
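
To audit a device for unchecked hosts, you can test the three conditions against the output of `ssh -G <host>`. This is a sketch with hypothetical function names. It assumes `ssh -G` prints lowercase option names, may print `no` as `false`, and omits `revokedhostkeys` when the option is unset.

```python
from typing import Dict


def parse_ssh_g(output: str) -> Dict[str, str]:
    """Hypothetical helper: map each option in `ssh -G` output to its value."""
    options: Dict[str, str] = {}
    for line in output.splitlines():
        name, _, value = line.partition(" ")
        options.setdefault(name.lower(), value.strip())  # keep the first value
    return options


def is_unchecked(options: Dict[str, str]) -> bool:
    """Hypothetical check for a host whose key the built-in client skips."""
    # Assumption: "false" and "off" are other spellings of "no".
    strict_off = options.get("stricthostkeychecking") in ("no", "false", "off")
    no_known_hosts = options.get("userknownhostsfile") in ("none", "/dev/null")
    no_revoked_keys = "revokedhostkeys" not in options
    return strict_off and no_known_hosts and no_revoked_keys


sample = "stricthostkeychecking false\nuserknownhostsfile /dev/null\n"
print(is_unchecked(parse_ssh_g(sample)))  # prints True
```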

### Connection timeouts

A connection times out after 30 seconds by default. With the OpenSSH client, a route through a jump host or a `ProxyCommand` can get more time. If a route is always slow, or times out while the user types or approves a sign-in, set a longer `ConnectTimeout`, in seconds, in the host's entry.
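
For example, an entry for a host that needs a sign-in approval might look like this sketch. The names are hypothetical, and 120 seconds is an illustrative value, not a recommendation.

```ssh-config
# Hypothetical host; choose a value that fits your slowest sign-in.
Host devbox
    HostName devbox.internal.example.com
    ProxyJump bastion.example.com
    ConnectTimeout 120
```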

### SSH settings that stay off

With either client, the connection that carries the session leaves these settings off, whatever the host's entry in `~/.ssh/config` says:

* **Forwarding**: `ForwardAgent`, `ForwardX11`, `Tunnel`, `LocalForward`, `RemoteForward`, and `DynamicForward`.
* **Kerberos delegation**: `GSSAPIDelegateCredentials`. The host doesn't receive the user's Kerberos ticket over this connection, even where the entry says `GSSAPIDelegateCredentials yes`. A `ProxyJump` host is reached by a separate `ssh`, which applies the jump host's own entry.
* **Commands**: `RemoteCommand` and `LocalCommand`.

The session's terminal runs its own `ssh` when it can't use the connection that carries the session, and whenever the built-in client makes that connection. In Claude Desktop 4.16336.0 or later, the terminal's `ssh` leaves all of these settings off too. In earlier versions, it applies the entry's forwarding, Kerberos delegation, and `LocalCommand` settings, so `ForwardAgent yes` forwards the user's SSH agent to the host.
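
This sketch marks which lines take effect for a session that uses the OpenSSH client and a jump host. The host aliases, hostnames, and port are hypothetical.

```ssh-config
# Hypothetical names and port.
Host bastion
    HostName bastion.example.com
    GSSAPIAuthentication yes
    # Applies: a separate ssh reaches the jump host with this entry.
    GSSAPIDelegateCredentials yes

Host devbox
    HostName devbox.internal.example.com
    ProxyJump bastion
    # Applies: authentication with Kerberos is still available.
    GSSAPIAuthentication yes
    # Left off on the connection that carries the session.
    GSSAPIDelegateCredentials yes
    ForwardAgent yes
    LocalForward 8080 localhost:8080
```

With these entries, the jump host can receive the user's Kerberos ticket even though `devbox` doesn't, so review the jump host's entry separately.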