# Disconnects and time limits in SSH remote sessions
Source: https://claude.com/docs/third-party/claude-desktop/ssh-disconnects

See what keeps running on an SSH host when Claude Desktop disconnects, let long turns finish, alert users, and set a time limit

In an [SSH remote session](/docs/third-party/claude-desktop/ssh-remote-sessions), the [Claude Code engine](/docs/third-party/claude-desktop/ssh-remote-sessions#how-a-remote-session-works) runs on the host, so Claude can keep working while the device sleeps, the SSH link is down, or Claude Desktop is closed.

## What happens when Claude Desktop disconnects

The engine finishes the current turn (Claude's work until it finishes responding), or stops at a permission prompt, then idles. An idle engine can still start a turn by itself, for example when a `/loop` task comes due or a background command ends.

An engine that starts while [`scheduledTasksEnabled`](/docs/third-party/claude-desktop/configuration#scheduledtasksenabled) is `false` has none of Claude Code's scheduling tools, so `/loop` can't schedule work. An engine that is already running keeps those tools until Claude Desktop replaces it. Other events, such as the end of a background command, can still start a turn.

### Hosts that end a turn early

A running turn can be lost on these hosts:

* **Linux hosts with a [time limit](#limit-how-long-engines-run-with-no-connection)**: the engine ends at the limit.
* **Hosts that end a user's processes at logout**: the remote server and the engine end with the SSH connection that started them. Linux hosts do this when systemd-logind's `KillUserProcesses` is `yes` for the SSH user. To keep sessions running, ask the host's administrator to exempt the user, for example with `KillExcludeUsers`.
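
As a minimal sketch, an administrator could exempt users with a systemd-logind drop-in file. The function name `print_logind_dropin` and the user `alice` are hypothetical. The sketch also lists `root`, because logind exempts `root` by default only while `KillExcludeUsers` is unset.

```bash
# Hypothetical helper: prints a logind drop-in that exempts root
# and every user passed as an argument.
print_logind_dropin() {
  printf '[Login]\nKillExcludeUsers=root %s\n' "$*"
}

# "alice" stands in for the SSH user.
print_logind_dropin alice
```

The administrator could save the output as root to a file such as `/etc/systemd/logind.conf.d/ssh-sessions.conf` (the file name is an assumption). Check first whether the host already sets `KillExcludeUsers`. The change applies once logind rereads its configuration, for example after a reboot.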

### Tool calls that wait for Claude Desktop

Some tool calls need an answer from Claude Desktop. If a task depends on calls that wait or fail during a disconnect, have the user keep the device awake and connected.

| Tool call | While Claude Desktop is disconnected |
| - | - |
| A file read, search, or edit, if you set [`allowedWorkspaceFolders`](/docs/third-party/claude-desktop/configuration#allowedworkspacefolders) | The call waits up to 10 minutes and then fails, unless [the engine checks the path itself](#allowed-folders-during-a-disconnect) |
| A tool that [`builtinToolPolicy`](/docs/third-party/claude-desktop/configuration#builtintoolpolicy) sets to `ask` by its bare name, such as `Bash` | The call waits up to a week (10 minutes before Claude Desktop 6.6395.0) and then fails |
| A tool from an [MCP server that runs on the device](/docs/third-party/claude-desktop/ssh-plugins#where-mcp-servers-run-in-a-remote-session), including your managed MCP servers | The call fails after about 30 seconds |

For a tool set to `ask` on a Linux or macOS host, the user gets the approval prompt when Claude Desktop reconnects after device sleep or a dropped SSH link. If the user quits and reopens the app during the wait, the call is refused.

For other limits, see [Limits while Desktop is disconnected](https://code.claude.com/docs/en/desktop-ssh-troubleshooting#limits-while-desktop-is-disconnected).

### Allowed folders during a disconnect

If you set `allowedWorkspaceFolders`, Claude Desktop checks each file read, search, and edit before it happens. On a Linux or macOS host, an engine that gets no answer within about 10 seconds can check the path itself, against the list that was in force when the engine started. Requires an engine started by Claude Desktop 6.6395.0 or later.

A call inside your allowed folders then proceeds, subject to your [read-only entries](/docs/third-party/claude-desktop/ssh-policy#read-only-folders-on-the-remote-host) and the session's permission mode. A call outside them fails. In a session that runs in its own git worktree, an edit outside that worktree fails too.
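
These rules can be sketched as a path check. This isn't the engine's code: the function names and folders are hypothetical, the paths are assumed to be absolute and already resolved (no symlinks, `..`, or trailing slashes), and read-only entries and the permission mode are left out.

```bash
# Hypothetical helper: succeeds if path $1 is folder $2 or lies under it.
# Assumes both paths are absolute and already resolved.
is_under() {
  case "$1" in
    "$2" | "$2"/*) return 0 ;;
    *) return 1 ;;
  esac
}

# Hypothetical check.
# Usage: check_path ACTION PATH WORKTREE ALLOWED_FOLDER...
# Pass an empty WORKTREE for a session without its own worktree.
check_path() {
  action=$1 target=$2 worktree=$3
  shift 3
  # An edit outside the session's worktree fails, even in an allowed folder.
  if [ "$action" = edit ] && [ -n "$worktree" ] && ! is_under "$target" "$worktree"; then
    echo fail
    return
  fi
  # Otherwise the path must lie in one of the allowed folders.
  for folder in "$@"; do
    if is_under "$target" "$folder"; then
      echo proceed
      return
    fi
  done
  echo fail
}

check_path read /srv/repo/README.md /srv/repo/wt /srv/repo   # proceed
check_path edit /srv/repo/README.md /srv/repo/wt /srv/repo   # fail
```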

If you change the list or its read-only entries:

* **Running sessions keep the old list**, even while Claude Desktop is connected, until Claude Desktop starts a new engine for them. You can [end the old engine yourself](https://code.claude.com/docs/en/desktop-ssh-admin#files-and-processes-on-the-remote-machine).
* **Engines that Claude Desktop can reach** are told to stop checking paths themselves, once Claude Desktop has read the change.
* **Engines that haven't been told**, for example while Claude Desktop is disconnected, keep checking paths against the old list.

### Reconnect to a running session

While Claude Desktop is disconnected, the remote server keeps the most recent output of each running engine in a 16 MiB buffer. On a Linux or macOS host, if Claude Desktop stayed open, it rejoins the running engine when it reconnects. If it can't load the whole conversation, the session shows "Some output produced while you were disconnected may be missing here."

When the user reopens the session after a quit, Claude Desktop does one of the following, unless it refuses to start the session:

* **Rejoins the engine**: a running turn keeps going.
* **Replaces the engine**: if Claude Desktop can't rejoin, for example after some app updates or a change to your managed configuration, it ends the engine and starts a fresh one from the transcript on the host. A finished turn is shown in full, and a running turn is cut short.

### Work that can stop after a configuration change

When Claude Desktop launches and reaches the host, the app can end an engine that started before one of these changes to your managed configuration:

* You turn off telemetry, traces, or a category of content capture
* You change the inference provider, the provider's address, or `otlpEndpoint`
* You remove a host from `allowedEgressHosts`, or block more tools in `disabledBuiltinTools`

Ending the engine cuts short a running turn and its commands. To continue the work with the new settings, the user opens the session. To be sure that an engine has stopped, [end the engine yourself](https://code.claude.com/docs/en/desktop-ssh-admin#files-and-processes-on-the-remote-machine).

### Turns that Claude Desktop continues by itself

When an engine ends in the middle of a turn, Claude Desktop can start a fresh engine and tell Claude to continue, even if nobody is at the device.

> [!WARNING]
>
> A continued turn keeps the session's permission mode, as far as your managed configuration still allows it, so in auto mode or bypass permissions mode Claude can run commands and call tools without asking. The `disableBypassPermissionsMode` and `autoModeEnabled` keys limit what Claude can run without asking.
>
> A command that was cut off, such as a migration or a delete, may be half done, or may still run where Claude Desktop can't see it. Claude can start it again.

Claude Desktop can continue a turn in these cases:

* **The app stays open**, for example while the host restarts. Claude Desktop doesn't first check for commands that the old engine left running, and it stops continuing the turn after three continuations or 24 hours. Requires Claude Desktop 2.42304.0 or later.

  Claude Desktop 19.28495.1 or later can also start a fresh engine and tell Claude to continue when no turn was open but one of Claude's background agents was still running as the engine ended. The same limits apply, and Claude Desktop does this at most once between any two consecutive messages from the user.
* **Your managed configuration changes**: Claude Desktop can replace an engine that it can't rejoin, even in the middle of a turn. Claude Desktop 5.11492.0 or later can then continue the turn, even if the user quit the app earlier and doesn't reopen the session.
* **The app launches after anything but an ordinary quit by the user**, such as a crash or an update. On a Linux host, Claude Desktop 6.6395.0 or later can then continue the turn, even if nobody opens the session. These conditions, among others, must all hold:
  * Claude Desktop confirms that the old engine has ended, and finds nothing that the engine started still running on the host.
  * The host's [launcher](/docs/third-party/claude-desktop/code-launcher) didn't start the session.
  * The turn first stopped less than 24 hours ago, and Claude Desktop has continued it fewer than three times.
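
The listed conditions for the launch case can be sketched as one test. The function `may_continue` and its arguments are hypothetical, and because Claude Desktop checks other conditions too, passing this test wouldn't guarantee that the turn continues.

```bash
# Hypothetical test of the listed conditions only; other conditions also apply.
# Usage: may_continue ENGINE_ENDED LEFTOVERS LAUNCHER_STARTED SECONDS_STOPPED CONTINUES
may_continue() {
  [ "$1" = yes ] &&       # the old engine is confirmed to have ended
    [ "$2" -eq 0 ] &&     # nothing that it started is still running
    [ "$3" = no ] &&      # the host's launcher didn't start the session
    [ "$4" -lt 86400 ] && # the turn first stopped less than 24 hours ago
    [ "$5" -lt 3 ]        # it has been continued fewer than three times
}

# Stopped an hour ago and continued twice: the listed conditions hold.
if may_continue yes 0 no 3600 2; then echo "may continue"; else echo "waits"; fi
```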

### When an idle engine ends

An idle engine stays on the host, and keeps any credential that Claude Desktop passed, until one of these happens:

* The user archives or deletes the session, or [automatic deletion](/docs/third-party/claude-desktop/data-storage#delete-idle-ssh-and-wsl-sessions) that you turned on for SSH sessions deletes it. In each case, Claude Desktop must be connected to the host.
* Claude Desktop ends the engine to start a fresh one. The app can also end the engine [after some configuration changes](#work-that-can-stop-after-a-configuration-change).
* Claude Desktop replaces the host's remote server when it connects after an update that includes a new remote server. Claude Desktop 19.28495.1 or later defers the replacement for up to 30 days while a session on the host has a `/loop`, a background task, or a scheduled job, so a fix in the remote server reaches that host later.
* The host restarts.
* On a Linux or macOS host, 30 days pass without a connection from Claude Desktop to the remote server. Requires Claude Desktop 1.52386.0 or later. On a Linux host, you can [set a shorter time](#limit-how-long-engines-run-with-no-connection).
* Someone ends the engine's process on the host.

To list or end these processes yourself on a Linux or macOS host, see [Files and processes on the remote machine](https://code.claude.com/docs/en/desktop-ssh-admin#files-and-processes-on-the-remote-machine). That page calls the engine "Claude Code" and the remote server "the helper".

## Keep a long turn running while Claude Desktop is disconnected

During a disconnect, a turn keeps making model requests for as long as your provider or gateway accepts the credential that the engine already holds. Once the credential is refused, the turn fails with an authentication error.

For a turn that may outlast the credential, have the user keep the device awake and connected. Claude Desktop then renews an expired credential when the provider or gateway answers with HTTP 401 (on Amazon Bedrock, with its expired-token 403). Renewal has these requirements:

* **Credential helper**: the helper must issue a new token when it runs again, and [`inferenceCredentialHelperSilentRefreshEnabled`](/docs/third-party/claude-desktop/credential-helper#turn-off-mid-session-re-runs) must stay `true`.
* **Identity provider sign-in**: the identity provider must issue a refresh token.
* **LLM gateway**: the gateway must answer an expired token with HTTP 401 or 403. Renewal after a 403 requires Claude Desktop 5.11492.5 or later.
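
To check the gateway requirement, you could send a request with an expired token and look at the status code. In this sketch the function names are hypothetical, and a bearer `Authorization` header is an assumption about your gateway.

```bash
# Hypothetical probe: prints the HTTP status for URL $1 with token $2.
# Assumes the gateway reads a bearer token from the Authorization header.
expired_token_status() {
  curl -s -o /dev/null -w '%{http_code}' -H "Authorization: Bearer $2" "$1"
}

# Succeeds if the three-part version $1 is at least $2.
version_at_least() {
  [ "$(printf '%s\n%s\n' "$1" "$2" | sort -t. -k1,1n -k2,2n -k3,3n | head -n 1)" = "$2" ]
}

# Maps a status ($1) and a Claude Desktop version ($2) to the gateway rule.
gateway_renewal() {
  if [ "$1" = 401 ]; then
    echo "can renew"
  elif [ "$1" = 403 ] && version_at_least "$2" 5.11492.5; then
    echo "can renew"
  else
    echo "no renewal"
  fi
}

gateway_renewal 403 5.11492.0   # no renewal
```

For example, run `gateway_renewal "$(expired_token_status "$GATEWAY_URL" "$EXPIRED_TOKEN")" 6.6395.0` with your own values in those two placeholder variables. The result covers only the gateway requirement.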

If the host's [launcher](/docs/third-party/claude-desktop/code-launcher) starts Claude Code, or the engine uses [an AWS or Google sign-in on the host](/docs/third-party/claude-desktop/ssh-remote-sessions#sign-in-on-the-host-with-aws-or-google), Claude Desktop passes no inference credential, so it renews none.

### Use a credential that outlives the turn

To let a turn finish with the device asleep or Claude Desktop closed, give the engine a credential that outlives the turn. The [other effects of a disconnect](#what-happens-when-claude-desktop-disconnects), such as stopping at a permission prompt, still apply.

> [!WARNING]
>
> These options go against the [advice to prefer short-lived tokens](/docs/third-party/claude-desktop/ssh-remote-sessions#inference-credentials-on-the-remote-host). The engine keeps the credential on each host that your [`sshHostAllowlist`](/docs/third-party/claude-desktop/configuration#sshhostallowlist) admits and where a user has started a session. If someone copies the credential from the host, the copy keeps working after the engine ends, until the credential expires or you revoke it at your provider or gateway.

* **A longer-lived token from a credential helper**: prefer this option to a static key, because the token still expires. If your provider or gateway allows it, issue a token that lasts for your longest turn plus at least [`inferenceCredentialHelperTtlSec`](/docs/third-party/claude-desktop/configuration#inferencecredentialhelperttlsec). That key sets how long Claude Desktop caches the helper's output on the device, not how long the token stays valid.
* **A static API key or bearer token**, if [your provider supports one on a remote host](/docs/third-party/claude-desktop/ssh-remote-sessions#inference-credentials-on-the-remote-host): the key works until your provider or gateway stops accepting it. Everyone who receives the same configuration uses the same key, so revoking it cuts off model requests for all of them.
* **A longer token lifetime for single sign-on or another in-app sign-in**: only the identity provider or cloud provider that issues the token can lengthen its lifetime. For [Workforce Identity sign-in](/docs/third-party/claude-desktop/vertex#in-app-workforce-identity-sign-in), the token lasts for the workforce pool's session duration in Google Cloud (1 hour by default).

> **When a turn can still start on a nearly expired token**
>
> With an in-app sign-in, Claude Desktop gets a new token when the old one is about to expire or has been refused. A longer lifetime makes it less likely that a turn starts on a nearly expired token, but doesn't rule it out.
>
> With a credential helper, Claude Desktop [checks the token](/docs/third-party/claude-desktop/credential-helper#timeouts-and-caching) before each turn that the user starts. In cases such as these, the check doesn't apply, and the engine keeps its token until your provider or gateway refuses it:
>
> * **`inferenceCredentialHelperTtlSec` is 120 seconds or less**: keep the value above 120.
> * **Claude Desktop has restarted since the engine started**, after a quit or for an update: have the user start the long turn in a new session.
> * **Claude starts the turn by itself**: allow for the time from the user's last message to the end of the last such turn.
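
The sizing advice for a credential helper's token comes down to a sum. This is a rough sketch: the function name and the durations are hypothetical. If Claude starts turns by itself, pass the time from the user's last message to the end of the last such turn as the first argument.

```bash
# Hypothetical helper: minimum token lifetime in seconds.
# Usage: min_token_lifetime LONGEST_TURN_SECONDS TTL_SECONDS
min_token_lifetime() {
  if [ "$2" -le 120 ]; then
    # At 120 seconds or less, the check before each turn doesn't apply.
    echo "keep inferenceCredentialHelperTtlSec above 120" >&2
  fi
  echo $(( $1 + $2 ))
}

# Example values: an 8-hour turn and a 1-hour cache.
min_token_lifetime $(( 8 * 3600 )) 3600   # 32400 seconds, or 9 hours
```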

## Alert the user with hooks on the host

Use [hooks](https://code.claude.com/docs/en/hooks), commands that the engine runs on the host, to tell the user that a turn is waiting at a permission prompt, has finished, or has failed with an API error. The hooks also run while Claude Desktop is disconnected.

**1. Put your alert script on the host**

The engine runs your script as the SSH user and passes it the event as JSON on standard input, with fields such as `hook_event_name`, `session_id`, and `cwd`. The `Stop` event also carries Claude's last message, so forward only the fields that the alert needs.

Have the script print nothing and exit with code 0, because a `Stop` hook's output and exit code [can keep the turn going](https://code.claude.com/docs/en/hooks#stop-decision-control).
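
A minimal sketch of such a script follows, wrapped in a function that writes it to a path you choose. The names `write_alert_script`, `ALERT_LOG`, and `ALERT_URL` are hypothetical, and posting plain text to a webhook is an assumption about how you deliver alerts. The `grep` lookup handles only string values without escaped quotes, so use a JSON parser such as `jq` if the host has one.

```bash
# Hypothetical helper: writes the alert script to path $1.
write_alert_script() {
  cat > "$1" <<'EOF'
#!/bin/sh
# Read the whole event from standard input.
event=$(cat)

# Print the first string value for key $1 (no escaped quotes supported).
field() {
  printf '%s' "$event" | grep -o "\"$1\" *: *\"[^\"]*\"" |
    head -n 1 | sed 's/^[^:]*: *"//; s/"$//'
}

# Forward only three fields, never Claude's last message.
msg="Claude: $(field hook_event_name) in $(field cwd) (session $(field session_id))"

# ALERT_LOG and ALERT_URL are hypothetical; set them here for your setup.
{
  printf '%s\n' "$msg" >> "${ALERT_LOG:-$HOME/claude-alerts.log}"
  if [ -n "${ALERT_URL:-}" ]; then
    curl -fsS -m 10 --data-binary "$msg" "$ALERT_URL"
  fi
} >/dev/null 2>&1

# Print nothing and exit 0, even if delivery failed.
exit 0
EOF
  chmod 0755 "$1"
}
```

For example, `write_alert_script ~/alert-user.sh` creates the script in the SSH user's home folder.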

**2. Add the hooks**

Before the user starts the session, add this `hooks` key to the SSH user's `~/.claude/settings.json` on the host. Replace `/path/to/alert-user.sh` with your script's path.

```json ~/.claude/settings.json
{
  "hooks": {
    "Notification": [
      {
        "matcher": "permission_prompt",
        "hooks": [{ "type": "command", "command": "/path/to/alert-user.sh" }]
      }
    ],
    "Stop": [
      { "hooks": [{ "type": "command", "command": "/path/to/alert-user.sh" }] }
    ],
    "StopFailure": [
      { "hooks": [{ "type": "command", "command": "/path/to/alert-user.sh" }] }
    ]
  }
}
```

**3. Test the alert**

Have the user start a remote session on the host and send a message. The script runs when Claude finishes responding.
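
You can also try the script without a session by piping it a made-up event. In this sketch, `check_alert_script` is a hypothetical name, and the sample carries only three fields with placeholder values, so a real event has more.

```bash
# Hypothetical check: runs script $1 on a sample event and confirms
# that it prints nothing and exits with code 0.
check_alert_script() {
  sample='{"hook_event_name":"Stop","session_id":"test","cwd":"/tmp"}'
  code=0
  out=$(printf '%s' "$sample" | "$1" 2>&1) || code=$?
  if [ "$code" -eq 0 ] && [ -z "$out" ]; then
    echo "ok"
  else
    echo "exit code $code, output: $out"
  fi
}
```

Run `check_alert_script /path/to/alert-user.sh` as the SSH user, then confirm that the alert arrived.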

The `Notification` hook doesn't run for a [tool call that is waiting for Claude Desktop's own check](#tool-calls-that-wait-for-claude-desktop). Each such wait also delays the `Stop` hook, by up to a week for a tool set to `ask`.

### Alert every user of a host

To cover every user, put the alert hooks in the host's [Claude Code managed settings](https://code.claude.com/docs/en/settings#settings-files) (`/etc/claude-code/managed-settings.json` on Linux).

Follow [Add a key to Claude Code managed settings](/docs/third-party/claude-desktop/code-managed-settings) on the host.

> [!WARNING]
>
> By default, Claude Code managed settings on the host replace [the policy that Claude Desktop supplies](/docs/third-party/claude-desktop/ssh-policy#managed-configuration-on-the-remote-host), even if they hold only hooks. With `parentSettingsBehavior` set to `"merge"`, Claude Desktop's policy still applies, layered under the host's own policy.
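
As a sketch, the managed settings could hold the alert hooks together with `parentSettingsBehavior`. The function name and the script path are hypothetical, and placing `parentSettingsBehavior` at the top level of the file is an assumption to check against the linked pages. The function only prints the JSON, so it doesn't overwrite settings that the host already has.

```bash
# Hypothetical helper: prints managed settings that run script $1.
# Assumes the path needs no JSON escaping, and that
# parentSettingsBehavior is a top-level key.
print_managed_settings() {
  hook="{ \"type\": \"command\", \"command\": \"$1\" }"
  cat <<EOF
{
  "parentSettingsBehavior": "merge",
  "hooks": {
    "Notification": [{ "matcher": "permission_prompt", "hooks": [$hook] }],
    "Stop": [{ "hooks": [$hook] }],
    "StopFailure": [{ "hooks": [$hook] }]
  }
}
EOF
}

# Use a path that every SSH user can read and run.
print_managed_settings /usr/local/bin/alert-user.sh
```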

## Limit how long engines run with no connection

On a Linux or macOS host, a remote server and its engines stop after 30 days with no connection from Claude Desktop. On a Linux host, you can set a shorter limit that applies to every SSH user. The shorter limit requires Claude Desktop 6.6395.0 or later on each device that connects.

At the limit, the remote server stops and ends its engines and nearly all of what they started, such as a `tmux` server or a `nohup` job. The limit doesn't end Claude Desktop's terminal tabs or what the user started from a login outside Claude Desktop.

The limit isn't a security boundary, because a program that runs under the SSH user's account can outlast it. To bound how long the credential on the host is useful, choose [a credential that expires](/docs/third-party/claude-desktop/ssh-remote-sessions#inference-credentials-on-the-remote-host).

> **If the remote server is killed**
>
> A remote server that is killed outright, for example when the host runs out of memory, applies no limit from then on. An idle engine under it exits within seconds, and an engine in the middle of a turn runs until that turn ends.

### Set the time limit on the host

> [!WARNING]
>
> Tell your users first, and try the limit on a host where no one else has work running. When you set or lower the limit, each remote server that has already had no connection for longer than the new limit stops within two minutes and ends its engines. Their running turns are lost.

If another account owns `/etc/claude-desktop-ssh` or has been able to write to it, [replace the whole folder](/docs/third-party/claude-desktop/ssh-troubleshooting#claude-code-fails-to-start-because-of-the-settings-file-on-the-host) instead of running these commands.

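To set a limit of 60 minutes, run these commands as root in a terminal on the host. If you adapt them, keep the `rm -f` line and the `-T` option: `rm -f` removes any file or link already at the temporary path before root writes to it, and `-T` stops `mv` from treating the destination as a folder to move the file into.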

```bash
install -d -m 0755 -o root -g root /etc/claude-desktop-ssh &&
rm -f /etc/claude-desktop-ssh/settings.json.new &&
printf '%s\n' '{"unattendedLimitMinutes": 60}' > /etc/claude-desktop-ssh/settings.json.new &&
chown root:root /etc/claude-desktop-ssh/settings.json.new &&
chmod 0644 /etc/claude-desktop-ssh/settings.json.new &&
mv -fT /etc/claude-desktop-ssh/settings.json.new /etc/claude-desktop-ssh/settings.json
```

The file `/etc/claude-desktop-ssh/settings.json` must meet these conditions:

* **Value**: use a whole number of minutes, with no quotes. 1 to 14 count as 15, and more than 43200 (30 days) counts as 43200. `0`, a negative number, a fraction, and an empty file are errors.
* **Owner and mode**: root owns the file and every folder above it, and other accounts can read them but can't write to them, as with mode `0644` on the file and `0755` on the folders.
* **File system**: the file and the folders above it are on the machine's own disk or in the container's image, not on a network share.

If the file doesn't meet these conditions, remote servers on the host start no new engines until root [fixes the file](/docs/third-party/claude-desktop/ssh-troubleshooting#claude-code-fails-to-start-because-of-the-settings-file-on-the-host). Until then, each remote server keeps applying the limit that it already read, or only the 30-day limit if it read none.
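
The value rules can be sketched as a small function that you could run before writing the file. The name `effective_limit` is hypothetical, and the sketch restates the rules on this page rather than the remote server's own parser.

```bash
# Hypothetical helper: prints the limit in minutes that value $1 yields.
effective_limit() {
  case "$1" in
    # Empty, negative, fractional, and quoted values are errors.
    '' | *[!0-9]*) echo error; return 1 ;;
  esac
  if [ "$1" -eq 0 ]; then
    echo error
    return 1
  elif [ "$1" -lt 15 ]; then
    echo 15      # 1 to 14 count as 15
  elif [ "$1" -gt 43200 ]; then
    echo 43200   # capped at 30 days
  else
    echo "$1"
  fi
}

effective_limit 5    # 15
effective_limit 60   # 60
```

For the other two conditions, on hosts with util-linux, `namei -l /etc/claude-desktop-ssh/settings.json` lists the owner and mode of the file and each folder above it, and `findmnt -T /etc/claude-desktop-ssh/settings.json` shows the file system that holds it.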

If SSH logins start in a container, write the file in that container's own `/etc`.

To turn the limit off, run `rm -f /etc/claude-desktop-ssh/settings.json` as root on the host.

### Confirm the time limit

Connect once from Claude Desktop and wait a minute. Then run this command as the SSH user in a terminal on the host:

```bash theme={null}
for log in ~/.claude/remote/run/*/remote-server.log; do echo "$log"; grep '\[Server\].*claude-desktop-ssh/settings.json' "$log" | tail -n 1; done
```

For each device that has connected, the command prints the last line that the device's remote server logged about the file. Ignore a line from before you wrote the file.

* **`sets an unattended limit of 60 minutes`**: the limit is in force for that device.
* **`nobody has used this helper`**: the limit ended that remote server. After a reconnection, look for this line in `remote-server.log.old`.
* **`can't be used`**: [fix the settings file](/docs/third-party/claude-desktop/ssh-troubleshooting#claude-code-fails-to-start-because-of-the-settings-file-on-the-host).
* **`No unattended limit is set`**: check that the file exists and has an `unattendedLimitMinutes` key, spelled exactly.
* **No line**: that remote server comes from a Claude Desktop version earlier than 6.6395.0 and ignores the file. After the device updates, the old server keeps running until Claude Desktop replaces it at a later connection, or until you [end it](https://code.claude.com/docs/en/desktop-ssh-admin#files-and-processes-on-the-remote-machine).
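
To see where the limit has already ended a remote server, you could search the current and old logs together. This sketch assumes that `remote-server.log.old` sits in the same folder as `remote-server.log`, and the function name is hypothetical.

```bash
# Hypothetical helper: lists logs under folder $1 that record a stop at the limit.
# Assumes remote-server.log.old sits next to remote-server.log.
logs_ended_by_limit() {
  for log in "$1"/*/remote-server.log "$1"/*/remote-server.log.old; do
    [ -f "$log" ] || continue   # skip a pattern that matched nothing
    if grep -q 'nobody has used this helper' "$log"; then
      echo "$log"
    fi
  done
}

logs_ended_by_limit ~/.claude/remote/run
```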

### When the count toward the time limit starts

The count starts when the host notices that no Claude Desktop is connected to the remote server. After a closed lid or a lost network, that takes about 5 to 16 minutes with the SSH server's default settings.

The count doesn't run while Claude Desktop is connected, even with no one at the device. Each reconnection, such as when the device wakes, starts the count over. A turn that the engine starts by itself, such as a `/loop` task, doesn't pause or restart the count, and ends with the engine if it still runs at the limit.
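
To estimate when engines stop after a closed lid or a lost network, add that delay to the limit. This rough sketch assumes the SSH server's default settings, no reconnection, and a stop right at the limit. The function name is hypothetical.

```bash
# Hypothetical helper: approximate stop window for a limit of $1 minutes.
# Assumes the host takes 5 to 16 minutes to notice the disconnect.
stop_window() {
  echo "$(( $1 + 5 )) to $(( $1 + 16 )) minutes"
}

stop_window 60   # 65 to 76 minutes
```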

### What users see on a host with a time limit

A session starts with a line such as "This host stops Claude Code after 1 hour when no one is connected."

If the limit ends a running turn, the user sees `Claude Code on <host> stopped before finishing`. The turn is lost, with its shell commands and background tasks, and the conversation is kept. To continue, the user selects **Try again** or sends a message.

### Work that starts on the host with no one at the device

While Claude Desktop is connected, it can start new work on the host with no one at the device, for example:

* **Automatic messages**: a message that no person sent, such as one from another session, can start an engine again.
* **Waiting messages**: a message that was still waiting to be sent goes out at the next launch or reconnection.
* **Interrupted turns**: Claude Desktop can [continue a turn by itself](#turns-that-claude-desktop-continues-by-itself), in the session's permission mode. If Claude Desktop knows that the time limit ended the turn, it waits for the user instead.

The time limit ends this work too, once the host has again gone without a connection for the length of the limit.