# Prepare hosts for SSH remote sessions
Source: https://claude.com/docs/third-party/claude-desktop/ssh-hosts

Check that a host meets the requirements for SSH remote sessions, and preinstall the programs on hosts whose home directories can't run them.

For an [SSH remote session](/docs/third-party/claude-desktop/ssh-remote-sessions), Claude Desktop runs a remote server and the [Claude Code engine](/docs/third-party/claude-desktop/ssh-remote-sessions#how-a-remote-session-works) on the host. Check each host before users connect to it.

## Host requirements

Each host needs the following:

* **Operating system**: Linux or macOS on x86_64 or arm64, or Windows on x64 or arm64. Claude Code's [system requirements](https://code.claude.com/docs/en/setup#system-requirements) also apply.
* **C library on Linux**: glibc 2.17 or later, or [musl](https://code.claude.com/docs/en/setup#alpine-linux-and-musl-based-distributions). To check, run `ldd --version` on the host.
* **Shell**: a POSIX shell, or PowerShell on Windows.
* **Git**: `git` on the path, for git features.
* **Home directory**: about 1 GB of disk space that the SSH user can write to and run programs from. A `noexec` mount doesn't work unless you [preinstall the programs](#preinstall-the-remote-server-and-claude-code-on-ssh-hosts) on a Linux host.
* **Memory**: with Claude Desktop 18.57950.2 or later, a stack limit of at least 540 KB on Linux and macOS. For Linux, also see [Hosts with memory limits](#hosts-with-memory-limits).
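
On a Linux host, you can check most of these requirements in one pass. The following is a minimal sketch, not an official tool. The function names and the probe file name are hypothetical. It assumes that glibc's `ldd --version` ends its first line with the version number, and it treats "about 1 GB" as 1,048,576 KB.

```bash
# Hypothetical helper: succeeds when version $1 is at least $2 (major.minor only).
version_at_least() {
  awk -v have="$1" -v need="$2" 'BEGIN {
    split(have, h, "."); split(need, n, ".")
    ok = (h[1] + 0 > n[1] + 0) || (h[1] + 0 == n[1] + 0 && h[2] + 0 >= n[2] + 0)
    exit !ok
  }'
}

# Hypothetical helper: prints one line for each requirement that looks unmet.
check_host() {
  case $(uname -m) in
    x86_64|aarch64|arm64) ;;
    *) echo "unsupported architecture: $(uname -m)" ;;
  esac

  # Assumption: glibc puts its version last on the first line, and musl names itself.
  libc=$(ldd --version 2>&1 | head -n 1)
  case $libc in
    *musl*) ;;
    *) version_at_least "${libc##* }" 2.17 || echo "glibc older than 2.17: $libc" ;;
  esac

  command -v git >/dev/null 2>&1 || echo "git isn't on the path"

  # Assumption: "about 1 GB" means 1048576 KB of free space.
  free_kb=$(df -Pk "$HOME" | awk 'NR == 2 { print $4 }')
  [ "$free_kb" -ge 1048576 ] || echo "only $free_kb KB free in $HOME"

  stack=$(ulimit -s)
  [ "$stack" = unlimited ] || [ "$stack" -ge 540 ] || echo "stack limit is $stack KB"

  # Run a throwaway script from the home directory, which fails on a noexec mount.
  probe="$HOME/.exec-probe.$$"
  { printf '#!/bin/sh\n' > "$probe" && chmod +x "$probe" && "$probe"; } 2>/dev/null ||
    echo "can't write or run programs in $HOME"
  rm -f "$probe"
}

# Usage, signed in to the host as an SSH user: check_host
```

Run it as an SSH user rather than as root, because limits and mounts can differ between accounts.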

On a macOS host that users reach through Remote Login, keep projects out of Desktop, Documents, and Downloads. macOS closes those folders to SSH sessions unless the host's administrator [gives all remote users full disk access](https://support.apple.com/guide/mac-help/mchlp1066).

On a Linux host or in WSL, Claude Code can write to its own `/proc/self/mem` as it starts, to clear the inference credential from its environment. This applies with Claude Desktop 19.28495.1 or later and Claude Code 2.1.345 or later. Some endpoint security tools report that write. If a tool refuses the write, the session still starts.

### SSH server

Set up the host's SSH server as follows:

* **SFTP**: turn on the SFTP subsystem. If you can't on a Linux or macOS host, see [Hosts without SFTP](#hosts-without-sftp).
* **Sessions per connection**: if devices use the [built-in SSH client](/docs/third-party/claude-desktop/ssh-clients#choose-the-ssh-client), allow several sessions on one connection. If `sshd_config` sets `MaxSessions 1`, raise the limit, for example to OpenSSH's default of 10, or [use the OpenSSH client](#hosts-that-allow-one-session-per-connection).
* **Key exchange**: offer `ecdh-sha2-nistp521` on the host and on any jump host. To check, run `ssh -S none -o KexAlgorithms=ecdh-sha2-nistp521 <host>` in a terminal on a device, with the name of the host or the jump host, and with `-p <port>` if its port isn't 22. If you see `no matching key exchange method found`, add `ecdh-sha2-nistp521` to the server's `KexAlgorithms` setting and reload the SSH server. Claude Desktop refuses to connect to most servers that offer only `diffie-hellman-*` key exchanges.
* **Forwarding**: the server doesn't need to allow TCP, Unix socket, agent, or X11 forwarding. A `ProxyJump` host must allow TCP forwarding to the SSH port of the session's host.
* **Windows hosts**: use Microsoft's OpenSSH Server. With other SSH servers, the engine doesn't survive a dropped connection.
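
On a host that runs OpenSSH, you can also check the SFTP, session, and key exchange settings from the server side. This sketch reads the effective configuration that `sshd -T` prints, assuming one setting per line with the keyword first. The function name is hypothetical.

```bash
# Hypothetical helper: reads `sshd -T` output on stdin and prints each problem found.
check_sshd_settings() {
  awk '
    { key = tolower($1) }
    key == "subsystem" && $2 == "sftp" { sftp = 1 }
    key == "maxsessions" && $2 + 0 < 2 {
      print "MaxSessions is " $2 ": the built-in client needs several sessions"
    }
    # Wrap the list in commas so that only the exact algorithm name matches.
    key == "kexalgorithms" && ("," $2 ",") ~ /,ecdh-sha2-nistp521,/ { kex = 1 }
    END {
      if (!sftp) print "the SFTP subsystem is off"
      if (!kex) print "ecdh-sha2-nistp521 is not offered"
    }
  '
}

# Usage on the host: sudo sshd -T | check_sshd_settings
```

If `sshd_config` has `Match` blocks, add `-C` with a connection specification, such as a user name, so that `sshd -T` applies the blocks for that connection.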

### Sandbox packages

If your policy has a [sandbox](/docs/third-party/claude-desktop/ssh-policy#sandbox-status-on-the-remote-host), or the host's managed settings [turn one on](/docs/third-party/claude-desktop/ssh-policy#sandbox-from-the-host%E2%80%99s-managed-settings), [install `bubblewrap` and `socat`](https://code.claude.com/docs/en/sandbox-setup#set-up-linux-and-wsl2) on Linux hosts. If either is missing, Claude Code's sandbox can't start, and shell commands run outside it unless a setting [requires the sandbox](/docs/third-party/claude-desktop/ssh-troubleshooting#a-required-sandbox-isn%E2%80%99t-available).

[Check the host](/docs/third-party/claude-desktop/code-sandbox#user-namespaces) before you install them. If the host doesn't allow user namespaces, or maps your users' logins to a confined SELinux user, installing both can make every sandboxed shell command fail.
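
As a rough first look, the following sketch probes user namespaces and reports which packages are missing. It assumes that `unshare` from util-linux is installed and that the `bubblewrap` package provides the `bwrap` command. The function name is hypothetical, and the probe doesn't replace the linked check.

```bash
# Hypothetical helper: reports what could stop the sandbox on a Linux host.
check_sandbox_host() {
  # Assumption: creating a user namespace with unshare is a fair first probe.
  if unshare --user --map-root-user true 2>/dev/null; then
    echo "user namespaces: created"
  else
    echo "user namespaces: not created"
  fi

  # id -Z succeeds only on hosts with SELinux, and shows the user's context.
  if context=$(id -Z 2>/dev/null); then
    echo "SELinux context: $context"
  fi

  for cmd in bwrap socat; do
    command -v "$cmd" >/dev/null 2>&1 || echo "missing: $cmd"
  done
}

# Usage, signed in to the host as an SSH user: check_sandbox_host
```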

### Network access

The host must reach your inference endpoint and, if configured, your OTLP collector. Unless you disabled telemetry, the engine on the host also reports to the [same Anthropic hosts](/docs/third-party/claude-desktop/telemetry) as a local Code session. Blocking those Anthropic hosts doesn't affect the session.

Allow `downloads.claude.ai` according to the installer that your devices use:

* **Regular installer**: devices must reach the address. The host downloads the Claude Code engine from it when it can. Otherwise, the device downloads the engine and uploads it to the host.
* **[Offline installer](/docs/third-party/claude-desktop/offline-installation#ssh-remote-sessions-with-the-offline-installer)**: devices don't need the address for Linux x64 and arm64 hosts, but still need it for other hosts.
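
To test these addresses from a host or a device, you could use a short check like this sketch. It assumes that `curl` is installed. The function name and the `example.com` URLs are hypothetical stand-ins for your inference endpoint and OTLP collector.

```bash
# Hypothetical helper: prints whether each URL answers, and fails if any doesn't.
check_reachable() {
  rc=0
  for url in "$@"; do
    # Without -f, any HTTP response counts, including 401 or 404.
    if curl -sS -o /dev/null --max-time 10 "$url"; then
      echo "reachable: $url"
    else
      echo "unreachable: $url"
      rc=1
    fi
  done
  return "$rc"
}

# Usage, with hypothetical addresses:
# check_reachable https://inference.example.com https://otlp.example.com https://downloads.claude.ai
```

The check shows only that something answered. A proxy that returns its own block page can still look reachable.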

### Files on the host

Claude Desktop and the Claude Code engine write the following into the SSH user's home directory on the host.

| Path on the host | Contents |
| - | - |
| `~/.claude/remote/srv/<version>/` | The remote server |
| `~/.claude/remote/ccd-cli/` | The Claude Code engine |
| `~/.claude/remote/run/<id>/` | The server's socket, token, and log |
| `~/.claude/remote/plugins/<id>/` | Plugins synced from the device |
| `~/.claude/remote/session-folders/` | The remote server's record of the folders that sessions have worked in |
| `~/.claude/uploads/<session-id>/` | Files the user attached to a message. Not removed when the session ends |
| `~/.ccd/t/` | Claude Code's temporary files, such as pasted images and background task output, on a Linux or macOS host where Claude Code can't use its own folder in the host's temporary directory. A restart of the host doesn't clear this folder |
| `~/.cache/claude-cli-nodejs/` on a Linux host, `~/Library/Caches/claude-cli-nodejs/` on a macOS host, `%LOCALAPPDATA%\claude-cli-nodejs\Cache\` on a Windows host | Claude Code's MCP server logs |
| `~/.claude/` and `~/.claude.json` | Claude Code's own data, including session transcripts. See [Data storage](/docs/third-party/claude-desktop/data-storage) |

Claude Code and the programs that it starts, such as MCP servers, can write elsewhere in the home directory too.
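
To see how much space these folders take for one user on a Linux host, you could run something like this sketch. The paths come from the table, and the function name is hypothetical.

```bash
# Hypothetical helper: prints the size in KB of each folder that exists.
claude_disk_usage() {
  for dir in .claude/remote/srv .claude/remote/ccd-cli .claude/remote/plugins \
             .claude/uploads .ccd/t .cache/claude-cli-nodejs; do
    if [ -d "$HOME/$dir" ]; then
      du -sk "$HOME/$dir"
    fi
  done
}

# Usage, largest first: claude_disk_usage | sort -rn
```

Watch `~/.claude/uploads/` and `~/.ccd/t/` in particular, because ending a session doesn't clear the first and restarting the host doesn't clear the second.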

## Hosts with restrictions

If a host logs or restricts SFTP, or restricts SSH sessions or memory, check what changes for remote sessions on that host.

### Hosts without SFTP

A remote session can start on a Linux or macOS host where SFTP is turned off or doesn't work. The session needs at least the following, or [setup fails](/docs/third-party/claude-desktop/ssh-troubleshooting#setup-on-the-host-fails-after-ssh-connects):

* **On the device**: Claude Desktop 3.1623.0 or later, connecting with [the OpenSSH client](/docs/third-party/claude-desktop/ssh-clients#choose-the-ssh-client). The built-in client needs SFTP.
* **On the host**: a POSIX shell with `sh` and the standard Unix tools, a Base64 decoder (`base64` or `openssl`), and a SHA-256 tool (`sha256sum`, `shasum`, or `openssl`).
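
The host side of this list can be checked with a sketch like the following. It only looks for the named commands on the path, and the function names are hypothetical.

```bash
# Hypothetical helper: prints the first command that exists, or fails if none does.
first_available() {
  for tool in "$@"; do
    if command -v "$tool" >/dev/null 2>&1; then
      echo "$tool"
      return 0
    fi
  done
  return 1
}

# Hypothetical helper: one line for each kind of tool that the session needs.
check_tools_without_sftp() {
  echo "shell: $(first_available sh || echo missing)"
  echo "Base64 decoder: $(first_available base64 openssl || echo missing)"
  echo "SHA-256 tool: $(first_available sha256sum shasum openssl || echo missing)"
}

# Usage, signed in to the host as an SSH user: check_tools_without_sftp
```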

These features are off without SFTP:

* Image and document previews
* File attachments
* The Changes pane
* Plugins that Claude Desktop copies from the device
* [File downloads](/docs/third-party/claude-desktop/ssh-access#file-downloads-from-the-remote-host), except text files up to 1 MiB. For other files, the download option is missing or fails with `Couldn't download <name>`.

With Claude Desktop 4.23118.0 or later, some connections from Windows devices don't use the host's SFTP service for these features. On those connections, the features can keep working for up to seven days after SFTP is turned off or stops working, or longer on a connection that stays open.

> #### Restore the features that need SFTP
>
> The user sees a notice such as "Image and document previews, file attachments, the Changes pane, and your computer's plugins are off." Match the notice's second sentence:
>
> * **"turn on SFTP"**: enable `Subsystem sftp` in the server's `sshd_config`, and reload the SSH server.
> * **"see why SFTP doesn't start"**: in a terminal on the device, run `sftp` with the same host to see what stops it, then fix that on the host.
> * **"let SFTP reach your home folder"**: set up the SSH server so that SFTP sees the home directory at the same path as the login shell does.
> * **"refused the second sign-in"**: the host refused the sign-in for file transfer, for example because the user entered the same one-time code twice. If this happens each time, use a sign-in method that needs no prompt, such as a key held by the SSH agent.
>
> Then have the user quit and reopen Claude Desktop and start a new session.
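
To test from a macOS or Linux device whether SFTP starts and can reach the home directory, you could use this sketch. It assumes OpenSSH's `ssh` and `sftp` and a sign-in that needs no prompt, because `sftp -b` is meant for non-interactive authentication. The function name and `devbox` are hypothetical.

```bash
# Hypothetical helper: checks SFTP on the host named in $1.
check_sftp_home() {
  # Ask the login shell where the home directory is.
  home_dir=$(ssh -n "$1" 'echo "$HOME"') || return 1

  # With -b -, sftp reads commands from stdin and stops at the first failure.
  if ! echo pwd | sftp -b - "$1" >/dev/null; then
    echo "SFTP doesn't start"
    return 1
  fi

  if printf 'cd "%s"\n' "$home_dir" | sftp -b - "$1" >/dev/null; then
    echo "SFTP reaches $home_dir"
  else
    echo "SFTP can't reach $home_dir"
    return 1
  fi
}

# Usage, with a hypothetical host name: check_sftp_home devbox
```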

### Hosts that log or limit SFTP

To record which files a remote session reads or writes, audit file access on the host itself, for example with `auditd` on Linux. The host's SFTP log doesn't show every file, and options on the `Subsystem sftp` line in the host's `sshd_config`, such as `-R` for read-only access, don't limit all of a session's file access:

* **Claude Code**: Claude Code reads and edits files on the host directly.
* **Claude Desktop**: the app can list and read files on the host without the host's SFTP service.
* **Claude Desktop 4.23118.0 or later on Windows devices**: if the device connects with its OpenSSH client and the login asks for a one-time code or a PIN, the app can also transfer files, such as attachments, without the host's SFTP service.

If a Windows device connects with the app's [built-in SSH client](/docs/third-party/claude-desktop/ssh-windows#prepare-windows-devices-for-the-openssh-client) instead, those transfers go through the SFTP service. The built-in client supports [less of the user's SSH configuration](/docs/third-party/claude-desktop/ssh-clients#ssh-configuration-on-the-device).
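
As an illustration of auditing on the host, this sketch builds an `auditd` rule that watches one project folder, however the files are opened. It assumes a 64-bit Linux host that loads rules from `/etc/audit/rules.d/`. The function name, the folder, the rule file, and the key are hypothetical.

```bash
# Hypothetical helper: prints an audit rule for folder $1, tagged with key $2.
audit_rule() {
  case $1 in
    /*) ;;
    *) echo "the folder must be an absolute path" >&2; return 1 ;;
  esac
  # perm=rwa covers read, write, and attribute changes under the folder.
  printf '%s\n' "-a always,exit -F arch=b64 -F dir=$1 -F perm=rwa -k $2"
}

# Usage as root, with hypothetical names:
# audit_rule /home/alice/project remote-files > /etc/audit/rules.d/remote-files.rules
# augenrules --load
# ausearch -k remote-files -i
```

Watching reads can produce many events, so scope the rule to the folders that you need to audit.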

### Hosts that allow one session per connection

If a host's `sshd_config` sets `MaxSessions 1`, devices can connect only with their OpenSSH client. macOS and Linux devices use that client by default, and need Claude Desktop 3.1623.0 or later. On Windows devices, [use the OpenSSH client for every host](/docs/third-party/claude-desktop/ssh-windows#prepare-windows-devices-for-the-openssh-client).

* **More sign-ins**: a device signs in at least twice each time it connects or reconnects. Expect at least one more sign-in for each terminal tab, and for each session in which the user runs commands that start with `!`.
* **One-time codes**: if the host asks for a one-time code, users get a prompt at each sign-in for a connection or a terminal tab. Commands that start with `!` fail on that host, so have users run commands in a terminal tab.
* **`no more sessions` in the SSH server's log**: this line appears when a macOS or Linux device detects the limit, and can recur. You don't need to act on it.

### Hosts with memory limits

With Claude Desktop 18.57950.2 or later, Claude Code may fail to start on a Linux host where `vm.overcommit_memory` is `2`, or where `ulimit -d` is set to certain values under 7 GB.

Where `vm.overcommit_memory` is `2`, Claude Desktop sets `BUN_JSC_structureHeapSizeInKB=524288` so that Claude Code reserves less memory. A [launcher](/docs/third-party/claude-desktop/code-launcher) on that host must pass the variable on. If the launcher runs its own copy of Claude Code or locates Claude Code itself, set the variable in the launcher before you update that copy.
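
If your launcher is a shell script, it could set the variable as in this minimal sketch. The function name and the path to the launcher's copy of Claude Code are hypothetical, and the sketch keeps any value that Claude Desktop already passed in.

```bash
# Hypothetical helper: exports the variable only when vm.overcommit_memory is 2.
# $1 overrides the file to read, which is useful for testing.
set_structure_heap_size() {
  mode=$(cat "${1:-/proc/sys/vm/overcommit_memory}")
  if [ "$mode" = 2 ]; then
    # Keep an existing value, or fall back to the one that Claude Desktop sets.
    export BUN_JSC_structureHeapSizeInKB="${BUN_JSC_structureHeapSizeInKB:-524288}"
  fi
}

# In the launcher, with a hypothetical path to its own copy of Claude Code:
# set_structure_heap_size
# exec /opt/example/claude "$@"
```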

## Preinstall the remote server and Claude Code on SSH hosts

By default, Claude Desktop runs the [remote server](/docs/third-party/claude-desktop/ssh-remote-sessions#how-a-remote-session-works) and Claude Code from each SSH user's home directory. Preinstall them if your hosts don't run programs from there, for example under a `noexec` mount or an application allowlist, or if your policy requires that root install programs.

With `sshHostProgramsPreinstalled` set to `true`, Claude Desktop uploads neither program and runs both from `/usr/libexec/claude-desktop-ssh`, a folder on the host that root owns. The key requires Claude Desktop 6.6395.0 or later (6.6395.1 or later on a Mac).

Plan for these effects before you turn the key on:

* **Refused hosts**: Claude Desktop refuses hosts that aren't Linux, and Linux hosts that have no version that it accepts. A remote server that already runs on a refused host keeps running, with the work under it, and a device with the key on can't connect to it.
* **Versions**: Claude Desktop 19.39161.1 or later also [accepts older copies](#install-new-versions-before-devices-update). Earlier releases accept only one specific version of each program. Claude Desktop starts Claude Code with its background updates turned off.
* **Home directories**: the home directory must still be writable. It holds the remote server's [socket, token, and log](#files-on-the-host), uploaded files, and synced plugins with their programs. A `noexec` mount or an allowlist can stop the plugins' programs from running.
* **Saved sessions on Amazon Bedrock**: users can't [resume a session that is saved on the host](/docs/third-party/claude-desktop/ssh-bedrock#resume-a-session-that-is-saved-on-the-host) with `/resume`.
* **Other code on the host**: the key doesn't restrict other code that runs under the SSH user's account, so it isn't a security boundary against that account.

### Install the remote server and Claude Code on a host

Download the programs on a Linux machine that has `curl`, `gpg`, `zstd`, and `jq` and can reach `downloads.claude.ai`. The hosts don't need to reach that address.

**1. Find the two versions**

In the [Claude Desktop release notes](/docs/cowork/changelog), find the release that your devices will run. Note its `Bundled Claude Code version` and its `SSH helper version`, which is the remote server's version.

**2. Download both programs**

To choose the builds, run `uname -m` and `ldd --version` on a host. Then fill in the two versions, and run these commands in a terminal on the Linux machine, in an empty folder:

```bash
HELPER="<SSH helper version>"
HELPER_BUILD=linux-amd64   # linux-arm64 where uname -m prints aarch64; glibc and musl hosts take the same build
CODE="<Claude Code version>"
CODE_BUILD=linux-x64       # linux-arm64 on aarch64; linux-x64-musl or linux-arm64-musl where ldd --version names musl

# The remote server: download its manifest and archive, then decompress the archive to "server"
curl -fsSL -o helper-manifest.json "https://downloads.claude.ai/claude-ssh-releases/$HELPER/manifest.json"
curl -fsSL -o claude-ssh.zst "https://downloads.claude.ai/claude-ssh-releases/$HELPER/$HELPER_BUILD/claude-ssh.zst"
zstd -d claude-ssh.zst -o server

# Claude Code: download its manifest, the manifest's signature, and the program
curl -fsSLO "https://downloads.claude.ai/claude-code-releases/$CODE/manifest.json"
curl -fsSLO "https://downloads.claude.ai/claude-code-releases/$CODE/manifest.json.sig"
curl -fsSL -o claude "https://downloads.claude.ai/claude-code-releases/$CODE/$CODE_BUILD/claude"
```
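
If you prepare several kinds of host, you could derive the two build names from the output of `uname -m` and `ldd --version`. This sketch encodes the same mapping as the comments in the download commands. The function name is hypothetical.

```bash
# Hypothetical helper: $1 is the output of `uname -m`, $2 the output of `ldd --version`.
choose_builds() {
  case $1 in
    x86_64)  helper=linux-amd64; code=linux-x64 ;;
    aarch64) helper=linux-arm64; code=linux-arm64 ;;
    *) echo "no build for $1" >&2; return 1 ;;
  esac
  # Only Claude Code has a separate musl build.
  case $2 in
    *musl*) code="$code-musl" ;;
  esac
  printf 'HELPER_BUILD=%s\nCODE_BUILD=%s\n' "$helper" "$code"
}

# Usage on the host: choose_builds "$(uname -m)" "$(ldd --version 2>&1)"
```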

**3. Check the downloads**

[Verify Anthropic's signature](https://code.claude.com/docs/en/setup#verify-the-manifest-signature) on Claude Code's `manifest.json`. Then compare all three files with the manifests, in the same folder:

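```bash
# Check the remote server's archive and the decompressed program
jq -r --arg b "$HELPER_BUILD" '.platforms[$b] | "\(.checksum)  claude-ssh.zst\n\(.binarySha256)  server"' helper-manifest.json | sha256sum -c
# Check Claude Code against the signed manifest
jq -r --arg b "$CODE_BUILD" '.platforms[$b] | "\(.checksum)  claude"' manifest.json | sha256sum -c
# Print the checksums to compare on the host later
sha256sum server claude
```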

The commands print `claude-ssh.zst: OK`, `server: OK`, and `claude: OK`, then the checksums of `server` and `claude`. Keep those two checksums. The remote server's manifest isn't signed, so its checksums show only that your copies match what `downloads.claude.ai` served.

**4. Install the files**

Copy `server` and `claude` to a folder on the host that only root can write to. As root in that folder, set `HELPER` and `CODE` to the same two versions, and run these commands:

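```bash
P=/usr/libexec/claude-desktop-ssh
# ${NAME:?} stops the command with an error if the variable is unset or empty
install -d -m 0755 -o root -g root "$P" "$P/srv" "$P/srv/${HELPER:?}" "$P/ccd-cli"
# The server's folder and the Claude Code file are each named for their version
install -m 0755 -o root -g root server "$P/srv/${HELPER:?}/server"
install -m 0755 -o root -g root claude "$P/ccd-cli/${CODE:?}"
```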

If the host has an application allowlist, add both installed files to it.

**5. Check the result**

Sign in to the host as one of your SSH users, start `sh`, set `HELPER` and `CODE` again, and run these commands:

```bash
P=/usr/libexec/claude-desktop-ssh
# Print the owner, group, and mode of both files and every parent folder
stat -c '%U:%G %a %n' / /usr /usr/libexec "$P" "$P/srv" "$P/srv/${HELPER:?}" "$P/srv/${HELPER:?}/server" "$P/ccd-cli" "$P/ccd-cli/${CODE:?}"
# Print the checksums of the installed files
sha256sum "$P/srv/${HELPER:?}/server" "$P/ccd-cli/${CODE:?}"
```

Check the output. If a line differs from the following, run neither file. [Correct the file or folder](#correct-a-wrong-file-or-folder), and then start this step again.

* Every `stat` line starts with `root:root` and shows mode `755` or `555`. A stricter mode on `/`, `/usr`, or `/usr/libexec` is fine as long as SSH users can enter the folder.
* The two checksums equal the ones that you kept.

Once every line matches, run both programs in the same terminal:

```bash
"${P:?}/srv/${HELPER:?}/server" --version
"${P:?}/ccd-cli/${CODE:?}" --version
```

Each command prints the version that you set in `HELPER` or `CODE`.

#### Conditions for the installed files

Check these conditions for `/usr/libexec/claude-desktop-ssh` yourself, because Claude Desktop doesn't find every fault. If one isn't met, users can get the card [Ask your admin to check Claude's installation](/docs/third-party/claude-desktop/ssh-troubleshooting#ask-your-admin-to-check-claude%E2%80%99s-installation).

* **Owner and mode**: root owns both files and every parent folder, and no group or other account can write to any of them. SSH users can enter the folders, and can read and run both files.
* **Kind of file**: both are regular files with no setuid bit, setgid bit, or file capabilities. Neither the folder nor anything inside it is a symbolic link.
* **Name**: the remote server sits in a folder named for its version, and the Claude Code file is named for its version.
* **File system**: the folder is on the machine's own disk or in the container's image, not on a network share. Where SSH logins start in a container, install the files in that container's image.

Keep both files exactly as you downloaded them, and turn off any packaging step that strips or rewrites programs.

On every host, let SSH users run `/bin/sh`, and `stat` and `readlink` from `/usr/bin` or `/bin`. That `stat` must accept the `-c` option, as the one in GNU coreutils does.
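
Several of these conditions can be checked with a sketch like the following. The function name is hypothetical. It assumes GNU `stat`, uses `getcap` only if it is installed, and assumes that SSH users get access through the "other" permission bits. It covers only the folder and its contents, not the folders above it or the version names.

```bash
# Hypothetical helper: prints one line for each fault under folder $1.
# $2 is the expected owner, root by default.
check_install() {
  top=${1:-/usr/libexec/claude-desktop-ssh}
  owner=${2:-root}

  find "$top" -type l | sed 's/^/symbolic link: /'
  find "$top" ! -type l ! -user "$owner" | sed 's/^/wrong owner: /'
  find "$top" ! -type l \( -perm -020 -o -perm -002 \) | sed 's/^/writable by group or others: /'
  find "$top" -type f \( -perm -4000 -o -perm -2000 \) | sed 's/^/setuid or setgid: /'

  # Assumption: SSH users rely on the "other" bits to enter folders and run files.
  find "$top" -type d ! -perm -001 | sed 's/^/users cannot enter: /'
  find "$top" -type f ! -perm -005 | sed 's/^/users cannot read and run: /'

  if command -v getcap >/dev/null 2>&1; then
    getcap -r "$top" 2>/dev/null | sed 's/^/file capabilities: /'
  fi

  # Flags only the common network file system types.
  case $(stat -f -c %T "$top") in
    nfs*|cifs*|smb*) echo "network share: $top" ;;
  esac
}

# Usage as root on the host: check_install
```

No output means that the sketch found no fault, not that every condition is met.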

> #### Correct a wrong file or folder
>
> To correct a wrong owner, mode, or checksum, work as root in a terminal on the host:
>
> * **A file**: delete the file and repeat **Install the files**. After `chown` or `chmod` alone, another account that opened the file for writing while the owner or mode was wrong can still change the file's contents.
> * **`/usr/libexec/claude-desktop-ssh` or a folder inside it**: note the versions that the folder holds, delete the folder, and install each of those versions again.
> * **A folder above `/usr/libexec/claude-desktop-ssh`**: if root doesn't own the folder, or another account can write to it, treat the host as compromised.
>
> After you replace a file or folder:
>
> 1. Repeat **Check the result**.
> 2. [List what still runs from the folder](#remove-old-versions).
> 3. As root, end each program whose line ends in `(deleted)`, for example with `kill`. This also ends the work that runs under that program. Leave the other programs running.
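
To get the process IDs of only the programs that still run from a replaced file, you could use this sketch. It relies on Linux adding ` (deleted)` to the target of `/proc/<pid>/exe`. The function name is hypothetical, and it lists processes without ending them.

```bash
# Hypothetical helper: prints "PID path" for each program run from a deleted file.
# $1 overrides /proc, which is useful for testing.
list_deleted_programs() {
  for exe in "${1:-/proc}"/[0-9]*/exe; do
    target=$(readlink "$exe" 2>/dev/null) || continue
    case $target in
      /usr/libexec/claude-desktop-ssh/*" (deleted)")
        pid=${exe%/exe}
        echo "${pid##*/} $target"
        ;;
    esac
  done
}

# Usage as root: review the list, then run kill with each PID.
# list_deleted_programs
```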

### Turn on sshHostProgramsPreinstalled

Deliver the key through device management, starting with one pilot device. Claude Desktop ignores the key in the local configuration, a [bootstrap server](/docs/third-party/claude-desktop/bootstrap)'s response, and the Enterprise Admin Console.

> [!WARNING]
>
> Turning the key on or off interrupts running work, and Claude Desktop can apply the key without a restart. Deliver the change when no work runs on the hosts, overnight runs included, and tell users first.
>
> The first time a device with the key on connects to a prepared host, Claude Desktop ends the remote server that it started from the home directory, and the work under that server. A turn in progress is cut off, and users can resume the conversation afterward.

**1. Prepare the device and its hosts**

Check that the device runs [a version that supports the key](#preinstall-the-remote-server-and-claude-code-on-ssh-hosts), because a version that doesn't recognize the key [can turn off other settings](/docs/third-party/claude-desktop/mdm#keys-that-an-earlier-version-does-not-recognize). Then [decide whether to hold the device's updates](#install-new-versions-before-devices-update), and install the programs for its version on the hosts.

**2. Set the key**

Set `sshHostProgramsPreinstalled` to `true` in the [machine-level profile or policy](/docs/third-party/claude-desktop/mdm#4-deploy-the-configuration), together with your other Claude Desktop keys. A profile or policy that sets only this key leaves the local configuration in force, but [changes other behaviors on the device](/docs/third-party/claude-desktop/mdm#what-a-profile-or-policy-changes-on-a-device).

* **Windows devices**: write a `REG_DWORD` of `1`. Move any keys in user policy (`HKCU`) to machine policy (`HKLM`) first, because a value in machine policy makes Claude Desktop ignore user policy entirely.
* **Linux devices**: if the configuration file is a JSON export, [use the nested keys](#linux-devices-with-an-exported-file).
* **Hosts with a [corporate launcher](/docs/third-party/claude-desktop/code-launcher) in `processWrapper`**: these hosts need both programs too. Set `claudeCodeProcessWrapperEnabled` to `true` in the same profile or policy, and in your bootstrap response or the Enterprise Admin Console if you use one. Otherwise, new sessions can [start without the launcher](/docs/third-party/claude-desktop/code-launcher#devices-that-skip-the-corporate-launcher).

**3. Confirm that the key is on**

Have the user quit and reopen Claude Desktop and connect to a host. With the key on, `ssh.log` in the device's [logs directory](/docs/third-party/claude-desktop/data-storage#where-data-lives) contains `two programs preinstalled on SSH hosts`.

Look for that line on each device, not only on the pilot device. If Claude Desktop can't read a device's policy, it can upload both programs to home directories as it does without the key.
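
If you collect each device's `ssh.log` in one place, a sketch like this can report which devices show the line. The function name and the layout of one folder per device are hypothetical.

```bash
# Hypothetical helper: reports whether each log file contains the confirmation text.
report_key_status() {
  for log in "$@"; do
    if grep -qF 'two programs preinstalled on SSH hosts' "$log" 2>/dev/null; then
      echo "on: $log"
    else
      echo "not confirmed: $log"
    fi
  done
}

# Usage, assuming one folder per device: report_key_status collected/*/ssh.log
```

The sketch matches the text anywhere in the file, so collect the logs after users have reopened Claude Desktop and connected.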

> #### Linux devices with an exported file
>
> If `/etc/claude-desktop/managed-settings.json` is a [JSON export](/docs/third-party/claude-desktop/configuration-format#the-linux-configuration-file) from the in-app configuration window, it has a `$schemaVersion` key. Add each of these keys yourself at its nested place, inside the existing object if the file has one:
>
> * `codeSurface.sshHostProgramsPreinstalled`
> * `autoUpdate.disabled`, for `disableAutoUpdates`
> * `workspace.claudeCodeProcessWrapperEnabled`, for hosts with a launcher
>
> A key at the top level of an export makes Claude Desktop ignore every nested setting, the connection included.
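
One way to add the nested keys is with `jq`, which creates a missing object and keeps the other keys of an existing one. This sketch assumes that each key takes the JSON value `true`, and the function and output file names are hypothetical. Remove the lines for keys that you don't need.

```bash
# Hypothetical helper: prints export $1 with the three nested keys set.
add_nested_keys() {
  jq 'if has("$schemaVersion") then
        .codeSurface.sshHostProgramsPreinstalled = true
        | .autoUpdate.disabled = true
        | .workspace.claudeCodeProcessWrapperEnabled = true
      else
        error("no $schemaVersion key, so this file is not an export")
      end' "$1"
}

# Usage: write to a new file, and review it before you deploy it.
# add_nested_keys /etc/claude-desktop/managed-settings.json > managed-settings.new.json
```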

> #### Turn the key off
>
> Set the key to `false`, and have users quit and reopen Claude Desktop. Claude Desktop then puts both programs in home directories again, so it can't use hosts that don't run programs from there. If you held updates only for this key, release them.

### Install new versions before devices update

With Claude Desktop 19.39161.1 or later, you can leave device updates on if you [install each release's programs](#install-the-remote-server-and-claude-code-on-a-host) on every host soon after the release. Don't skip a release, because a few releases together can put a host's copy of Claude Code too far behind the device's own. Install the programs beside the old versions, because devices that haven't updated yet still need those.

Where a host lacks a device's own version of a program, Claude Desktop runs the newest older one that it accepts:

* **Claude Code**: a version whose last number is up to ten below the device's own, but nothing before 2.1.347. Claude Desktop 20.3155.0 through 20.12914.0 accept a wider range, 2.1.347 through 2.1.358. For later releases, plan for the limit of ten.
* **The remote server**: a version that shipped with a Claude Code version in that range.

A host needs an accepted version of both programs. If either is missing, the device can't connect to the host or reach work that already runs on it.
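
To estimate which installed copy of Claude Code a device would run, you could model the rule as in this sketch. It isn't Claude Desktop's own logic. It compares only installed versions that share the first two numbers of the device's version, and it leaves out the wider range of Claude Desktop 20.3155.0 through 20.12914.0. The function name and the version numbers in the example are hypothetical.

```bash
# Hypothetical helper: $1 is the device's version, the rest are installed versions.
# Prints the version that the rule selects, or fails if none qualifies.
pick_claude_code() {
  own=$1
  shift
  printf '%s\n' "$@" | awk -F. -v own="$own" '
    BEGIN {
      split(own, o, ".")
      low = o[3] - 10                                    # up to ten below
      if (o[1] == 2 && o[2] == 1 && low < 347) low = 347 # nothing before 2.1.347
      best = -1
    }
    # This sketch compares only versions with the same first two numbers.
    $1 == o[1] && $2 == o[2] {
      n = $3 + 0
      if ((n == o[3] + 0 || (n >= low && n < o[3] + 0)) && n > best) best = n
    }
    END {
      if (best < 0) exit 1
      print o[1] "." o[2] "." best
    }'
}

# Example with hypothetical versions:
# pick_claude_code 2.1.362 2.1.349 2.1.352 2.1.355 2.1.365   # prints 2.1.355
```

In the example, 2.1.349 is more than ten behind and 2.1.365 is newer than the device's own, so the newest accepted copy is 2.1.355.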

> [!WARNING]
>
> Until you install the new programs, a host can lack fixes that your devices already have, security fixes included. A release with an urgent fix can stop accepting older copies, so install that release's programs at once.

#### Hold device updates

Hold updates if your hosts must run the same versions as your devices, or if devices run a version earlier than 19.39161.1. If a device updates before a host has programs that the new release accepts, the device can't connect to that host or reach work that already runs on it. You can't install a release's programs ahead of the release.

To hold updates, set [`disableAutoUpdates`](/docs/third-party/claude-desktop/configuration#disableautoupdates) to `true` and [distribute new releases yourself](/docs/third-party/claude-desktop/updates#disable-auto-update). Claude Desktop then fetches no updates, security fixes included, until you distribute them.

* Put every other [app-behavior key](/docs/third-party/claude-desktop/mdm#update-keys-and-managed-precedence) that your devices use, such as a proxy key or `claudeCodeProcessWrapperEnabled`, in the same profile or policy.
* If you use a bootstrap server or the Enterprise Admin Console, set `disableAutoUpdates` there too.
* Have each user restart Claude Desktop once after the hold arrives, because an update that is already downloaded can still install. Prepare the hosts for the version that then runs.
* On Linux devices, also [hold updates from apt](/docs/third-party/claude-desktop/telemetry#auto-updates). For the Microsoft Store package, hold updates in the Store.

For each new release:

1. [Install and check its two programs](#install-the-remote-server-and-claude-code-on-a-host) on every host, beside the old versions.
2. Update one pilot device for each operating system, and have each pilot user start a session on each kind of host.
3. Update the other devices.

### Remove old versions

Keep old versions in `/usr/libexec/claude-desktop-ssh` until every device has updated and nothing runs from the old files. To list what still runs from the folder, run this command as root on the host:

```bash
# Each /proc/<pid>/exe link points to the program file that the process runs
ls -l /proc/[0-9]*/exe 2>/dev/null | grep /usr/libexec/claude-desktop-ssh/
```

Claude Desktop doesn't remove the copies that it put in `~/.claude/remote/srv/` and `~/.claude/remote/ccd-cli/` before you turned on `sshHostProgramsPreinstalled`. To remove them, wait until every device that connects to the host has the key on and no work still runs from the copies. Then have each SSH user remove their own copies. Don't delete them as root.
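
Each SSH user could remove their copies with a sketch like this one, which refuses to run as root or while a program still runs from the copies. The function name is hypothetical. It checks processes only on the current host, so if several hosts share the home directory, check each of them first.

```bash
# Hypothetical helper: removes the current user's home directory copies.
# $1 overrides /proc, which is useful for testing.
remove_home_copies() {
  if [ "$(id -u)" -eq 0 ]; then
    echo "run this as the SSH user, not as root" >&2
    return 1
  fi

  # Resolve symbolic links, because /proc shows resolved paths.
  base=$(cd "${HOME:?}/.claude/remote" && pwd -P) || return 1

  for exe in "${1:-/proc}"/[0-9]*/exe; do
    target=$(readlink "$exe" 2>/dev/null) || continue
    case $target in
      "$base"/srv/*|"$base"/ccd-cli/*)
        echo "still running: $target" >&2
        return 1
        ;;
    esac
  done

  rm -rf -- "$base/srv" "$base/ccd-cli"
}

# Usage, once every device that connects to the host has the key on:
# remove_home_copies
```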