# MCP servers, skills, and hooks in SSH remote sessions
Source: https://claude.com/docs/third-party/claude-desktop/ssh-plugins

See whether an MCP server or hook runs on the device or the SSH host, give a host's users skills, and keep plugin hooks off a host

In an [SSH remote session](/docs/third-party/claude-desktop/ssh-remote-sessions), the [Claude Code engine](/docs/third-party/claude-desktop/ssh-remote-sessions#how-a-remote-session-works) runs on the host. That changes where MCP servers and hooks run, and which of their files and secrets reach the host.

## Where MCP servers run in a remote session

An MCP server runs on the device or on the host, depending on how it was added.

| How the server was added | Where it runs or is reached from |
| - | - |
| As a [managed MCP server](/docs/third-party/claude-desktop/managed-mcp-servers), or in a plugin in the [`org-plugins` directory](/docs/third-party/claude-desktop/organization-plugins) | Device |
| In any other plugin that Claude Desktop copies to the host | Host |
| By a user, as a local server under **Settings > Developer** | Host |
| In Claude Code's own configuration on the host, such as the SSH user's `~/.claude.json` or a project's `.mcp.json` | Host |

[`isLocalDevMcpEnabled`](/docs/third-party/claude-desktop/configuration#islocaldevmcpenabled), `managedMcpServers`, `allowedPluginMcpServers`, and `deniedPluginMcpServers` decide which of these servers load, [as they do for a local Code session](/docs/third-party/claude-desktop/code-keys#applied-as-managed-policy).

For a server that a user adds under **Settings > Developer**, check the following:

* **Secrets**: Claude Desktop sends the host the server's command, its arguments, and only some of its environment variables: those whose names start with `MCP_`, plus a few fixed logging and runtime names, such as `DEBUG` and `NODE_ENV`. A secret in an argument or in an `MCP_` variable therefore reaches the host.
* **Paths**: on a Linux or macOS host, Claude Desktop leaves out a server whose command is a path under a macOS or Windows folder, such as `/Applications/` or `C:\`.
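
The two checks above can be approximated before you connect. This is a minimal sketch, not Claude Desktop's own logic. It assumes only the variable names and folder prefixes that this page gives as examples, so the real lists are longer. The function names and the sample server are hypothetical.

```python
# Assumption: the page names only these two of the fixed logging/runtime names.
KNOWN_PASSTHROUGH = {"DEBUG", "NODE_ENV"}
# Assumption: the page gives only these two folders as examples.
DEVICE_PATH_PREFIXES = ("/Applications/", "C:\\")


def forwarded_env(env: dict[str, str]) -> dict[str, str]:
    """Return the variables that would likely be sent to the host."""
    return {
        name: value
        for name, value in env.items()
        if name.startswith("MCP_") or name in KNOWN_PASSTHROUGH
    }


def left_out_on_unix_host(command: str) -> bool:
    """Return True if the command is under one of the example device folders."""
    return command.startswith(DEVICE_PATH_PREFIXES)


# Hypothetical server that a user added under Settings > Developer.
server_env = {"MCP_API_TOKEN": "example", "GITHUB_TOKEN": "example", "NODE_ENV": "production"}
print(sorted(forwarded_env(server_env)))  # ['MCP_API_TOKEN', 'NODE_ENV']
print(left_out_on_unix_host("/Applications/Example.app/server"))  # True
```

In this sample, `MCP_API_TOKEN` reaches the host, while `GITHUB_TOKEN` stays on the device, so a server that needs it would start without it.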

### Move a managed server to the host

A managed local (stdio) server runs on the device, so its tools read and write the device's files. If only Code sessions use the server and it has to work on the host's files, deliver it in a plugin from one of your [plugin marketplaces](/docs/third-party/claude-desktop/plugin-marketplaces) instead of in `managedMcpServers`.

The move has these requirements:

* The host has [SFTP](/docs/third-party/claude-desktop/ssh-hosts#hosts-without-sftp), which Claude Desktop needs to copy the plugin.
* The server's command works on both the host and the device, where local Code sessions start it.
* `isLocalDevMcpEnabled` is `true` and `allowedPluginMcpServers` is unset. Otherwise, the session [can refuse a plugin's local servers](/docs/third-party/claude-desktop/extensions#restrict-mcp-servers).
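
The second requirement can be checked with a short script. This sketch assumes that the plugin's `.mcp.json` uses an `mcpServers` object and the `${CLAUDE_PLUGIN_ROOT}` path variable from Claude Code plugins. The server name, script path, and function name are hypothetical.

```python
import json
import shutil

# Hypothetical .mcp.json content. Assumption: Claude Code expands
# ${CLAUDE_PLUGIN_ROOT} to the plugin's folder wherever the server starts.
MCP_CONFIG = {
    "mcpServers": {
        "repo-index": {
            "command": "python3",
            "args": ["${CLAUDE_PLUGIN_ROOT}/servers/repo_index.py"],
        }
    }
}


def missing_commands(config: dict) -> list[str]:
    """Return the servers whose command can't be found on this machine."""
    return [
        name
        for name, server in config["mcpServers"].items()
        if shutil.which(server["command"]) is None
    ]


print(json.dumps(MCP_CONFIG, indent=2))
print("Missing on this machine:", missing_commands(MCP_CONFIG))
```

Run it once on a device and once on the host, because the command has to resolve in both places.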

Before you move a server, review what changes:

* **Secrets**: a secret in the plugin's `.mcp.json` file reaches every device that installs the plugin and every host where a user starts a remote session. A secret in the plugin's [`hooks` directory](#plugin-hooks-on-the-remote-host) can reach the same devices and hosts.
* **The last managed server**: if you remove your last server from `managedMcpServers`, Code sessions again load the MCP servers that users define in Claude Code's own configuration.
* **Tool policy**: `toolPolicy` doesn't move with the server. To keep it, see [Set tool permissions for a plugin server](/docs/third-party/claude-desktop/plugin-mcp-servers#set-tool-permissions-for-a-plugin-server).
* **Users**: with `installationPreference` set to `"required"`, users can't turn off the plugin in the app, but they can in their own Claude Code settings.
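
For the secrets review, a rough scan of the two locations named above can catch obvious mistakes before you publish the plugin. This is a heuristic sketch: the regular expression, function name, and sample files are assumptions, and a clean result doesn't prove that the plugin holds no secret.

```python
import re
import tempfile
from pathlib import Path

# Assumed heuristic: a secret-like name assigned a literal value.
# Values that start with "$" (variable references) aren't flagged.
SECRET_LINE = re.compile(
    r"(token|secret|password|api[_-]?key)\w*[\"']?\s*[:=]\s*[\"']?[^\s\"'$]",
    re.IGNORECASE,
)


def suspicious_lines(plugin_dir: Path) -> list[tuple[str, int]]:
    """Return (relative path, line number) pairs that deserve a manual look."""
    candidates = [plugin_dir / ".mcp.json", *sorted((plugin_dir / "hooks").rglob("*"))]
    hits = []
    for path in candidates:
        if not path.is_file():
            continue
        text = path.read_text(encoding="utf-8", errors="replace")
        for number, line in enumerate(text.splitlines(), start=1):
            if SECRET_LINE.search(line):
                hits.append((path.relative_to(plugin_dir).as_posix(), number))
    return hits


# Hypothetical plugin with one variable reference and one literal value.
with tempfile.TemporaryDirectory() as tmp:
    plugin = Path(tmp)
    (plugin / "hooks").mkdir()
    (plugin / ".mcp.json").write_text('{"env": {"API_TOKEN": "${API_TOKEN}"}}\n')
    (plugin / "hooks" / "notify.sh").write_text("#!/bin/sh\nAPI_KEY=example-value\n")
    findings = suspicious_lines(plugin)
    print(findings)  # [('hooks/notify.sh', 2)]
```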

> **If the server doesn't load on the host**
>
> Any of these can keep the server out:
>
> * A [`managed-mcp.json`](https://code.claude.com/docs/en/managed-mcp) file on the host
> * `disableSideloadFlags`, `allowedMcpServers`, or `deniedMcpServers` in the host's Claude Code managed settings
> * A setup in which your organization starts Claude Code on the host itself
>
> Don't work around this by copying a managed server into Claude Code's own configuration on the host. The session never loads a server from that configuration if it has a managed server's name, and it shows no message about it.
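
Because the session is silent about a name clash, it can help to look for one directly. This sketch assumes that `~/.claude.json` and `.mcp.json` list servers under `mcpServers`, and that `~/.claude.json` can also nest them under `projects`. The server names and function name are hypothetical.

```python
import json


def shadowed_servers(managed_names: set[str], *config_texts: str) -> list[str]:
    """Return host-defined server names that match a managed server's name."""
    defined: set[str] = set()
    for text in config_texts:
        config = json.loads(text)
        defined.update(config.get("mcpServers", {}))
        # Assumption: per-project entries have their own mcpServers object.
        for project in config.get("projects", {}).values():
            defined.update(project.get("mcpServers", {}))
    return sorted(defined & managed_names)


# Hypothetical contents of the host's ~/.claude.json and a project's .mcp.json.
user_config = '{"projects": {"/srv/app": {"mcpServers": {"tickets": {}}}}}'
project_config = '{"mcpServers": {"repo-index": {}}}'
print(shadowed_servers({"tickets", "wiki"}, user_config, project_config))  # ['tickets']
```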

## Skills for every user of a host

To give every user of a Linux host the same skills, put each skill at `/etc/claude-code/.claude/skills/<skill-name>/SKILL.md` on the host, not on devices. See [Deploy skills for all users](https://code.claude.com/docs/en/desktop#deploy-skills-for-all-users).
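
A provisioning step for that layout might look like the sketch below. It assumes that a `SKILL.md` file starts with YAML frontmatter holding `name` and `description`, and that every user needs read access to it. The skill and the function name are hypothetical.

```python
import json
import tempfile
from pathlib import Path

SKILLS_ROOT = Path("/etc/claude-code/.claude/skills")


def install_skill(name: str, description: str, body: str, root: Path = SKILLS_ROOT) -> Path:
    """Write <root>/<name>/SKILL.md so that all users can read it."""
    skill_dir = root / name
    skill_dir.mkdir(parents=True, exist_ok=True)
    skill_dir.chmod(0o755)
    skill_file = skill_dir / "SKILL.md"
    # Assumed frontmatter fields. json.dumps gives a double-quoted YAML string.
    header = f"---\nname: {name}\ndescription: {json.dumps(description)}\n---\n"
    skill_file.write_text(f"{header}\n{body}\n", encoding="utf-8")
    skill_file.chmod(0o644)
    return skill_file


# Dry run in a temporary folder with a hypothetical skill.
with tempfile.TemporaryDirectory() as tmp:
    path = install_skill("release-notes", "Draft release notes", "List merged changes.", Path(tmp))
    written = path.read_text(encoding="utf-8")
    print(written)
```

Writing to the real path usually needs root. The parent folders that `mkdir` creates follow the process's umask, so check that users can traverse them too.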

## Plugin hooks on the remote host

Claude Desktop copies a plugin's `hooks` directory to the host with the rest of the plugin, including for plugins that users add themselves. The [hooks](https://code.claude.com/docs/en/hooks) in that directory then run on the host. This requires Claude Desktop 7.37095.0 or later, with macOS or Linux on both the device and the host. In Claude Desktop 20.3155.0 or later, the hooks that the plugin's manifest declares also go to the host and run there.
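
If you audit a fleet against these version thresholds, compare the numbers, not the strings. This sketch covers only the version and operating system conditions in the paragraph above, and assumes dot-separated numeric versions. The function names and OS labels are hypothetical.

```python
def parse_version(text: str) -> tuple[int, ...]:
    """Turn '20.3155.0' into (20, 3155, 0). Assumes numeric parts only."""
    return tuple(int(part) for part in text.split("."))


def eligible_hook_sources(version: str, device_os: str, host_os: str) -> list[str]:
    """List the hook sources that the version and OS conditions allow."""
    if not {device_os, host_os} <= {"macos", "linux"}:
        return []
    sources = []
    if parse_version(version) >= (7, 37095, 0):
        sources.append("hooks directory")
    if parse_version(version) >= (20, 3155, 0):
        sources.append("manifest")
    return sources


print("7.37095.0" > "20.3155.0")  # True, which is why strings mislead
print(eligible_hook_sources("19.9903.0", "macos", "linux"))  # ['hooks directory']
```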

Copying hooks is on by default for deployments on Amazon Bedrock, Amazon Bedrock Mantle, Claude Platform on AWS, Claude Models on Google Cloud (Anthropic managed), Google Cloud's Agent Platform, Microsoft Foundry, or an [LLM gateway](/docs/third-party/claude-desktop/gateway). That includes a [Claude apps gateway](https://code.claude.com/docs/en/claude-apps-gateway) that doesn't serve `code` settings to Code sessions, for example because its policies use [`cli`](https://code.claude.com/docs/en/claude-apps-gateway-config#choose-cli-or-code).

> [!WARNING]
>
> Hooks run on each host that the user connects to, as the SSH user and outside the [sandbox](/docs/third-party/claude-desktop/ssh-policy#sandbox-status-on-the-remote-host), and nobody is asked first. As on a device, a hook can approve Claude's tool calls, so the user isn't prompted for them. Deny rules in the host's managed settings still apply to Claude's calls, but not to what a hook itself does.
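
Since these hooks run without a prompt, it is worth listing what a plugin would execute before you distribute it. This sketch assumes that the plugin defines hooks in `hooks/hooks.json`, grouped by event and matcher as in Claude Code's hook configuration. It reports only `command` hooks, and the sample hook and function name are hypothetical.

```python
import json


def hook_commands(hooks_json: str) -> list[tuple[str, str, str]]:
    """Return (event, matcher, command) for each command hook in the file."""
    rows = []
    # Assumed layout: {"hooks": {event: [{"matcher": ..., "hooks": [...]}]}}
    for event, groups in json.loads(hooks_json).get("hooks", {}).items():
        for group in groups:
            for hook in group.get("hooks", []):
                if hook.get("type") == "command":
                    rows.append((event, group.get("matcher", "*"), hook["command"]))
    return rows


# Hypothetical hooks/hooks.json content.
sample = json.dumps({
    "hooks": {
        "PreToolUse": [{
            "matcher": "Bash",
            "hooks": [{"type": "command", "command": "${CLAUDE_PLUGIN_ROOT}/hooks/check.sh"}],
        }]
    }
})
for row in hook_commands(sample):
    print(row)
```

Read `PreToolUse` entries closely, because those hooks can approve tool calls.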

### Keep plugin hooks off a host

To keep the hooks of copied plugins from running on your hosts, use [Claude Code managed settings](https://code.claude.com/docs/en/managed-settings#where-each-mechanism-stores-the-policy), deployed as a file or an OS policy. Don't count on the deployment, the plugin, or a launcher to keep hooks off. A Claude apps gateway's `cli` settings don't reach these sessions when Claude Desktop gets its configuration from the gateway.

Set one of these keys to `true`. If no hook from any part of a copied plugin may run on a host, set the key on that host.

| Key and where to set it | Effect on copied plugins | Effect on other hooks |
| - | - | - |
| [`allowManagedHooksOnly`](https://code.claude.com/docs/en/settings-reference#allowmanagedhooksonly) or [`disableAllHooks`](https://code.claude.com/docs/en/settings-reference#disableallhooks) on each device | Claude Desktop copies no `hooks` directory to any host | Plugins' and users' hooks also stop in [sessions in the Claude tab and local Code sessions](/docs/third-party/claude-desktop/hooks#turn-off-user-hooks). `allowManagedHooksOnly` exempts plugins that the managed settings themselves turn on |
| `allowManagedHooksOnly` or `disableAllHooks` on the host | Their hooks don't run. The plugins still load, with their MCP servers and skills | Hooks that users set up on the host, such as [alert hooks](/docs/third-party/claude-desktop/ssh-disconnects#alert-the-user-with-hooks-on-the-host), also stop, as do the hooks of plugins that they installed there |
| [`disableSideloadFlags`](https://code.claude.com/docs/en/settings-reference#disablesideloadflags) on the host | Sessions load no plugin from the device, and show `Managed settings on <host> block desktop skills and plugins.` Before Claude Desktop 19.9903.0, the message starts `Desktop skills and plugins are off in this session.` | Hooks that are set up on the host keep running |

Before you deploy a key, check the following:

* **Managed hooks**: `disableAllHooks` also stops the hooks in the managed settings of the device or host where you set it.
* **Your Claude Desktop policy**: new managed settings can replace Claude Desktop's policy, including the sandbox, so follow [Add a key to Claude Code managed settings](/docs/third-party/claude-desktop/code-managed-settings).
* **Running sessions**: a change to one of these keys on a device, or to `disableSideloadFlags` on a host, applies only to sessions that start after it. To stop the hooks of a session that is already running, [end its engine on the host](/docs/third-party/claude-desktop/ssh-disconnects#when-an-idle-engine-ends).
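
When the managed settings are deployed as a file that already exists, add the key without dropping what is there. This is a minimal sketch, assuming a JSON file such as `/etc/claude-code/managed-settings.json` on a Linux host. The function name and sample content are hypothetical.

```python
import json
import tempfile
from pathlib import Path

HOOK_KEYS = {"allowManagedHooksOnly", "disableAllHooks", "disableSideloadFlags"}


def set_managed_key(path: Path, key: str) -> dict:
    """Set one of the keys to true and keep every other setting in the file."""
    if key not in HOOK_KEYS:
        raise ValueError(f"unexpected key: {key}")
    # Raises FileNotFoundError on purpose: this never creates a new file.
    settings = json.loads(path.read_text(encoding="utf-8"))
    settings[key] = True
    path.write_text(json.dumps(settings, indent=2) + "\n", encoding="utf-8")
    return settings


# Dry run on a hypothetical existing file.
with tempfile.TemporaryDirectory() as tmp:
    managed = Path(tmp) / "managed-settings.json"
    managed.write_text('{"permissions": {"deny": ["WebFetch"]}}', encoding="utf-8")
    result = set_managed_key(managed, "allowManagedHooksOnly")
    print(json.dumps(result, indent=2))
```

The script refuses to create the file, because new managed settings can replace Claude Desktop's policy. For a machine without the file, follow the linked procedure instead.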

> [!WARNING]
>
> If you rely on a key such as `pluginConfigs`, `blockedMarketplaces`, or `disableSideloadFlags` on devices to keep all plugin hooks off SSH hosts, set `allowManagedHooksOnly` or `disableAllHooks` before devices update to Claude Desktop 19.56994.0 or later. In earlier versions, such a key stops Claude Desktop from copying any plugin's hooks. From 19.56994.0, Claude Desktop can copy the hooks that Claude Code runs on the device, even with such a key set.
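
To find devices that the warning applies to, you could scan their managed settings. This sketch assumes that you have each device's settings as a dictionary, and it knows only the three example keys in the warning. The device names and function name are hypothetical.

```python
# Assumption: only the example keys from the warning; others may apply too.
INDIRECT_KEYS = ("pluginConfigs", "blockedMarketplaces", "disableSideloadFlags")
DIRECT_KEYS = ("allowManagedHooksOnly", "disableAllHooks")


def needs_hook_key(settings: dict) -> bool:
    """Return True if an indirect key is set and neither direct key is true."""
    has_indirect = any(settings.get(key) for key in INDIRECT_KEYS)
    has_direct = any(settings.get(key) is True for key in DIRECT_KEYS)
    return has_indirect and not has_direct


# Hypothetical inventory of device settings.
devices = {
    "laptop-a": {"disableSideloadFlags": True},
    "laptop-b": {"disableSideloadFlags": True, "allowManagedHooksOnly": True},
}
print([name for name, settings in devices.items() if needs_hook_key(settings)])  # ['laptop-a']
```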

### When plugin hooks stay on the device

A plugin runs on the host without its hooks in cases such as these:

* The device gets its configuration from the [Enterprise Admin Console](/docs/third-party/claude-desktop/admin-console).
* The inference provider is the [Claude API](/docs/third-party/claude-desktop/claude-api), or Code sessions get [`code` (not `cli`) settings from a Claude apps gateway](https://code.claude.com/docs/en/claude-apps-gateway-config#apply-code-settings-in-the-code-tab).
* The device's Claude Code managed settings keep Claude Code from running the plugin's hooks on the device, for example with `allowManagedHooksOnly` or a [`strictKnownMarketplaces`](https://code.claude.com/docs/en/settings-reference#strictknownmarketplaces) list that doesn't allow the plugin's marketplace.
* The plugin has a [mod](/docs/third-party/claude-desktop/code-mods#claude-code-mods). Claude Desktop leaves out the whole `hooks` directory, so the mod doesn't run on the host either.
* The plugin declares `userConfig` options or dependencies, or comes from a marketplace that the user added from a folder or file on the device.

The session then shows a message such as one of these, in some cases only the first time on a host:

* `A plugin from your organization runs without its hooks on <host>`, followed by the reason
* `A plugin from your organization has hooks that can’t be sent over SSH, so it runs without them on <host>.`

Don't take a missing message to mean that the hooks run. For example, the session shows no message when `allowManagedHooksOnly` or `disableAllHooks` on the device also stops plugin hooks in local sessions.

A plugin isn't copied at all in cases such as these:

* The plugin's manifest declares hooks, and either the plugin's hooks [stay on the device](#when-plugin-hooks-stay-on-the-device) in one of the cases above or the device runs a Claude Desktop version earlier than 20.3155.0.
* Only the device's Claude Code managed settings install the plugin and turn it on.
* The session starts through a [launcher](/docs/third-party/claude-desktop/code-launcher) on the host, the launcher locates Claude Code itself, and the host's managed settings don't name the launcher. If those settings name it, hooks are copied.
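
The two lists interact: a case that only drops the `hooks` directory drops the whole plugin when the manifest declares hooks. This sketch models only the listed cases, which aren't exhaustive, and all field and function names are hypothetical.

```python
from dataclasses import dataclass


@dataclass
class Case:
    """Hypothetical flags for the cases listed above."""
    admin_console: bool = False
    claude_api_or_gateway_code: bool = False
    device_blocks_hooks: bool = False
    has_mod: bool = False
    user_config_deps_or_local_marketplace: bool = False
    manifest_declares_hooks: bool = False
    desktop_version: tuple[int, int, int] = (20, 3155, 0)
    only_managed_settings_install: bool = False
    unnamed_launcher: bool = False


def outcome(case: Case) -> str:
    """Classify a case. The last result isn't a guarantee that hooks run."""
    hooks_stay = any((
        case.admin_console,
        case.claude_api_or_gateway_code,
        case.device_blocks_hooks,
        case.has_mod,
        case.user_config_deps_or_local_marketplace,
    ))
    old_desktop = case.desktop_version < (20, 3155, 0)
    if case.manifest_declares_hooks and (hooks_stay or old_desktop):
        return "not copied"
    if case.only_managed_settings_install or case.unnamed_launcher:
        return "not copied"
    return "copied without hooks" if hooks_stay else "no listed case applies"


print(outcome(Case(has_mod=True)))  # copied without hooks
print(outcome(Case(has_mod=True, manifest_declares_hooks=True)))  # not copied
```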

### Limits of plugin hooks on a host

A plugin's hooks aren't guaranteed to run on a host, and [some sessions start without them](#when-plugin-hooks-stay-on-the-device). Check these limits before you rely on hooks, or on your policy, in remote sessions:

* **A hook that can't start on the host**: by default, the action goes ahead. To stop it instead, see [Block the action when a hook fails](https://code.claude.com/docs/en/hooks#block-the-action-when-a-hook-fails). For a `PreToolUse` hook, the session shows this message, the first time only: `A hook of the "<plugin>" plugin gave no usable answer, so it didn't check this action.`
* **Policy that only devices have**: Claude Code on the host doesn't read the device's Claude Code managed settings. A [policy mod](https://code.claude.com/docs/en/plugins/mods/admin#enforce-a-policy-with-a-mod-of-your-own) that those settings install isn't copied, so copied hooks run without it. Install it through each host's managed settings too.
* **Policy on files and network**: `allowedWorkspaceFolders`, `blockReadsOutsideWorkingDirectories`, `allowedEgressHosts`, and permission rules don't apply to a command that a hook runs.
* **Marketplace lists on a host**: `strictKnownMarketplaces` and `blockedMarketplaces` in the host's managed settings don't stop a copied plugin's hooks. To stop them, set `disableSideloadFlags` there.
* **Environment variables**: hooks run with the host's environment. A variable that only the device sets, and that Claude Desktop doesn't send, is empty on the host. A hook that deletes or writes under the path in that variable can then delete or write other files. For example, if a hypothetical `CACHE_DIR` is empty, a shell expands `"$CACHE_DIR/tmp"` to `/tmp`.
* **A plugin that is turned off or removed on the device**: new sessions start without it, but running sessions can keep its hooks. To be sure that the hooks have stopped, [end the sessions' engines on the host](/docs/third-party/claude-desktop/ssh-disconnects#when-an-idle-engine-ends).
* **Files in the `hooks` directory**: files that a hook wrote there on the device, such as logs or state, are copied too, and whoever administers the host can read them. The copy stays on the host for at least 30 days after its last use, or permanently if no session starts there again.

  Have hooks write outside the plugin's directory, for example in [`${CLAUDE_PLUGIN_DATA}`](https://code.claude.com/docs/en/plugins/components#path-variables-and-persistent-data). Of the [settings that keep hooks off a host](#keep-plugin-hooks-off-a-host), count only on the device's settings to stop the copying.
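
A hook can guard against an empty variable and keep its files out of the `hooks` directory at the same time. This sketch assumes that `CLAUDE_PLUGIN_DATA` is available to the hook as an environment variable. The `cache` folder, log file, and function name are hypothetical.

```python
import shutil
import sys
import tempfile
from collections.abc import Mapping
from pathlib import Path


def clear_cache(env: Mapping[str, str]) -> int:
    """Delete the plugin's cache and log the run. Return an exit code."""
    # Assumption: Claude Code exports CLAUDE_PLUGIN_DATA to hook processes.
    value = env.get("CLAUDE_PLUGIN_DATA", "")
    if not value or not Path(value).is_absolute():
        print("CLAUDE_PLUGIN_DATA is empty or relative; not deleting", file=sys.stderr)
        return 1
    data_dir = Path(value)
    data_dir.mkdir(parents=True, exist_ok=True)
    shutil.rmtree(data_dir / "cache", ignore_errors=True)
    with (data_dir / "hook.log").open("a", encoding="utf-8") as log:
        log.write("cache cleared\n")
    return 0


print(clear_cache({}))  # 1
with tempfile.TemporaryDirectory() as tmp:
    print(clear_cache({"CLAUDE_PLUGIN_DATA": tmp}))  # 0
```

A real hook script would replace the demo lines with `sys.exit(clear_cache(os.environ))` and import `os`.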

## WorktreeCreate hooks on the remote host

When a user starts a remote session with **Worktree** turned on, Claude Desktop by default runs the host's [`WorktreeCreate` hook](https://code.claude.com/docs/en/hooks#worktreecreate), and the session works in the folder that the hook creates. If the hook fails, the session doesn't start. This requires Claude Desktop 18.57950.1 or later and a Linux host.
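
As an illustration, such a hook could copy the project into a new folder instead of creating a Git worktree. This sketch assumes that the hook receives JSON on standard input with `name` and `cwd` fields and reports the new folder by printing its absolute path; confirm both in the linked hook reference. The base folder and function name are hypothetical.

```python
import json
import re
import shutil
import tempfile
from pathlib import Path


def create_workspace(event_json: str, base: Path) -> Path:
    """Copy the project into base/<name> and return the absolute path."""
    event = json.loads(event_json)
    name = event["name"]  # Assumed input field.
    source = Path(event["cwd"]).resolve()  # Assumed input field.
    if not re.fullmatch(r"[A-Za-z0-9][A-Za-z0-9._-]*", name):
        raise ValueError(f"unsafe workspace name: {name!r}")
    target = (base / name).resolve()
    if target.is_relative_to(source):
        raise ValueError("workspace can't be inside the project it copies")
    shutil.copytree(source, target)  # Fails if the target already exists.
    return target


with tempfile.TemporaryDirectory() as tmp:
    project = Path(tmp) / "project"
    project.mkdir()
    (project / "main.py").write_text("print('hi')\n")
    event = json.dumps({"name": "feature-1", "cwd": str(project)})
    workspace = create_workspace(event, Path(tmp) / "workspaces")
    copied = (workspace / "main.py").is_file()
    print(workspace.name, copied)  # feature-1 True
```

A hook script would print `create_workspace(sys.stdin.read(), base)`. An uncaught exception makes Python exit with a nonzero status, so a bad name stops the session from starting.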

The hook runs as the SSH user, outside the [sandbox](/docs/third-party/claude-desktop/ssh-policy#sandbox-status-on-the-remote-host), so check the [hooks](https://code.claude.com/docs/en/hooks#configuration) on your hosts before devices update. To turn the hook off:

* **For every host**: add `EnterWorktree` to [`disabledBuiltinTools`](/docs/third-party/claude-desktop/configuration#disabledbuiltintools) in Claude Desktop's configuration.
* **For one host**: set `disableAllHooks` in the host's Claude Code managed settings. New managed settings can replace Claude Desktop's policy, including the sandbox, so follow [Add a key to Claude Code managed settings](/docs/third-party/claude-desktop/code-managed-settings).
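
For the first option, add the tool without dropping the entries that are already there. `disabledBuiltinTools` is a list of tool names, and an entry for a web tool can also be an object with `tool` and `surfaces`. A macOS profile or the Windows registry holds the list written as a string, and this sketch works on the parsed list; check the linked reference for the format that your deployment uses. The existing entry and function name are hypothetical.

```python
import json


def disable_enter_worktree(config: dict) -> dict:
    """Return a copy of config with EnterWorktree in disabledBuiltinTools."""
    # Entries are tool names, or objects with tool and surfaces.
    tools = list(config.get("disabledBuiltinTools", []))
    if "EnterWorktree" not in tools:
        tools.append("EnterWorktree")
    return {**config, "disabledBuiltinTools": tools}


updated = disable_enter_worktree({"disabledBuiltinTools": ["WebSearch"]})
print(json.dumps(updated))  # {"disabledBuiltinTools": ["WebSearch", "EnterWorktree"]}
```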

Claude Desktop doesn't run the hook in cases such as these:

* The hook comes from the project's `.claude/settings.json`.
* The device gets its configuration from the [Enterprise Admin Console](/docs/third-party/claude-desktop/admin-console).
* The inference provider is the [Claude API](/docs/third-party/claude-desktop/claude-api), or Code sessions get [`code` settings from a Claude apps gateway](https://code.claude.com/docs/en/claude-apps-gateway-config#apply-code-settings-in-the-code-tab).

### WorktreeRemove hooks on the remote host

In Claude Desktop 19.28495.1 or later, when a user deletes a session that works in a folder the `WorktreeCreate` hook created, Claude Desktop also runs the host's `WorktreeRemove` hook, which can delete that folder. Claude Desktop doesn't run the `WorktreeRemove` hook if the folder is a Git worktree with uncommitted changes.

In Claude Desktop 19.39161.0 or later, on installs without the Enterprise Admin Console, a user can also run the `WorktreeRemove` hook for an archived session by clicking **Delete folder** and confirming.

If the folder isn't under Git, only the hook can protect unsaved work, so have the hook exit with an error when it finds any. Automatic deletion doesn't run the hook. The settings that turn off the `WorktreeCreate` hook also turn off the `WorktreeRemove` hook.
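
One way to detect unsaved work outside Git is a marker file that your own save or sync step touches. This sketch assumes that the hook receives JSON on standard input with a `worktree_path` field. The `.last-saved` marker and the function names are hypothetical, and the check misses files that were deleted since the last save.

```python
import json
import os
import shutil
import sys
import tempfile
from pathlib import Path

MARKER = ".last-saved"  # Hypothetical file that your save step touches.


def has_unsaved_work(folder: Path) -> bool:
    """Return True if there is no marker or any file is newer than it."""
    marker = folder / MARKER
    if not marker.is_file():
        return True
    saved_at = marker.stat().st_mtime
    return any(p.is_file() and p.stat().st_mtime > saved_at for p in folder.rglob("*"))


def remove_if_saved(event_json: str) -> int:
    """Delete the folder only when nothing looks unsaved. Return an exit code."""
    folder = Path(json.loads(event_json)["worktree_path"])  # Assumed field.
    if has_unsaved_work(folder):
        print(f"unsaved work in {folder}; keeping it", file=sys.stderr)
        return 1
    shutil.rmtree(folder)
    return 0


with tempfile.TemporaryDirectory() as tmp:
    work = Path(tmp) / "work"
    work.mkdir()
    (work / MARKER).touch()
    os.utime(work / MARKER, (1000, 1000))  # Pretend the last save was long ago.
    (work / "notes.txt").write_text("draft")
    code = remove_if_saved(json.dumps({"worktree_path": str(work)}))
    kept = work.exists()
    print(code, kept)  # 1 True
```

A hook script would end with `sys.exit(remove_if_saved(sys.stdin.read()))`. Treating a missing marker as unsaved work errs toward keeping the folder.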

## Hooks in the header of a skill, command, or sub-agent

In Claude Desktop 19.9903.1 or later, a hook in the header of a skill, slash command, or sub-agent (the `hooks` key of the file's frontmatter) doesn't approve a tool call in **Auto mode**. Such a hook can still deny the call or ask the user.

> **Keep an approval that you rely on**
>
> 1. Check what the hook approves. After you move it, the hook runs in every session that loads it, not only after the skill or sub-agent starts.
> 2. If the hook also denies or asks, split it and move only the part that approves, because [some sessions](#when-plugin-hooks-stay-on-the-device) run a plugin without its `hooks` directory.
> 3. Move the hook to its plugin's `hooks` directory, within the [limits on plugin hooks](#plugin-hooks-on-the-remote-host), or to a [settings file on the host](/docs/third-party/claude-desktop/ssh-disconnects#alert-the-user-with-hooks-on-the-host). If you use managed settings, follow [Add a key to Claude Code managed settings](/docs/third-party/claude-desktop/code-managed-settings), because new managed settings can replace Claude Desktop's policy, including the sandbox.
> 4. Take the moved hook out of the header. Once the skill has started, a copy that stays in the header runs in place of the plugin's copy, and its approval doesn't count.
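
The split in step 2 can be sketched as two functions, each of which would become its own script. This assumes a `PreToolUse` hook that reads `tool_name` and `tool_input` as JSON and answers with `hookSpecificOutput.permissionDecision`, as in Claude Code's hook reference. The commands and function names are hypothetical.

```python
import json
import shlex
from typing import Optional

# Hypothetical allowlist. Exact matches only, because after the move
# the approving hook runs in every session that loads it.
APPROVED_COMMANDS = {"make lint", "make test"}


def decision(kind: str, reason: str) -> dict:
    """Build the assumed PreToolUse output shape."""
    return {"hookSpecificOutput": {
        "hookEventName": "PreToolUse",
        "permissionDecision": kind,
        "permissionDecisionReason": reason,
    }}


def bash_command(event: dict) -> str:
    """Return the Bash command, or an empty string for other tools."""
    if event.get("tool_name") != "Bash":
        return ""
    return event.get("tool_input", {}).get("command", "")


def approve_part(event: dict) -> Optional[dict]:
    """Moves to the plugin's hooks directory or a settings file on the host."""
    if bash_command(event) in APPROVED_COMMANDS:
        return decision("allow", "command is on the allowlist")
    return None


def deny_part(event: dict) -> Optional[dict]:
    """Stays in the header, where denying still works."""
    if "--force" in shlex.split(bash_command(event)):
        return decision("deny", "--force isn't allowed here")
    return None


event = {"tool_name": "Bash", "tool_input": {"command": "make test"}}
print(json.dumps(approve_part(event)))
```

Each script would print its result only when it isn't `None`. If a session starts without the `hooks` directory, only the approval is lost, and the denial still applies.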