# Policy and sandbox in SSH remote sessions
Source: https://claude.com/docs/third-party/claude-desktop/ssh-policy

See which managed settings apply on an SSH host, check that the host runs your sandbox and policy, and refuse hosts without a sandbox.

In an [SSH remote session](/docs/third-party/claude-desktop/ssh-remote-sessions), Claude Code runs on the host, so the host's operating system, packages, and settings affect how your policy applies.

## Managed configuration on the remote host

Most of the [policy that Claude Desktop applies to a local Code session](/docs/third-party/claude-desktop/code#how-configuration-propagates) applies on the remote host too. If the host has its own Claude Code managed settings, those [take precedence over that policy](/docs/third-party/claude-desktop/code#interaction-with-claude-code%E2%80%99s-own-managed-settings), as they do for local sessions.

These settings reach the host:

* **Telemetry**: `disableEssentialTelemetry` and `disableNonessentialTelemetry`.
* **OpenTelemetry export**: `otlpEndpoint`, `otlpProtocol`, `otlpHeaders`, `otlpResourceAttributes`, and `otlpContentCapture`, unless the collector's address is `localhost` on the device. Remote sessions use the same `service.name` as local Code sessions. An `otlpHeadersHelper` runs on the device at session start, and the remote session keeps those headers for its lifetime.
* **Tools and permission modes**: `disabledBuiltinTools`, `builtinToolPolicy`, `autoModeEnabled`, and `disableBypassPermissionsMode`.
* **Files and folders**: [`allowedWorkspaceFolders`](#workspace-folders-on-the-remote-host) and [`blockReadsOutsideWorkingDirectories`](#reads-outside-working-directories-on-the-remote-host), both evaluated on the host.
* **Network access**: `allowedEgressHosts`, delivered as Claude Code managed settings. This key and `allowedWorkspaceFolders` produce a network and filesystem sandbox, which needs Claude Code's [sandbox dependencies](https://code.claude.com/docs/en/sandbox-setup#set-up-linux-and-wsl2) on the host. Without them, commands run unsandboxed, unless you [refuse such sessions](#refuse-sessions-on-a-host-without-a-working-sandbox).
* **MCP servers**: `managedMcpServers`, as the Claude Code managed setting that keeps the session from loading MCP servers that users define in Claude Code's own configuration on the host. The managed servers themselves are [reached from the device](/docs/third-party/claude-desktop/ssh-plugins#where-mcp-servers-run-in-a-remote-session).
* **Plugins**: Claude Desktop copies plugins from your [allowed marketplaces](/docs/third-party/claude-desktop/extensions) to the host. It copies their `hooks` directories too, within the [limits on plugin hooks](/docs/third-party/claude-desktop/ssh-plugins#plugin-hooks-on-the-remote-host). For a hook that has to run on every host, see [Run a hook for every user](/docs/third-party/claude-desktop/hooks#run-a-hook-for-every-user).
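
To catch the `localhost` exception for OpenTelemetry export before you roll out a configuration, you could check the collector's address. This is a minimal sketch. The function name and URLs are hypothetical.

```python
from urllib.parse import urlparse


def collector_is_local(endpoint: str) -> bool:
    """Hypothetical helper: True if the endpoint's host is localhost."""
    host = urlparse(endpoint).hostname or ""
    return host == "localhost"


print(collector_is_local("http://localhost:4318"))     # True
print(collector_is_local("https://otel.example.com"))  # False
```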

### Workspace folders on the remote host

In [`allowedWorkspaceFolders`](/docs/third-party/claude-desktop/configuration#allowedworkspacefolders), list the folders that users work in on the host. Claude Desktop refuses to start a session in a directory outside every entry. On the host, `~` is the SSH user's home, and `%VAR%` entries are ignored.

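Don't list the SSH user's home or a folder that contains it, such as `/home`. The home holds SSH keys and shell startup files, and Claude can read them once they are inside a listed folder. Setting `mode` to `ro` on `~` doesn't keep Claude from changing them, because the session doesn't enforce `mode` on an entry that contains the SSH user's `~/.claude` folder.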
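
A quick check can flag entries that are the home or contain it. This sketch assumes POSIX paths given as plain strings, and it doesn't resolve symbolic links or `..`. The function name, the home path, and the sample entries are hypothetical.

```python
from pathlib import PurePosixPath


def exposes_home(entry: str, home: str) -> bool:
    """Hypothetical helper: True if the entry is the home or contains it."""
    # On the host, "~" stands for the SSH user's home.
    if entry == "~" or entry.startswith("~/"):
        entry = home + entry[1:]
    path, home_path = PurePosixPath(entry), PurePosixPath(home)
    return path == home_path or path in home_path.parents


home = "/home/alice"  # hypothetical SSH user
entries = ["~", "/home", "~/projects", "/srv/repos"]
risky = [entry for entry in entries if exposes_home(entry, home)]
print(risky)  # ['~', '/home']
```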

> **Folders that users reach through a symbolic link**
>
> Claude Desktop leaves out some listed links, such as a link inside another listed folder, and refuses to start a session in a folder that only such a link allows. Check where the link leads before you list it or its target:
>
> * **An SSH user's home, or a folder that contains one**: don't list the link or its target. List the folders that users work in inside their homes, such as `~/projects`. Write each path from `~`, not from the link.
> * **A hidden folder in an SSH user's home, such as `~/.ssh`, or a folder inside one**: don't list the link or its target. Have users work in a folder that isn't hidden and isn't their home, and list that folder.
> * **Any other folder that you want users to work in**: list that folder instead of the link.
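
The three symbolic link cases can be sketched as a classifier over the link's resolved target. The function name, return labels, and paths are hypothetical.

```python
from pathlib import PurePosixPath


def classify_target(target: str, homes: list[str]) -> str:
    """Hypothetical helper: say what to list for a link with this real target."""
    path = PurePosixPath(target)
    for home in map(PurePosixPath, homes):
        if path == home or path in home.parents:
            return "list folders inside the home, written from ~"
        # A hidden folder in the home, such as ~/.ssh, or a folder inside one.
        if home in path.parents and path.relative_to(home).parts[0].startswith("."):
            return "list neither; use a folder that isn't hidden"
    return "list the target instead of the link"


homes = ["/home/alice"]  # hypothetical, given as real paths
print(classify_target("/home/alice/.ssh", homes))
print(classify_target("/data/repos", homes))
```

On the host, `os.path.realpath(link)` gives the resolved target to pass in.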

### Read-only folders on the remote host

When you set `mode` to `ro` on an [`allowedWorkspaceFolders`](/docs/third-party/claude-desktop/configuration#allowedworkspacefolders) entry, Claude Desktop gives Claude Code on a Linux or macOS host permission rules that deny edits under that path. This requires Claude Desktop 2.31226.0 or later. On earlier versions, the folder is allowed but not read-only.

> [!WARNING]
>
> Where a folder must not change, use the host's file permissions to keep the SSH user from writing to it. The rules are Claude Code's own checks on what Claude does. They don't apply to the SSH user, or to other programs that run under that account.

Where the rules apply, they cover the following:

* **Claude's file tools**: they refuse to create or change a file under the path, even in bypass permissions mode. A writable entry inside a read-only one is read-only for them too.
* **Shell commands that Claude runs with its Bash tool**: on a host where Claude Code's sandbox runs, the sandbox keeps them from writing under the path. It may not stop commands in a folder that is listed through a symbolic link, so list each read-only folder by its real path, and keep it outside writable entries.

  The sandbox doesn't cover commands listed in Claude Code's `sandbox.excludedCommands`, or a path that contains one of `* ? [ ] ( ) { } | +` or a double quote.
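
Run on the host, a sketch like this one could flag read-only paths that the sandbox may not protect. It assumes absolute paths, and the function name, messages, and sample paths are hypothetical.

```python
from pathlib import Path

# Characters that keep the sandbox from covering a path.
UNSUPPORTED = set('*?[](){}|+"')


def read_only_problems(path: str, writable: list[str]) -> list[str]:
    """Hypothetical helper: list reasons the sandbox may not protect the path."""
    problems = []
    if UNSUPPORTED & set(path):
        problems.append("unsupported character")
    real = Path(path).resolve()
    # For an absolute path without "..", a difference means a link is involved.
    if real != Path(path):
        problems.append("not the real path")
    if any(real.is_relative_to(Path(entry).resolve()) for entry in writable):
        problems.append("inside a writable entry")
    return problems


print(read_only_problems("/srv/c++/reference", writable=["/srv/repos"]))
print(read_only_problems("/srv/repos/vendor", writable=["/srv/repos"]))
```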

Programs such as these can still change the folder:

* Shell commands on a host where the sandbox doesn't run
* MCP servers on the host, hooks from Claude Code's configuration on the host, [mods](https://code.claude.com/docs/en/plugins/mods/overview) in plugins installed on the host, and the [hooks of copied plugins](/docs/third-party/claude-desktop/ssh-plugins#plugin-hooks-on-the-remote-host)
* The session's terminal, including commands that Claude runs there
* Claude Desktop and Claude Code, which can create git worktrees inside the folder

Check your hosts and entries for these cases:

* **A Windows host**: the session doesn't enforce `mode`.
* **An entry that is or contains the SSH user's `~/.claude` folder, such as `~`**: the session doesn't enforce `mode`, so list narrower folders.
* **A Linux or macOS host with its own Claude Code managed settings**: unless those set [`parentSettingsBehavior`](/docs/third-party/claude-desktop/code#interaction-with-claude-code%E2%80%99s-own-managed-settings) to `"merge"`, Claude Code ignores the rules and the sandbox settings that come with them. Where Claude Code ignores the rules, Claude Desktop 18.19841.0 or later applies `mode` to Claude's file tools only.

  Under `"merge"`, the host's own values still win where the two differ, so `sandbox.enabled` set to `false` there leaves shell commands unsandboxed.
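
The cases above can be sketched as one decision. This is a simplified model of this section's rules, not Claude Desktop's implementation. The function and its parameters are hypothetical, and it assumes that `sandbox.enabled` is a key nested inside a `sandbox` object.

```python
from typing import Optional


def read_only_coverage(
    host_os: str,
    covers_claude_dir: bool,        # entry is or contains ~/.claude
    host_settings: Optional[dict],  # None if the host has no managed settings
    sandbox_can_run: bool,
    version: tuple,                 # Claude Desktop version
) -> set:
    """Hypothetical model: return what a `ro` entry is enforced for."""
    if version < (2, 31226, 0) or host_os == "windows" or covers_claude_dir:
        return set()
    if host_settings is not None and host_settings.get("parentSettingsBehavior") != "merge":
        # Claude Code ignores the rules; newer versions still cover file tools.
        return {"file tools"} if version >= (18, 19841, 0) else set()
    # Assumption: nested key. The host's own value wins under "merge".
    sandbox_off = (host_settings or {}).get("sandbox", {}).get("enabled") is False
    if sandbox_can_run and not sandbox_off:
        return {"file tools", "bash"}
    return {"file tools"}


host = {"parentSettingsBehavior": "merge", "sandbox": {"enabled": False}}
print(read_only_coverage("linux", False, host, True, (18, 19841, 0)))  # {'file tools'}
```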

### Reads outside working directories on the remote host

[`blockReadsOutsideWorkingDirectories`](/docs/third-party/claude-desktop/configuration#blockreadsoutsideworkingdirectories) needs the host's sandbox dependencies to hide files from shell commands. On a host without them, or a Windows host, the key still confines Claude's file tools. Shell commands on those hosts can read outside the working directories, and [only some commands need approval](/docs/third-party/claude-desktop/code-sandbox#reads-outside-the-working-directories).

Files that a user attaches stay readable, except on a Windows host, where this key keeps the session's plugin files and attachments outside the file tools' reach.

## Sandbox status on the remote host

Claude Desktop 2.26454.0 or later asks Claude Code on the host whether the [sandbox](/docs/third-party/claude-desktop/code-sandbox) from your Claude Desktop policy is turned on and running. When the sandbox isn't confirmed, the session continues and shell commands can run outside the sandbox. You can [refuse sessions](#refuse-sessions-on-a-host-without-a-working-sandbox) on a host where the sandbox can't start, or [require it in the host's settings](#require-the-sandbox-where-managed-settings-apply).

To find the cause and the fix, look up the session's message, or the `reason` that [your collector receives](#sandbox-events-in-your-collector), in this table.

| Message in the session | `reason` | Cause | Fix |
| - | - | - | - |
| Shell commands on `<host>` are running outside your organization's sandbox, which couldn't start | `cannot_start` | The sandbox is turned on but isn't running, for example because a Linux host lacks the dependencies | [Check the host first](/docs/third-party/claude-desktop/code-sandbox#user-namespaces). Then install the [dependencies](https://code.claude.com/docs/en/sandbox-setup#set-up-linux-and-wsl2) on it and start a new session |
| Your organization's sandbox isn't running on `<host>`. Claude Code has no sandbox for that operating system | `unsupported` | The host runs Windows, for example | Use a macOS or Linux host |
| Your organization's sandbox policy isn't fully applied on `<host>`, so shell commands there may go beyond its limits | `overridden` | Claude Code managed settings on the host replace your policy, even when they don't mention the sandbox, or they turn the sandbox off or loosen it. Under `refuse`, entries in `sandbox.excludedCommands` are also a cause | In the host's managed settings, set `parentSettingsBehavior` to `"merge"` and remove `sandbox` values that conflict with your policy. If a policy helper supplies those settings, add your policy's sandbox settings to what the helper returns instead. For excluded commands, see [What refuse leaves out](#what-refuse-leaves-out) |
| No message | `unknown` | Claude Code gives no answer that Claude Desktop can read | In a session on that host, ask Claude to run the two commands under [Check that sandboxing works](https://code.claude.com/docs/en/sandbox-setup#confirm-commands-run-inside-the-sandbox) |

With Claude Desktop 3.6556.1 or later, a session shows either the `overridden` message or the [policy message](#policy-status-on-the-remote-host), and holds back the other until the first no longer applies. Your collector still receives the event of the check whose message is held back, and the **Sandbox** row of `/status` still shows the sandbox's state.

In Claude Desktop 20.24353.0 or later, a session on a host whose Claude Code managed settings turn the sandbox off shows none of these messages and no **Sandbox** row in `/status`. Your collector still receives the event, with `reason` set to `overridden`. Set `parentSettingsBehavior` to `"merge"` in the same settings. Without that value, those settings replace your whole policy, and the session can still show the [policy message](#policy-status-on-the-remote-host).

On a device that uses the local configuration file, these messages can name the sandbox `set in Setup` instead.

The status is Claude Code's own report, and Claude Desktop compares only part of it with your policy:

* **Folders**: Claude Desktop doesn't compare the folders that the sandbox allows with the folders in your policy.
* **Network hosts**: if the report lists the allowed network hosts and one from your policy is missing, Claude Desktop 3.6556.1 or later reports `overridden`. It doesn't check for network hosts that the remote host's own settings add.
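
The network comparison runs in one direction only. This sketch models it as a set difference. The function name and host names are hypothetical.

```python
from typing import Optional


def network_check(policy_hosts: set, reported_hosts: Optional[set]) -> Optional[str]:
    """Hypothetical model: return "overridden" if a policy host is missing."""
    if reported_hosts is None:
        return None  # the report lists no hosts, so nothing is compared
    return "overridden" if policy_hosts - reported_hosts else None


policy = {"git.example.com", "pkg.example.com"}
print(network_check(policy, {"git.example.com"}))             # overridden
print(network_check(policy, policy | {"extra.example.net"}))  # None
```

The second call shows the gap: a network host that the remote host's settings add goes unreported.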

### Check the sandbox in one session

Have the user open the session, wait until Claude has finished replying, and enter `/status` in the message box. This requires Claude Desktop 2.31226.0 or later. If your policy includes the sandbox, the **Sandbox** row of the **Session info** card shows one of these values:

| Value | Meaning or [`reason`](#sandbox-status-on-the-remote-host) |
| - | - |
| **On · Strict** | Claude Code reports the sandbox from your policy turned on and running |
| **Off · can't start** | `cannot_start` or `unsupported` |
| **Off** | `overridden`, and Claude Code reports no sandbox running |
| **On · not fully applied** | `overridden`, and Claude Code reports a sandbox that Claude Desktop can't match to your policy |
| **Couldn't check** | `unknown` |

If the row is missing, have the user send a message and enter `/status` again after Claude's reply.
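
To match the value that a user reads out with a [sandbox event in your collector](#sandbox-events-in-your-collector), you could encode the table as a lookup. This sketch assumes that each event is a flat dictionary with a Boolean `sandbox_on`. The names `ROW_MEANING` and `matches_row` are hypothetical.

```python
# Row value -> (possible reasons, required sandbox_on value or None for any).
ROW_MEANING = {
    "On · Strict": (set(), None),  # a passing check has no reason
    "Off · can't start": ({"cannot_start", "unsupported"}, None),
    "Off": ({"overridden"}, False),
    "On · not fully applied": ({"overridden"}, True),
    "Couldn't check": ({"unknown"}, None),
}


def matches_row(row: str, event: dict) -> bool:
    """Hypothetical helper: True if the event is consistent with the row value."""
    reasons, sandbox_on = ROW_MEANING[row]
    if event.get("reason") not in reasons:
        return False
    # Assumption: the event carries sandbox_on as a Boolean.
    return sandbox_on is None or event.get("sandbox_on") is sandbox_on


print(matches_row("Off", {"reason": "overridden", "sandbox_on": False}))  # True
print(matches_row("Off", {"reason": "overridden", "sandbox_on": True}))   # False
```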

### Sandbox from the host's managed settings

Where your policy has no sandbox, Claude Desktop 4.16336.0 or later reports when the host's managed settings turn on a sandbox that isn't running. Your policy has no sandbox if `allowedEgressHosts` contains `*` and `allowedWorkspaceFolders` is unset. For an unset `allowedEgressHosts`, see [Unset allowlist in Code sessions](/docs/third-party/claude-desktop/web-tools#unset-allowlist-in-code-sessions).
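
The condition on these two keys can be sketched as follows. It assumes that an unset key is absent from the configuration. The function name and sample values are hypothetical.

```python
from typing import Optional


def policy_has_no_sandbox(config: dict) -> Optional[bool]:
    """Hypothetical helper: None means the rules for an unset allowlist decide."""
    # Assumption: "unset" means that the key is absent.
    if "allowedEgressHosts" not in config:
        return None
    return "*" in config["allowedEgressHosts"] and "allowedWorkspaceFolders" not in config


print(policy_has_no_sandbox({"allowedEgressHosts": ["*"]}))                # True
print(policy_has_no_sandbox({"allowedEgressHosts": ["git.example.com"]}))  # False
print(policy_has_no_sandbox({}))                                           # None
```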

After such a report, the session continues and shell commands run outside the sandbox. To keep Claude Code from starting instead, set [`sandbox.failIfUnavailable`](https://code.claude.com/docs/en/sandbox-admin-config#enforce-sandboxing-with-managed-settings) to `true` in the host's managed settings.

* **What Claude Desktop reports**: it reports only `cannot_start` and `unsupported`, with the [same messages](#sandbox-status-on-the-remote-host), `/status` value, and event as for your policy's sandbox. The **Sandbox** row appears only after a report. Check a fix in a new session.
* **A host that has the dependencies**: it can still report `cannot_start`, for example on Ubuntu 24.04 without an [AppArmor profile for bubblewrap](https://code.claude.com/docs/en/sandbox-troubleshooting#add-an-apparmor-profile-for-bubblewrap).
* **No report**: don't take it as proof that the sandbox runs. To confirm, have the user ask Claude to run the two commands under [Check that sandboxing works](https://code.claude.com/docs/en/sandbox-setup#confirm-commands-run-inside-the-sandbox).
* **A locally configured device**: Claude Desktop skips this check unless device management, the Enterprise Admin Console, or a bootstrap server delivers the configuration. A profile of only [app-behavior keys](/docs/third-party/claude-desktop/mdm#update-keys-and-managed-precedence) doesn't count as delivering it.
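
Because installed dependencies don't guarantee a working sandbox, a rough probe on a Linux host could test both conditions. This sketch is not Claude Code's own check and doesn't replace the two confirmation commands. The list of programs (`bwrap` and `socat`) is an assumption to verify against the dependency page, and the function names are hypothetical.

```python
import shutil
import subprocess

# Assumption: verify this list against Claude Code's sandbox dependencies.
DEPENDENCIES = ("bwrap", "socat")


def missing_dependencies(which=shutil.which) -> list[str]:
    """Hypothetical helper: return the programs that aren't on PATH."""
    return [name for name in DEPENDENCIES if which(name) is None]


def bubblewrap_starts() -> bool:
    """Hypothetical helper: run `true` under bubblewrap with a read-only root."""
    if shutil.which("bwrap") is None:
        return False
    result = subprocess.run(
        ["bwrap", "--ro-bind", "/", "/", "true"], capture_output=True
    )
    return result.returncode == 0


if __name__ == "__main__":
    print("missing:", missing_dependencies())
    print("bubblewrap starts:", bubblewrap_starts())
```

Run it as the SSH user. If nothing is missing but bubblewrap doesn't start, look at the host's restrictions, such as AppArmor.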

## Refuse sessions on a host without a working sandbox

To stop Code sessions over SSH on a host where the [sandbox](/docs/third-party/claude-desktop/code-sandbox) from your policy can't start, set [`sshHostSandboxUnavailable`](/docs/third-party/claude-desktop/configuration#sshhostsandboxunavailable) to `refuse` in Claude Desktop's configuration. With the key unset or set to `warn`, such sessions run with a [warning](#sandbox-status-on-the-remote-host), and shell commands can run outside the sandbox.

1. Update your devices first. The [configuration changelog](/docs/third-party/claude-desktop/configuration-changelog) gives the versions. Earlier versions of Claude Desktop run sessions as under `warn`, and on Windows and Linux a profile with the key [can turn off their other settings](/docs/third-party/claude-desktop/mdm#keys-that-an-earlier-version-does-not-recognize).
2. If a Claude apps gateway delivers your configuration, update it too. An older gateway doesn't start when the key is set.
3. Set the key. Write `refuse` or `warn` in lower case, because any other value that isn't empty, such as `Warn`, counts as `refuse`.
   * **If a bootstrap server or the Enterprise Admin Console delivers your configuration**: set the key there, because Claude Desktop drops a device management profile's value.
   * **Otherwise**: add the key to a profile that holds your whole configuration, because a profile that sets it replaces the local configuration. A device's first profile also [changes other behaviors](/docs/third-party/claude-desktop/mdm#what-a-profile-or-policy-changes-on-a-device).

Expect Claude Desktop to ask users to restart it after the key changes, even users who don't use SSH.
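
The way a value maps to a behavior can be sketched as follows. The function name is hypothetical, and treating an empty value like an unset key is an assumption.

```python
from typing import Optional


def effective_mode(value: Optional[str]) -> str:
    """Hypothetical model of how sshHostSandboxUnavailable is read."""
    # Assumption: an empty value behaves like an unset key.
    if not value or value == "warn":
        return "warn"
    # Any other value, including a typo or different case, counts as refuse.
    return "refuse"


print(effective_mode(None))    # warn
print(effective_mode("warn"))  # warn
print(effective_mode("Warn"))  # refuse
```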

### What refuse does on a host

Claude Code on the host checks the sandbox each time it starts for a session, and exits if the sandbox isn't available. The session shows the card [A required sandbox isn't available](/docs/third-party/claude-desktop/ssh-troubleshooting#a-required-sandbox-isn%E2%80%99t-available).

* **Windows hosts**: Claude Code reports no sandbox there, so sessions don't start, apart from the [cases where sessions still run](#where-sessions-still-run-under-refuse).
* **Sessions that are already running**: they continue until their next start. A resumed session, a scheduled run, and a side chat each count as a start.

### Where sessions still run under refuse

Check your policy, devices, and hosts for these cases:

* **Your configuration asks for no sandbox**: this is the case where [`allowedEgressHosts`](/docs/third-party/claude-desktop/configuration#allowedegresshosts) contains `*` and [`allowedWorkspaceFolders`](/docs/third-party/claude-desktop/configuration#allowedworkspacefolders) is unset. On a device whose only configuration is the local configuration file, [an unset `allowedEgressHosts` doesn't turn on the sandbox by itself](/docs/third-party/claude-desktop/web-tools#unset-allowlist-in-code-sessions) either. Both keys reach well beyond SSH, so read their entries before you change them.

* **The device [moves to an admin console organization](/docs/third-party/claude-desktop/ssh-access#devices-that-move-to-an-admin-console-organization)**: `refuse` from the device's profile, or from the profile's bootstrap server, then doesn't apply.

* **Claude Code managed settings on the host replace your policy**: they do so unless `parentSettingsBehavior` there is `"merge"`, and settings from a policy helper do so either way. `refuse` then applies only if settings on the host turn a sandbox on.

* **Server-managed or gateway settings replace your policy**: they can do so on every host, even one that has no managed settings or whose managed settings set `"merge"`. For when each one replaces your policy, see [Server-managed settings with the Claude API](/docs/third-party/claude-desktop/code#server-managed-settings-with-the-claude-api) and [Code settings from a Claude apps gateway](/docs/third-party/claude-desktop/code#code-settings-from-a-claude-apps-gateway).

* **Managed settings loosen the sandbox**: even under `"merge"`, values in the host's managed settings, the server-managed settings, or a gateway's `code` settings take priority over your policy's values. Examples are `sandbox.enabled` or `sandbox.failIfUnavailable` set to `false`.

* **A launcher on the host locates Claude Code itself**: with [`claudeCodeProcessWrapperEnabled`](/docs/third-party/claude-desktop/configuration#claudecodeprocesswrapperenabled) on, a session through such a launcher gets no sandbox settings from your policy, whatever `parentSettingsBehavior` says.

  `refuse` does apply through a launcher that the host's managed settings name in `processWrapper`, where those settings set `"merge"`, no server-managed or gateway settings apply, and the launcher passes its arguments on.

* **The sandbox passes the check and fails later**: the session starts with no card, and each shell command that would run in the sandbox fails or is refused. Have the host's administrator repair the sandbox.
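
You can check some of these cases against a copy of the host's managed settings. This sketch covers only a replaced policy and the two loosening values named above, so an empty result doesn't show that `refuse` applies. It assumes that `sandbox.*` keys are nested inside a `sandbox` object and that a top-level `policyHelper` key signals a policy helper. The function name and sample settings are hypothetical.

```python
import json


def refuse_gaps(settings: dict) -> list[str]:
    """Hypothetical helper: list values that can keep `refuse` from applying."""
    gaps = []
    if settings.get("parentSettingsBehavior") != "merge":
        gaps.append("replaces your policy")
    # Assumption: a policyHelper key means that a helper supplies the settings.
    if "policyHelper" in settings:
        gaps.append("policy helper replaces your policy")
    sandbox = settings.get("sandbox", {})  # assumption: nested keys
    for key in ("enabled", "failIfUnavailable"):
        if sandbox.get(key) is False:
            gaps.append(f"sandbox.{key} is false")
    return gaps


sample = json.loads(
    '{"parentSettingsBehavior": "merge", "sandbox": {"failIfUnavailable": false}}'
)
print(refuse_gaps(sample))  # ['sandbox.failIfUnavailable is false']
```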

To find sessions that started under `refuse` and run without a confirmed sandbox, look for `refuse_set` on the [sandbox event in your collector](#sandbox-events-in-your-collector).

### Require the sandbox where managed settings apply

These changes to Claude Code's managed settings reach beyond SSH remote sessions, so check what else each one applies to:

* **Merge your policy**: where Claude Code's managed settings replace your policy, set [`parentSettingsBehavior`](/docs/third-party/claude-desktop/code#interaction-with-claude-code%E2%80%99s-own-managed-settings) to `"merge"` in them. `"merge"` applies to every application that starts Claude Code under those settings, Claude Desktop's local Code sessions included, and [lets that application's allow rules and sandbox allowlists apply](https://code.claude.com/docs/en/managed-settings#let-an-embedding-host-add-policy).

  If the same settings set `sandbox.failIfUnavailable` to `true`, the sessions for which your policy asks for a sandbox then [don't start on Windows](https://code.claude.com/docs/en/sandbox-admin-config#plan-for-native-windows), or on any machine where the sandbox can't start.

* **Require a sandbox in Claude Code's own policy**: follow [Deploy a Bash sandboxing policy](https://code.claude.com/docs/en/sandbox-admin-config#enforce-sandboxing-with-managed-settings) and [How Claude Code combines managed sources](https://code.claude.com/docs/en/managed-settings#how-claude-code-combines-managed-sources). This is the only way to require a sandbox for a session through a launcher that locates Claude Code itself.

  That policy applies to every Claude Code that reads it, including Claude Code in a terminal. Settings that you create for it replace your Claude Desktop policy too, unless they set `"merge"`.

To keep Claude Code from starting on a host whose operating system has no sandbox or that lacks a dependency, set `sandbox.failIfUnavailable` to `true` and `parentSettingsBehavior` to `"merge"` in the host's Claude Code managed settings. The requirement then applies together with your policy, where no server-managed or gateway settings apply.
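
A minimal sketch that adds both values to existing settings and keeps the other keys. It assumes that `failIfUnavailable` is nested inside a `sandbox` object, and the function name is hypothetical.

```python
import json


def require_sandbox(settings: dict) -> dict:
    """Hypothetical helper: return a copy with both values set."""
    updated = dict(settings)
    updated["parentSettingsBehavior"] = "merge"
    # Assumption: nested key. Other sandbox values are kept as they are.
    updated["sandbox"] = {**settings.get("sandbox", {}), "failIfUnavailable": True}
    return updated


print(json.dumps(require_sandbox({})))
# {"parentSettingsBehavior": "merge", "sandbox": {"failIfUnavailable": true}}
```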

> [!WARNING]
>
> When a sandbox that didn't run before starts, [`sandbox.autoAllowBashIfSandboxed`](https://code.claude.com/docs/en/settings-reference#sandbox-autoallowbashifsandboxed) takes effect if a user's, a project's, or a local settings file on the host sets it to `true`. Outside Auto mode, sandboxed Bash commands then run without a prompt, even if an ask rule covers all of Bash.
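
Before you turn a sandbox on, you could look for that value on the host. This sketch finds explicit `true` values only. The project and local file names and the nested key are assumptions, and the function name and project path are hypothetical.

```python
import json
from pathlib import Path


def files_with_auto_allow(paths: list[Path]) -> list[Path]:
    """Hypothetical helper: return the files that set the key to true."""
    found = []
    for path in paths:
        if not path.is_file():
            continue
        settings = json.loads(path.read_text(encoding="utf-8"))
        # Assumption: the key is nested inside a "sandbox" object.
        if settings.get("sandbox", {}).get("autoAllowBashIfSandboxed") is True:
            found.append(path)
    return found


project = Path("/srv/repos/example")  # hypothetical project
candidates = [
    Path.home() / ".claude" / "settings.json",
    project / ".claude" / "settings.json",        # assumed project file
    project / ".claude" / "settings.local.json",  # assumed local file
]
print(files_with_auto_allow(candidates))
```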

### What refuse leaves out

Don't count on `refuse` to keep everything on the host inside the sandbox:

* **A refused host**: Claude Desktop still connects to it and installs Claude Code there, and MCP servers and `SessionStart` hooks can run before Claude Code exits.
* **Other programs**: MCP servers on the host, hooks, `!` commands, and the session's terminal (including commands that Claude runs there) run outside the sandbox.
* **The SSH account and repositories**: `refuse` doesn't protect against the SSH user, or against settings in that account or in a repository.
* **Excluded commands**: the sandbox doesn't cover commands listed in Claude Code's `sandbox.excludedCommands`. Under `refuse`, Claude Desktop shows the [`overridden`](#sandbox-status-on-the-remote-host) warning where Claude Code reports such commands, and the session continues.

  To clear the warning, remove the entries from the SSH user's `~/.claude/settings.json` on the host, and from the Claude Code managed settings that apply there. Setting `parentSettingsBehavior` to `"merge"` doesn't clear it.
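
Because excluded commands can come from more than one source, a sketch like this one could list where they are set. It assumes that `excludedCommands` is a list nested inside a `sandbox` object. The function name, source labels, and sample command are hypothetical.

```python
def excluded_commands(sources: dict) -> dict:
    """Hypothetical helper: map each source label to its excluded commands."""
    found = {}
    for label, settings in sources.items():
        # Assumption: a list nested inside a "sandbox" object.
        commands = settings.get("sandbox", {}).get("excludedCommands", [])
        if commands:
            found[label] = commands
    return found


sources = {
    "user": {"sandbox": {"excludedCommands": ["example-tool"]}},
    "managed": {"parentSettingsBehavior": "merge"},
}
print(excluded_commands(sources))  # {'user': ['example-tool']}
```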

## Policy status on the remote host

Claude Desktop 3.6556.1 or later asks Claude Code on the host which permission rules apply there. The check fails in either of these cases:

* Claude Code lists none of the deny and ask rules sent with your policy as managed policy.
* Claude Code reports that it left out your policy, and [a limit from your policy is missing](/docs/third-party/claude-desktop/code-policy-status#how-claude-desktop-reports-a-replaced-policy) from the managed settings that Claude Code applies instead.

After a failed check, [your collector can receive an event](#policy-events-in-your-collector). The session continues and shows this message, unless it already shows the sandbox's [`overridden` message](#sandbox-status-on-the-remote-host):

```text theme={null}
Your organization's policy isn't fully applied on <host>. Ask your admin or whoever manages that machine to check its Claude Code managed settings. Setting "parentSettingsBehavior": "merge" there usually fixes this, unless it's already set.
```

If Claude Code says which settings it applies, the message also names the missing limits.

On a device that uses the local configuration file, the message can start with `The policy set in Setup` instead.

To fix the host, set `parentSettingsBehavior` to `"merge"` in its Claude Code managed settings, which otherwise replace your policy. If a [`policyHelper`](https://code.claude.com/docs/en/settings-reference#policyhelper) supplies those settings, [add the missing limits to what the helper returns](/docs/third-party/claude-desktop/code-policy-status#apply-your-policy-on-the-device) instead. Once the check passes, a session that still shows the message adds "Your organization's policy applies on `<host>` again."

Settings that produce deny and ask rules include:

* [`builtinToolPolicy`](/docs/third-party/claude-desktop/configuration#builtintoolpolicy) entries other than `allow`
* Scoped [`disabledBuiltinTools`](/docs/third-party/claude-desktop/configuration#disabledbuiltintools) entries such as `Bash(curl *)`
* [Read-only folders](#read-only-folders-on-the-remote-host)
* A managed MCP server's `toolPolicy` entries set to `blocked` or `ask`
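
To estimate whether your policy sends any rule for the check to look for, you could test the four sources above. The list isn't exhaustive, so treat a `False` result as a hint. The function and its flattened inputs are hypothetical and don't mirror the configuration schema, and detecting a scoped entry by its parenthesis is an assumption.

```python
def has_deny_or_ask_rules(
    builtin_policies: list[str],   # values from builtinToolPolicy
    disabled_tools: list[str],     # entries from disabledBuiltinTools
    folder_modes: list[str],       # mode values from allowedWorkspaceFolders
    mcp_tool_policies: list[str],  # toolPolicy values of managed MCP servers
) -> bool:
    """Hypothetical helper: True if any listed source produces a rule."""
    return (
        any(value != "allow" for value in builtin_policies)
        # Assumption: a scoped entry contains a parenthesis, as in Bash(curl *).
        or any("(" in entry for entry in disabled_tools)
        or "ro" in folder_modes
        or any(value in ("blocked", "ask") for value in mcp_tool_policies)
    )


print(has_deny_or_ask_rules(["allow"], ["Bash(curl *)"], [], []))  # True
print(has_deny_or_ask_rules(["allow"], [], [], []))                # False
```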

### Limits of the policy check

The result is Claude Code's own report from the host, not proof, and a failed check blocks nothing. The absence of the message and its [collector event](#policy-events-in-your-collector) doesn't show that a host applies your policy:

* The check passes as soon as Claude Code lists one sent rule as managed policy, even if the host's own managed settings supply that rule or replace other parts of your policy.
* If your policy has no deny or ask rule, you get no message or event unless Claude Code itself reports that it left the policy out.
* If the host's Claude Code version doesn't report its permission rules, you get no message or event.
* After Claude Desktop restarts, a session doesn't show the message again until Claude Code has answered again.
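
The first three limits can be sketched as a set intersection. This simplified model leaves out the case where Claude Code reports that it left out your policy. The function name and the `Bash(wget *)` rule are hypothetical.

```python
from typing import Optional


def rules_check_fails(sent: set, listed_as_managed: Optional[set]) -> bool:
    """Hypothetical model: fail only if none of the sent rules is listed."""
    if not sent or listed_as_managed is None:
        return False  # no rules to compare, or the host doesn't report them
    return sent.isdisjoint(listed_as_managed)


sent = {"Bash(curl *)", "Bash(wget *)"}
print(rules_check_fails(sent, set()))             # True
print(rules_check_fails(sent, {"Bash(curl *)"}))  # False, though one rule is missing
```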

## Monitor failed checks in your collector

With [`otlpEndpoint`](/docs/third-party/claude-desktop/configuration#otlpendpoint) set, your collector receives events for failed sandbox and policy checks under the `service.name` value `claude-desktop`, unless [`otlpDesktopLogLevel`](/docs/third-party/claude-desktop/configuration#otlpdesktoploglevel) is `off`.

Both events carry `session_id`, Claude Desktop's ID for the session. Count distinct IDs, because a session can send an event more than once. The events don't name the host, so identify the user from the [user attribution](/docs/third-party/claude-desktop/telemetry-export#user-attribution) attributes and ask them which host the session ran on.

### Sandbox events in your collector

A failed [sandbox check](#sandbox-status-on-the-remote-host) sends `desktop_ssh_sandbox_check_failed` with these attributes:

* **`reason`**: `cannot_start`, `unsupported`, `overridden`, or `unknown`
* **`sandbox_on`**: `false` when Claude Code reports no sandbox running, `true` when it reports one that Claude Desktop can't match to your policy, and absent when Claude Code doesn't say
* **`backend_kind`**: `ssh`
* **`refuse_set`**: `true` when Claude Desktop sent the [`refuse`](#refuse-sessions-on-a-host-without-a-working-sandbox) requirement with the session's start. It is absent otherwise, including for a session through a launcher that locates Claude Code and for a process that started before you set the key.

A sandbox that passes the check and fails later sends no event, and neither does a refused start, so a missing event is no proof that the sandbox runs.
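
A minimal sketch that counts distinct sessions that started under `refuse` and run without a confirmed sandbox. It assumes that your collector exports flat records with the event name in a `name` field and a Boolean `refuse_set`. The function name and sample records are hypothetical.

```python
from collections import defaultdict


def unconfirmed_under_refuse(events: list[dict]) -> dict:
    """Hypothetical helper: count distinct sessions per reason."""
    sessions = defaultdict(set)
    for event in events:
        # Assumption: the export format uses "name" and a Boolean refuse_set.
        if (
            event.get("name") == "desktop_ssh_sandbox_check_failed"
            and event.get("refuse_set") is True
        ):
            # A set counts a session once, even if it sent the event twice.
            sessions[event["reason"]].add(event["session_id"])
    return {reason: len(ids) for reason, ids in sessions.items()}


name = "desktop_ssh_sandbox_check_failed"
events = [
    {"name": name, "session_id": "a", "reason": "overridden", "refuse_set": True},
    {"name": name, "session_id": "a", "reason": "overridden", "refuse_set": True},
    {"name": name, "session_id": "b", "reason": "cannot_start"},
]
print(unconfirmed_under_refuse(events))  # {'overridden': 1}
```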

### Policy events in your collector

A failed [policy check](#policy-status-on-the-remote-host) sends `desktop_ssh_policy_check_failed` with these attributes:

* **`reason`**: `rules` when Claude Code lists none of the sent rules as managed policy, or `claude_code` when Claude Code itself reports that it left out your policy
* **`backend_kind`**: `ssh`, or `wsl` for [a Code session in WSL](/docs/third-party/claude-desktop/code-policy-status#policy-status-on-the-device)

No event marks the recovery.
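
Without a recovery event, the collector can tell you only when a session last failed the check. This sketch keeps the latest failure for each SSH session. It assumes flat records with `name` and `time` fields, where `time` is an ISO 8601 UTC string in one fixed format. The function name and sample records are hypothetical.

```python
def latest_policy_failures(events: list[dict]) -> dict:
    """Hypothetical helper: map session_id to its latest (time, reason)."""
    latest = {}
    for event in events:
        if event.get("name") != "desktop_ssh_policy_check_failed":
            continue
        if event.get("backend_kind") != "ssh":
            continue  # skip WSL sessions
        # Assumption: same-format UTC timestamps, which sort correctly as text.
        entry = (event["time"], event["reason"])
        session = event["session_id"]
        if session not in latest or entry[0] > latest[session][0]:
            latest[session] = entry
    return latest


name = "desktop_ssh_policy_check_failed"
events = [
    {"name": name, "session_id": "a", "backend_kind": "ssh",
     "reason": "rules", "time": "2025-01-01T09:00:00Z"},
    {"name": name, "session_id": "a", "backend_kind": "ssh",
     "reason": "claude_code", "time": "2025-01-01T10:00:00Z"},
    {"name": name, "session_id": "b", "backend_kind": "wsl",
     "reason": "rules", "time": "2025-01-01T11:00:00Z"},
]
print(latest_policy_failures(events))  # {'a': ('2025-01-01T10:00:00Z', 'claude_code')}
```

An old timestamp doesn't show that the host is fixed, so follow up on the host itself.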