# SSH remote sessions in Claude Desktop on 3P
Source: https://claude.com/docs/third-party/claude-desktop/ssh-remote-sessions

Turn on SSH remote sessions, choose the hosts that users can reach, and check that your credential works there

An SSH remote session is a [Code](/docs/third-party/claude-desktop/code) session whose Claude Code engine runs on another machine that the user reaches over SSH. The session's interface stays in Claude Desktop on the user's device. Users can work on code that lives on a development server, a build box, or a cloud workstation without copying it to their device.

![Diagram of an SSH remote session. Claude Desktop on the user's device shows the session and connects to the host over SSH. On the host, the Claude Code engine edits files, runs commands, and sends model requests to your inference endpoint.](https://mintcdn.com/claude-ai/lrRelWSjnYHc8Xfh/images/third-party/diagrams/ssh-remote-session.svg?fit=max&auto=format&n=lrRelWSjnYHc8Xfh&q=85&s=5065ecf7eac01edb9ce72862ec7cecb8)

> [!NOTE]
>
> SSH remote sessions in Claude Desktop on 3P require Claude Desktop 1.40609.0 or later.

## Enable SSH remote sessions

In Claude Desktop on third-party (3P), SSH remote sessions are off until you allow hosts. They start off because enabling them sends your inference credential to the hosts that users connect to, unless the credential is a kind that stays on the device.

**1. Check your inference credential**

Confirm that your credential kind [works on a remote host](#inference-credentials-on-the-remote-host), and review who on the host can get the credential.

**2. Prepare hosts and devices**

Check each host against the [host requirements](/docs/third-party/claude-desktop/ssh-hosts#host-requirements), which include its own network route to your inference endpoint. Devices need the [OpenSSH client](/docs/third-party/claude-desktop/ssh-clients), and Windows devices have [further requirements](/docs/third-party/claude-desktop/ssh-windows).

**3. Allow the hosts**

Set [`sshHostAllowlist`](/docs/third-party/claude-desktop/configuration#sshhostallowlist) in your managed configuration, and list only hosts that you trust (see [Allowlist values](#allowlist-values)). The key appears in the **Code surface** section of the [in-app configuration window](/docs/third-party/claude-desktop/in-app-configuration) while Code is enabled.

For example, this key in [Claude Desktop's Linux configuration file](/docs/third-party/claude-desktop/configuration-format#the-linux-configuration-file), alongside your other settings, turns the feature on for one domain:

```json /etc/claude-desktop/managed-settings.json
{
  "sshHostAllowlist": ["*.dev.example.com"]
}
```

In a `.mobileconfig` or registry policy, write the array as a JSON string as described under [Value types](/docs/third-party/claude-desktop/configuration-format#value-types). In a [bootstrap](/docs/third-party/claude-desktop/bootstrap) response, the key sits inside the `codeSurface` object.
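
The same allowlist takes a different shape in each delivery format. This minimal sketch prints the three shapes side by side. It assumes that `codeSurface` sits at the top level of the bootstrap response and that the value there stays a native array; it omits every other setting.

```python
import json

# The entry from the Linux configuration file example.
allowlist = ["*.dev.example.com"]

# Linux configuration file: a native JSON array under a top-level key.
linux_file = json.dumps({"sshHostAllowlist": allowlist})

# .mobileconfig or registry policy: the value is a string that holds the array.
policy_value = json.dumps(allowlist)

# Bootstrap response: the key is nested inside codeSurface.
# Assumption: codeSurface is top-level and the value is a native array.
bootstrap = json.dumps({"codeSurface": {"sshHostAllowlist": allowlist}})

print(linux_file)    # {"sshHostAllowlist": ["*.dev.example.com"]}
print(policy_value)  # ["*.dev.example.com"]
print(bootstrap)     # {"codeSurface": {"sshHostAllowlist": ["*.dev.example.com"]}}
```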

**4. Start a session**

Quit and reopen Claude Desktop on a device that has the new configuration. In Code, open the environment picker and select an SSH host, or add one by entering its address, port, and identity file. If the session doesn't start, see [Troubleshoot SSH remote sessions](/docs/third-party/claude-desktop/ssh-troubleshooting).

### Allowlist values

The value of `sshHostAllowlist` decides which hosts users can connect to.

| Value | Behavior |
| - | - |
| Unset | Off, unless a Claude Code managed-settings `sshHostAllowlist` on the device allows hosts (see [Interaction with Claude Code managed settings](/docs/third-party/claude-desktop/ssh-access#interaction-with-claude-code-managed-settings-on-the-device)) |
| `[]` | Off. When an administrator delivers it, `[]` also overrides a Claude Code managed-settings allowlist on the device |
| `["*"]` | Users can connect to any host |
| `["build01.corp.example.com", "*.dev.example.com"]` | Users can connect only to hosts that match an entry |

While SSH remote sessions are off, the environment picker offers no SSH host, and any attempt to connect to a saved host is refused.
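
An unset key and an empty array behave differently. This sketch models that difference for a value that an administrator delivers. The function name is hypothetical, and it covers only those two cases.

```python
def allowlist_in_effect(desktop_value, claude_code_value):
    """Hypothetical helper. None means the key is unset in that source."""
    if desktop_value is None:
        # Unset: only a Claude Code managed-settings allowlist can allow hosts.
        return list(claude_code_value or [])
    if desktop_value == []:
        # An administrator-delivered [] overrides the Claude Code allowlist.
        return []
    raise ValueError("this sketch covers only an unset key and []")


print(allowlist_in_effect(None, None))                   # []
print(allowlist_in_effect(None, ["*.dev.example.com"]))  # ['*.dev.example.com']
print(allowlist_in_effect([], ["*.dev.example.com"]))    # []
```

An empty result means that SSH remote sessions are off.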

Apart from `*`, which matches any host, each entry is an exact hostname, an IP address, or a `*.` wildcard.

* `*.dev.example.com` matches `dev.example.com` and any subdomain of it at any depth.
* Matching is case-insensitive and ignores a `user@` prefix.
* Entries do not restrict the port.
* A value that is not an array of strings counts as `[]`.
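
These rules can be sketched as a small matcher, which you can use to try entries before you deploy them. It isn't Claude Desktop's implementation. The function name is hypothetical, and it assumes that the port is supplied separately.

```python
def host_allowed(host, allowlist):
    """Hypothetical matcher. Assumption: host carries no port."""
    # A value that is not an array of strings counts as [].
    if not isinstance(allowlist, list) or not all(isinstance(e, str) for e in allowlist):
        return False

    # Ignore a user@ prefix and ignore case.
    name = host.rsplit("@", 1)[-1].lower()

    for entry in (e.lower() for e in allowlist):
        if entry == "*":
            return True
        if entry.startswith("*."):
            base = entry[2:]
            # Match the base domain itself and subdomains at any depth.
            if name == base or name.endswith("." + base):
                return True
        elif name == entry:
            return True
    return False


entries = ["build01.corp.example.com", "*.dev.example.com"]
print(host_allowed("alice@A.B.Dev.example.com", entries))  # True
print(host_allowed("dev.example.com", entries))            # True
print(host_allowed("mydev.example.com", entries))          # False
```

The suffix check includes the leading dot, so `mydev.example.com` doesn't match `*.dev.example.com`.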

Claude Desktop matches entries against the `HostName` that the device's `~/.ssh/config` gives for the host the user entered. If the configuration has no entry for that host or can't be evaluated, Claude Desktop matches against the entered host itself. In the allowlist, enter the hostnames that aliases resolve to, not the aliases.
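
To find the hostname that an alias resolves to, you can ask OpenSSH with `ssh -G`, which prints the evaluated configuration without connecting. This sketch needs the OpenSSH client on the device's `PATH`. The function names and the `build` alias are hypothetical.

```python
import subprocess


def hostname_from(ssh_g_output, entered):
    """Return the hostname value from `ssh -G` output, or the entered host."""
    for line in ssh_g_output.splitlines():
        key, _, value = line.partition(" ")
        if key == "hostname":
            return value.strip()
    return entered


def resolved_hostname(entered):
    """Hypothetical helper."""
    try:
        result = subprocess.run(
            ["ssh", "-G", entered],
            capture_output=True, text=True, check=True, timeout=10,
        )
    except (OSError, subprocess.SubprocessError):
        # The configuration can't be evaluated: fall back to the entered host.
        return entered
    return hostname_from(result.stdout, entered)


# Hypothetical output for an alias named "build".
sample = "user alice\nhostname build01.corp.example.com\nport 22\n"
print(hostname_from(sample, "build"))  # build01.corp.example.com
```

Call `resolved_hostname` with each alias that users rely on, and add the returned names to the allowlist.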

A session's [jump hosts](/docs/third-party/claude-desktop/ssh-access#jump-hosts-and-the-allowlist) must match an entry too. The allowlist limits which hosts Claude Desktop connects to. It doesn't limit what the device can reach over SSH from a terminal. To limit that, or wherever you need a hard boundary, use network controls.

Before you remove or replace an entry, see [Change the allowlist](/docs/third-party/claude-desktop/ssh-access#change-the-allowlist).

## Inference credentials on the remote host

> [!WARNING]
>
> In `sshHostAllowlist`, list only hosts that you trust. When Claude Desktop passes a credential, Claude Code on the SSH host holds your organization's inference credential for as long as that process runs, including while Claude Desktop is closed.
>
> The same user account on the host, or a root user, can get the credential, so prefer one that expires (single sign-on, or a credential helper that issues short-lived tokens) over a long-lived key. When users [sign in on the host with AWS or Google](#sign-in-on-the-host-with-aws-or-google), the engine uses credentials that are kept on the host, including while Claude Desktop is closed, and the same accounts can get those credentials.

Which credential kinds work on a remote host depends on the provider:

| Provider | Works on a remote host | Refused at session start |
| - | - | - |
| [LLM gateway](/docs/third-party/claude-desktop/gateway) | Static API key, single sign-on, credential helper | |
| [Claude API](/docs/third-party/claude-desktop/claude-api) | Static API key, Sign in with Claude Console, credential helper | |
| [Microsoft Foundry](/docs/third-party/claude-desktop/foundry) | API key, in-app Entra ID sign-in, credential helper | |
| [Amazon Bedrock](/docs/third-party/claude-desktop/bedrock) | Bearer token, identity provider sign-in, credential helper. On a Linux or macOS host, [with a sign-in on the host](#sign-in-on-the-host-with-aws-or-google): in-app AWS sign-in (IAM Identity Center), [named profile](/docs/third-party/claude-desktop/ssh-bedrock#amazon-bedrock-with-a-named-profile) | In-app AWS sign-in or named profile on a Windows host; named profile with `inferenceBedrockAwsDir` not below the user's home directory, or with no `inferenceBedrockProfile` where the folder is `~/.aws` |
| [Amazon Bedrock Mantle](/docs/third-party/claude-desktop/mantle) | Bearer token, credential helper | |
| [Claude Platform on AWS](/docs/third-party/claude-desktop/claude-platform-on-aws) | API key, credential helper. On a Linux or macOS host, [with a sign-in on the host](#sign-in-on-the-host-with-aws-or-google): AWS sign-in (IAM Identity Center), AWS profile | The same as for Amazon Bedrock |
| [Google Cloud's Agent Platform](/docs/third-party/claude-desktop/vertex) | In-app Workforce Identity sign-in, credential helper. On a Linux or macOS host, [with a sign-in on the host](#sign-in-on-the-host-with-aws-or-google): in-app Google sign-in, credentials file, gcloud sign-in | In-app Google sign-in, credentials file, or gcloud sign-in on a Windows host; credentials file that isn't below the user's home directory on the device |
| [Claude Models on Google Cloud (Anthropic managed)](/docs/third-party/claude-desktop/google-cloud-anthropic-managed) | Credential helper, in-app Google sign-in with **Google OAuth scopes** empty or no wider than the default. On a Linux or macOS host, [with a sign-in on the host](#sign-in-on-the-host-with-aws-or-google): in-app Google sign-in with wider scopes, credentials file, gcloud sign-in | In-app Google sign-in with wider scopes, credentials file, or gcloud sign-in on a Windows host; credentials file that isn't below the user's home directory on the device |

In versions earlier than Claude Desktop 20.12914.0, an Amazon Bedrock named profile is the only sign-in on the host that works, and in-app Google sign-in is refused.

When the configured credential is a refused kind, the session fails at session start unless a [launcher](/docs/third-party/claude-desktop/code-launcher) starts Claude Code. See [SSH sessions can't use your model provider settings](/docs/third-party/claude-desktop/ssh-troubleshooting#ssh-sessions-can%E2%80%99t-use-your-model-provider-settings).
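
Several refusals depend on whether a path, such as `inferenceBedrockAwsDir` or a Google credentials file, is below the user's home directory. This sketch shows one way to check a configured path in advance. It assumes absolute POSIX paths and doesn't resolve symbolic links; the function name and paths are hypothetical.

```python
import posixpath
from pathlib import PurePosixPath


def is_below_home(path, home):
    """Hypothetical check. Assumption: absolute POSIX paths, no symlinks."""
    # Collapse ".." segments so that a path can't step out of the home directory.
    candidate = PurePosixPath(posixpath.normpath(path))
    # A path is below home when home is one of its parent directories.
    return PurePosixPath(posixpath.normpath(home)) in candidate.parents


# Hypothetical paths.
print(is_below_home("/home/alice/.config/creds.json", "/home/alice"))  # True
print(is_below_home("/opt/shared/creds.json", "/home/alice"))          # False
print(is_below_home("/home/alice/../bob/creds.json", "/home/alice"))   # False
```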

The host needs its own network route to the inference endpoint and must trust the endpoint's certificate. Claude Desktop passes the endpoint address to the remote engine but not the device's proxy settings, CA certificates, or the `AWS_*` and `GOOGLE_*` variables in the user's shell. A gateway at `localhost` on the device is refused for remote sessions.
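
To test the route and the certificate, you can run a TLS handshake from the host. This sketch connects directly, without a proxy, and verifies the certificate against Python's default trust store. The function name is hypothetical.

```python
import socket
import ssl
from urllib.parse import urlsplit


def check_endpoint(url, timeout=5.0):
    """Hypothetical check to run on the SSH host. Uses no proxy."""
    parts = urlsplit(url)
    host, port = parts.hostname, parts.port or 443
    if host == "localhost":
        return "refused: a localhost gateway doesn't work for remote sessions"

    # Uses Python's default CA store.
    context = ssl.create_default_context()
    try:
        with socket.create_connection((host, port), timeout=timeout) as sock:
            # wrap_socket performs the handshake and verifies the certificate.
            with context.wrap_socket(sock, server_hostname=host):
                return "ok"
    except ssl.SSLCertVerificationError as error:
        return f"certificate not trusted: {error.verify_message}"
    except OSError as error:
        # Covers DNS failures, refused connections, timeouts, and other TLS errors.
        return f"no connection: {error}"
```

Call `check_endpoint` on the host with your inference endpoint's URL.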

If a Linux host reaches the endpoint only through a proxy, name the proxy in one of these places:

* **Claude Code's settings on the host**: set `HTTPS_PROXY` under `env` in the SSH user's `~/.claude/settings.json` or in the host's managed settings, not in a project's settings, as described under [Network configuration](https://code.claude.com/docs/en/network-config). If this is the first time the host has managed settings, also set `parentSettingsBehavior` to `"merge"` in them. Otherwise, they [replace the policy that Claude Desktop supplies](/docs/third-party/claude-desktop/ssh-policy#managed-configuration-on-the-remote-host) for sessions on the host.
* **The SSH user's login shell**, for example in `/etc/profile.d`: Claude Desktop 20.3155.0 or later uses the login shell's proxy and certificate variables, but only after a first failure. After a message fails because Claude Code on the host can't connect, the user sends another message, and Claude Code then starts with these variables. To avoid the failed message, use Claude Code's settings instead. Claude Desktop doesn't use these variables if Claude Code managed settings, on the device or on the host, set a proxy or certificate variable.
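
For the settings option, this minimal sketch builds the JSON for both locations and keeps any `env` values that already exist. The proxy address, the existing variable, and the function name are hypothetical, and the sketch assumes that `parentSettingsBehavior` is a top-level key.

```python
import json

PROXY = "http://proxy.corp.example.com:3128"  # hypothetical proxy address


def with_proxy(settings, proxy_url):
    """Hypothetical helper: return a copy of settings with HTTPS_PROXY under env."""
    merged = dict(settings)
    # Keep existing env entries and add or replace HTTPS_PROXY.
    merged["env"] = {**settings.get("env", {}), "HTTPS_PROXY": proxy_url}
    return merged


# For the SSH user's ~/.claude/settings.json (EXISTING_VAR is hypothetical).
user_settings = with_proxy({"env": {"EXISTING_VAR": "1"}}, PROXY)

# For the host's first managed settings: merge with the policy from Claude Desktop.
# Assumption: parentSettingsBehavior is a top-level key.
managed_settings = with_proxy({"parentSettingsBehavior": "merge"}, PROXY)

print(json.dumps(user_settings, indent=2))
print(json.dumps(managed_settings, indent=2))
```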

### Sign in on the host with AWS or Google

In Claude Desktop 20.12914.0 or later, Claude Code on a Linux or macOS host can sign in with AWS or Google credentials that are kept on the host. Claude Desktop then passes no credential. Each user prepares each host once, in a terminal there:

| Credential kind in your configuration | What the host needs |
| - | - |
| AWS sign-in (IAM Identity Center) | A profile in `~/.aws/config`, under any name, for the AWS account and role in your configuration. The user runs `aws configure sso --use-device-code` with AWS CLI 2.22 or later, and enters your start URL and SSO region. |
| AWS profile | [A profile of the same name](/docs/third-party/claude-desktop/ssh-bedrock#set-up-the-profile-on-each-host) |
| In-app Google sign-in that isn't passed to the host, or gcloud sign-in | The user's gcloud sign-in. The user runs `gcloud auth application-default login --no-launch-browser`. |
| Google credentials file | A credentials file at the same place below the user's home directory as on the device |
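
For AWS sign-in, the profile name doesn't matter, but its account and role must match your configuration. This sketch lists the profiles in `~/.aws/config` that match, using the AWS CLI keys `sso_account_id` and `sso_role_name`. It assumes that these two keys identify a matching profile; the function name, account ID, role, and profile names are hypothetical.

```python
import configparser


def matching_profiles(config_text, account_id, role_name):
    """Hypothetical check. Assumption: account and role identify a match."""
    parser = configparser.ConfigParser(interpolation=None)
    parser.read_string(config_text)
    names = []
    for section in parser.sections():
        # Profiles are [default] or [profile NAME]; skip other section types.
        if section != "default" and not section.startswith("profile "):
            continue
        values = parser[section]
        if (values.get("sso_account_id") == account_id
                and values.get("sso_role_name") == role_name):
            names.append(section.removeprefix("profile "))
    return names


# Hypothetical ~/.aws/config contents.
sample = """
[profile work]
sso_session = corp
sso_account_id = 111122223333
sso_role_name = ModelAccess

[sso-session corp]
sso_region = us-east-1
"""
print(matching_profiles(sample, "111122223333", "ModelAccess"))  # ['work']
```

The check reads the configuration only. It doesn't show whether the user's sign-in on the host is still valid.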

* **When the sign-in on the host expires**: messages fail until the user signs in on the host again. Claude Desktop can't renew it.
* **Network**: the host must also reach the [hosts that the sign-in uses](/docs/third-party/claude-desktop/firewall#inference-provider-hosts).
* **The host's own instance role or service account**: if the host has no matching AWS profile or Google credentials file, Claude Code doesn't fall back to this role or account.
* **Permissions**: commands that Claude runs on the host can use the same credentials. A gcloud sign-in carries all of the user's Google Cloud permissions. An IAM Identity Center sign-in gives access to every AWS account and role that is assigned to the user, not only to the role in the profile.
* **Credentials that are on a host before you update**: new sessions use them as they are. To prevent this, keep the host off `sshHostAllowlist`, or have a [launcher](/docs/third-party/claude-desktop/code-launcher) start Claude Code there.
* **Hosts where your launcher is missing**: if Claude Desktop finds no launcher on a host, a new session uses the user's sign-in on that host. Versions earlier than 20.12914.0 refuse the session, except with an Amazon Bedrock named profile. Before you update, check that every host in `sshHostAllowlist` names your launcher, or take the host off the list. A device without `claudeCodeProcessWrapperEnabled` skips your launcher, so also check that the setting is `true` on every device, and in your bootstrap response if you use a bootstrap server.
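
The device side of the pre-update check can be scripted. This sketch reads the text of a Linux configuration file and reports whether the launcher setting is on and which allowlist entries to review. It assumes that `claudeCodeProcessWrapperEnabled` is a top-level JSON boolean in that file; the function name is hypothetical.

```python
import json


def pre_update_report(settings_text):
    """Hypothetical check of one device's managed-settings.json contents."""
    settings = json.loads(settings_text)
    # Assumption: the key is a top-level JSON boolean in the Linux file.
    launcher_on = settings.get("claudeCodeProcessWrapperEnabled") is True
    # Each entry covers hosts that must still be checked for the launcher.
    entries_to_review = settings.get("sshHostAllowlist", [])
    return launcher_on, entries_to_review


sample = '{"sshHostAllowlist": ["*.dev.example.com"]}'
print(pre_update_report(sample))  # (False, ['*.dev.example.com'])
```

A result of `False` means that the device skips your launcher.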

### Credentials that are already on the host

Unless the host's [launcher](/docs/third-party/claude-desktop/code-launcher) starts Claude Code or your configuration uses a credential kind that [needs a sign-in on the host](#sign-in-on-the-host-with-aws-or-google), Claude Desktop passes the session's credential to the remote engine. For model requests, the engine then doesn't use any of these credentials on the host:

* An AWS profile, SSO cache, or instance or container role
* An Azure CLI sign-in or managed identity
* Google application default credentials

Commands, hooks, and local MCP servers that run on the host run as the SSH user, and may be able to use those credentials. Claude Desktop copies no AWS, Azure, or Google credential files to the host.

When the host's [launcher](/docs/third-party/claude-desktop/code-launcher) starts Claude Code, Claude Desktop passes no inference credential and refuses no credential kind. Claude Code uses the credential that the launcher or the SSH account's own environment sets or, on Google Cloud's Agent Platform, the account's application default credentials.
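
The choice of credential source can be summarized as a short decision. This sketch isn't Claude Desktop's implementation: the function, its parameters, and the returned labels are hypothetical, and it assumes Claude Desktop 20.12914.0 or later.

```python
def credential_source(launcher_starts_engine, kind_refused, needs_host_sign_in):
    """Hypothetical summary. Assumption: Claude Desktop 20.12914.0 or later."""
    if launcher_starts_engine:
        # Nothing is passed and no credential kind is refused.
        return "launcher or SSH account"
    if kind_refused:
        return "session fails at start"
    if needs_host_sign_in:
        # Claude Desktop passes nothing; the engine uses the host's sign-in.
        return "sign-in on the host"
    return "passed by Claude Desktop"


print(credential_source(True, True, False))    # launcher or SSH account
print(credential_source(False, False, False))  # passed by Claude Desktop
```

The launcher check comes first because it removes the refusal that would otherwise apply.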

## How a remote session works

1. **Connect.** Claude Desktop connects to the host that the user picks, through the device's OpenSSH client or [its built-in SSH client](/docs/third-party/claude-desktop/ssh-clients#choose-the-ssh-client). It applies the host's entry from the device's [`~/.ssh/config`](/docs/third-party/claude-desktop/ssh-clients#ssh-configuration-on-the-device), and prompts in the app if the host asks for a password or a one-time code.
2. **Deploy.** Claude Desktop places a remote server and the Claude Code engine under `~/.claude/remote/` in the SSH user's home directory on the host ([Files on the host](/docs/third-party/claude-desktop/ssh-hosts#files-on-the-host) lists the paths).
3. **Run.** The remote server starts the engine on the host with the policy from your managed configuration and the inference credential that Claude Desktop passes, if it passes one. Every file read, edit, shell command, and git operation runs on the host, in the working directory the user chose there.
4. **Stream.** Permission prompts appear in Claude Desktop, and the engine waits on the host until the user answers.

The engine can [keep running while Claude Desktop is disconnected](/docs/third-party/claude-desktop/ssh-disconnects).

### Account that a remote session runs under

On a Linux or macOS host, the remote server and the engine run as the SSH user, and installing and starting them doesn't need `sudo`. The shell commands and [MCP servers](/docs/third-party/claude-desktop/ssh-plugins#where-mcp-servers-run-in-a-remote-session) that the engine starts there also run as the SSH user. Review the SSH user's rights on the host, including `sudo` rules.
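
One starting point for that review is to print the account's groups with `id` and its `sudo` rules with `sudo -n -l`. This sketch assumes that the OpenSSH client is on the device's `PATH`; the function names and the destination are hypothetical.

```python
import subprocess

# id prints the user and groups; sudo -n -l lists sudo rules without prompting.
REMOTE_COMMANDS = ("id", "sudo -n -l")


def review_commands(destination):
    """Hypothetical helper: build one ssh invocation per remote command."""
    return [["ssh", destination, command] for command in REMOTE_COMMANDS]


def review(destination):
    """Run each command and let its output go to the terminal."""
    # Assumption: ssh is on PATH.
    for argv in review_commands(destination):
        subprocess.run(argv, check=False)


# Hypothetical destination; this prints the commands without connecting.
print(review_commands("alice@build01.corp.example.com"))
```

If `sudo` needs a password to list rules, `sudo -n -l` exits with an error instead of prompting. File permissions and other access on the host need a separate review.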

## Next steps

* **Hosts**: check the [host requirements](/docs/third-party/claude-desktop/ssh-hosts#host-requirements), or [preinstall the remote server and Claude Code on SSH hosts](/docs/third-party/claude-desktop/ssh-hosts#preinstall-the-remote-server-and-claude-code-on-ssh-hosts) and [keep them up to date](/docs/third-party/claude-desktop/ssh-hosts#install-new-versions-before-devices-update)
* **Devices**: [choose the SSH client](/docs/third-party/claude-desktop/ssh-clients#choose-the-ssh-client) (`sshTransport`, `sshClientPath`), review the [SSH configuration](/docs/third-party/claude-desktop/ssh-clients#ssh-configuration-on-the-device), and [prepare Windows devices](/docs/third-party/claude-desktop/ssh-windows#prepare-windows-devices-for-the-openssh-client)
* **Connections and downloads**: [pre-configure connections](/docs/third-party/claude-desktop/ssh-access#pre-configure-ssh-connections-for-users) (`sshConfigs`), [turn off local Code sessions](/docs/third-party/claude-desktop/ssh-access#turn-off-local-code-sessions) (`disableDesktopLocalSessions`), [allow jump hosts](/docs/third-party/claude-desktop/ssh-access#jump-hosts-and-the-allowlist), [see which allowlist applies](/docs/third-party/claude-desktop/ssh-access#interaction-with-claude-code-managed-settings-on-the-device), or [limit file downloads](/docs/third-party/claude-desktop/ssh-access#file-downloads-from-the-remote-host) (`remoteFileDownloads`)
* **Policy and sandbox**: see [which settings apply on the host](/docs/third-party/claude-desktop/ssh-policy#managed-configuration-on-the-remote-host), check the [sandbox status on the remote host](/docs/third-party/claude-desktop/ssh-policy#sandbox-status-on-the-remote-host), or [refuse sessions on a host without a working sandbox](/docs/third-party/claude-desktop/ssh-policy#refuse-sessions-on-a-host-without-a-working-sandbox)
* **MCP servers, skills, and hooks**: see [where MCP servers run](/docs/third-party/claude-desktop/ssh-plugins#where-mcp-servers-run-in-a-remote-session), and control [plugin hooks on the host](/docs/third-party/claude-desktop/ssh-plugins#plugin-hooks-on-the-remote-host)
* **Disconnects and time limits**: [keep a long turn running](/docs/third-party/claude-desktop/ssh-disconnects#keep-a-long-turn-running-while-claude-desktop-is-disconnected), [alert the user](/docs/third-party/claude-desktop/ssh-disconnects#alert-the-user-with-hooks-on-the-host), or [limit how long engines run with no connection](/docs/third-party/claude-desktop/ssh-disconnects#limit-how-long-engines-run-with-no-connection)
* **Amazon Bedrock**: use [Amazon Bedrock with a named profile](/docs/third-party/claude-desktop/ssh-bedrock#amazon-bedrock-with-a-named-profile), or [resume a session that is saved on the host](/docs/third-party/claude-desktop/ssh-bedrock#resume-a-session-that-is-saved-on-the-host)
* **Errors**: find the message in [Troubleshoot SSH remote sessions](/docs/third-party/claude-desktop/ssh-troubleshooting)

## Related

* [Code in Claude Desktop on 3P](/docs/third-party/claude-desktop/code)
* [`sshHostAllowlist` in the configuration reference](/docs/third-party/claude-desktop/configuration#sshhostallowlist)
* [Desktop and filesystem access](/docs/third-party/claude-desktop/local-access)