# Troubleshoot SSH remote sessions
Source: https://claude.com/docs/third-party/claude-desktop/ssh-troubleshooting

Find the cause and the fix for an error in an SSH remote session, from connection and sign-in failures to setup on the host.

When an [SSH remote session](/docs/third-party/claude-desktop/ssh-remote-sessions) fails, look up the title of the error card that the user sees, or the text under **View details** on that card. Earlier versions of Claude Desktop can word a message differently.

## Connection errors

Your allowlist, the host's key, and the device's [SSH client](/docs/third-party/claude-desktop/ssh-clients) can each stop a connection.

### Your organization doesn't allow this SSH connection

The device's `sshHostAllowlist` is unset, empty, or has no entry for the host or one of its jump hosts. The card's details say which. The connection test and the "Couldn't connect to" card report this error as "Your organization's settings don't allow this connection".

* **To allow the host**: add to `sshHostAllowlist` the `HostName` that the device's `~/.ssh/config` resolves the host to. An entry that lists only an alias doesn't allow the host.
* **To allow a jump host**: read the warning under [Jump hosts and the allowlist](/docs/third-party/claude-desktop/ssh-access#jump-hosts-and-the-allowlist), then add the first host name that the details quote, as in this example:

  ```text theme={null}
  SSH host "bastion.corp.example.com" is not allowed by your organization's managed settings. It is a jump host on the way to "build01".
  ```
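
To see what an alias resolves to, you can ask the device's OpenSSH client with `ssh -G`, which prints the effective configuration without connecting. This is a minimal sketch: `allowlist_names` is a hypothetical helper, and `build01` stands in for your own alias.

```bash
# Hypothetical helper: reads `ssh -G` output on stdin and keeps only the
# resolved host name and the jump host setting.
allowlist_names() {
  awk 'tolower($1) == "hostname" || tolower($1) == "proxyjump" { print tolower($1), $2 }'
}

# Usage on the device, with your own alias in place of build01:
#   ssh -G build01 | allowlist_names
```

The `proxyjump` value can itself be an alias, or a comma-separated chain with user names and ports, so treat the name in the card's details as the one to add.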

If the device isn't using the allowlist that you expect, check [which configuration source supplies it](/docs/third-party/claude-desktop/ssh-access#interaction-with-claude-code-managed-settings-on-the-device) and whether the device [moved to an admin console organization](/docs/third-party/claude-desktop/ssh-access#devices-that-move-to-an-admin-console-organization).

### SSH to this device isn't available

The host resolves to the device itself (`localhost`, `127.0.0.1`, or a tunnel or port forward that ends on the device) while `allowedWorkspaceFolders` restricts workspace folders. Connect to a different host, or use a local session if `disableDesktopLocalSessions` doesn't turn local sessions off.

### SSH host key verification failed

The host's key has changed, or it isn't in the device's `~/.ssh/known_hosts` and wasn't trusted in the app. Connect to the host from a terminal on the device to check and record the current key, then retry.

With the device's OpenSSH client, if `StrictHostKeyChecking yes` applies to the host, connecting from a terminal doesn't record its key. Instead, check the key and add it to the system-wide `known_hosts` file, or give the host a certificate from your host certificate authority (see [Refuse unknown host keys](/docs/third-party/claude-desktop/ssh-clients#refuse-unknown-host-keys)).
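
One way to check a key before you record it is to compare its fingerprint with one that the host's administrator gives you. This is a minimal sketch for a macOS or Linux device. It assumes an Ed25519 host key on port 22 and `/etc/ssh/ssh_known_hosts` as the system-wide file. `add_verified_key` is a hypothetical helper.

```bash
# Hypothetical helper: append a host's key to a known_hosts file only if its
# fingerprint matches the expected one. Assumes an Ed25519 key on port 22.
add_verified_key() {
  host=$1 expected=$2 file=$3
  # Fetch the key that the host presents, without comment lines.
  key=$(ssh-keyscan -t ed25519 "$host" 2>/dev/null | sed '/^#/d')
  if [ -z "$key" ]; then
    echo "no key from $host" >&2
    return 1
  fi
  # The second field of `ssh-keygen -l` is the fingerprint.
  actual=$(printf '%s\n' "$key" | ssh-keygen -l -f - | awk '{ print $2 }')
  if [ "$actual" != "$expected" ]; then
    echo "fingerprint mismatch: got $actual" >&2
    return 1
  fi
  printf '%s\n' "$key" >> "$file"
}

# Usage as root, with your own host and the administrator's fingerprint:
#   add_verified_key build01.corp.example.com "$FINGERPRINT" /etc/ssh/ssh_known_hosts
```

`ssh-keyscan` trusts whatever answers on the network, so the expected fingerprint has to come from another channel.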

With the built-in client, the connection test reports "Host key changed or not trusted". That client also fails the check, even for a known key, when it can't run `ssh-keygen`. If the device blocks `ssh-keygen`, for example with an application control policy, allow it to run.

> **If ssh-keygen.exe is missing on a Windows device**
>
> A missing `ssh-keygen.exe` can also appear as a card under [Host needs the OpenSSH client](#host-needs-the-openssh-client), with "Host key can't be checked" in the connection test.
>
> 1. If you set `sshClientPath`, look for `ssh-keygen.exe` beside the program that it names.
> 2. As the user who runs Claude Desktop, open a new Command Prompt or PowerShell window and run `where.exe ssh-keygen`.
> 3. If neither step finds the program, install Win32-OpenSSH 9.4 or later, and repeat step 2 to confirm that it is on the user's `PATH`.
> 4. Quit and reopen Claude Desktop.
>
> Until you can install Win32-OpenSSH, set `sshClientPath` for the affected devices to the absolute path of an `ssh.exe` that has `ssh-keygen.exe` beside it, such as the one in Git for Windows. Then quit and reopen Claude Desktop.
>
> * Name another client only on devices with one user, not on devices that several users share.
> * SSH connections fail on a device where the path doesn't exist.
> * With `sshTransport` set to `system-openssh`, that `ssh.exe` also carries the connection, and must meet the [conditions for the Git for Windows client](/docs/third-party/claude-desktop/ssh-windows#use-the-openssh-client-of-git-for-windows).
>
> On a device with no `sshClientPath`, no usable OpenSSH client, and no `ssh-keygen.exe` on the user's `PATH`, the app uses the built-in client whatever `sshTransport` says. Claude Desktop 6.6395.0 or later then runs the `ssh-keygen.exe` that Git for Windows installs in `Program Files\Git\usr\bin`, if there is one.

### Host needs the OpenSSH client

The built-in client made the connection, but the host needs [the device's OpenSSH client](/docs/third-party/claude-desktop/ssh-clients#choose-the-ssh-client). The card gives the cause, such as "Claude's built-in SSH can't connect through a jump host (ProxyJump)", `<host> needs a jump host, which Claude can't use here`, or `Claude can't check <host>'s key here`.

If the card's title names a step, follow it:

| Card title | Why the app used the built-in client |
| - | - |
| "Ask your admin to change sshTransport from builtin to system-openssh" | Your configuration sets [`sshTransport`](/docs/third-party/claude-desktop/configuration#sshtransport) to `builtin` |
| "Ask your admin to correct the sshTransport setting" | The app can't read the value, for example because of a misspelling |
| "Ask your IT team to install Microsoft OpenSSH 9.4 or newer, then quit and reopen Claude" | The app found no usable OpenSSH client |
| "Check your network or VPN and try again, or quit and reopen Claude" | The configuration from the Enterprise Admin Console or a bootstrap server hasn't loaded |
| "Quit and reopen Claude; if this comes back, ask your IT team to let Claude use the system OpenSSH client" | The device couldn't start the OpenSSH client earlier in this run of the app |

### Ask your IT team to fix the configured SSH program

Select **View details** for the program's path, then check for these causes:

* The program that `sshClientPath` names is missing, can't be run, or is too old.
* On Windows, that program doesn't meet the conditions for a [Git for Windows client](/docs/third-party/claude-desktop/ssh-windows#use-the-openssh-client-of-git-for-windows) or a [client installed per user](/docs/third-party/claude-desktop/ssh-windows#use-an-openssh-client-installed-per-user).
* On macOS or Linux, with no `sshClientPath` and `sshTransport` set to `system-openssh`, the device can't start its own `ssh`.
* On Windows or Linux, with the built-in client, the device blocks the `ssh-keygen` beside the program that `sshClientPath` names. Allow the program on the `ssh-keygen:` line of the details to run. The connection test reports this cause as "The SSH program your organization configured can't be used".
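
On macOS or Linux, you can check the configured program and the `ssh-keygen` beside it from a terminal on the device. This is a minimal sketch: `check_ssh_program` is a hypothetical helper, and it doesn't reproduce the app's own checks.

```bash
# Hypothetical helper: check that an ssh program and the ssh-keygen beside it run.
check_ssh_program() {
  prog=$1
  if [ ! -x "$prog" ]; then
    echo "missing or not executable: $prog"
    return 1
  fi
  # ssh prints its version on standard error.
  "$prog" -V 2>&1
  keygen=$(dirname "$prog")/ssh-keygen
  rc=0
  # A lookup in an empty file only tests that the program starts.
  "$keygen" -F example.invalid -f /dev/null >/dev/null 2>&1 || rc=$?
  # The shell uses 126 for "can't run", 127 for "not found", and above 128 for a signal.
  if [ "$rc" -ge 126 ]; then
    echo "ssh-keygen is missing or blocked: $keygen"
    return 1
  fi
  echo "ssh-keygen runs: $keygen"
}

# Usage, with the path from View details:
#   check_ssh_program /usr/bin/ssh
```

Run it as the user who runs Claude Desktop, because a policy can treat accounts differently.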

### This computer won't start Claude's SSH sign-in helper

The operating system blocked a helper program that shows the OpenSSH client's prompts. Sign-ins that need a password, a one-time code, or a key passphrase fail, and Claude Desktop can't reconnect by itself with a saved password. Allow the program, then have the user try again:

* **Windows**: [allow the helper programs in application control](/docs/third-party/claude-desktop/ssh-windows#allow-the-programs-in-application-control). With Claude Desktop 4.16336.0 or later and `sshTransport` unset or `auto`, the [built-in client connects instead](/docs/third-party/claude-desktop/ssh-windows#when-windows-devices-use-the-built-in-client) if the app itself can't start the helper.
* **macOS and Linux**: allow `claude-ssh-askpass` in the folder that **View details** names. For `spawn EACCES` on Linux, also check that the folder isn't mounted `noexec`.
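
To check the mount options on Linux, you can look up the file system that holds the folder. This is a minimal sketch that assumes `findmnt` from util-linux is installed. `mounted_noexec` is a hypothetical helper.

```bash
# Hypothetical helper: succeeds if the path is on a noexec mount.
# Returns 1 if it isn't, and 2 if findmnt can't look the path up.
mounted_noexec() {
  opts=$(findmnt -n -o OPTIONS -T "$1") || return 2
  # Put one mount option on each line and look for an exact match.
  printf '%s\n' "$opts" | tr ',' '\n' | grep -qx noexec
}

# Usage, with the folder that View details names in $HELPER_DIR (placeholder):
#   mounted_noexec "$HELPER_DIR" && echo "mounted noexec"
```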

### Claude's SSH sign-in helper isn't working on this computer

A helper program that shows the OpenSSH client's prompts is missing or doesn't work. Sign-ins that need a password, a one-time code, or a key passphrase fail, and Claude Desktop can't reconnect by itself with a saved password.

> [!WARNING]
>
> On Windows, don't uninstall or reset the MSIX package, and tell the user not to, even if the card says to reinstall. An uninstall or a reset can delete [data that is kept in the package](/docs/third-party/claude-desktop/data-storage#other-data-locations-on-windows). Update Claude Desktop or deploy a newer version instead. If no newer version is available, contact your Anthropic representative.

Select **View details** and match the `What failed:` line:

* **`it is missing`**: on macOS or Linux, reinstall Claude Desktop. On Windows, update it.
* **`its test run failed`, `its test run timed out`, `its test run sent no answer`, `its test run could not be started`, or (on Windows) `it failed while starting up`**: have the user try again, then quit and reopen Claude Desktop if the card returns. If neither helps, reinstall the app on macOS or Linux, or update it on Windows.
* **`ssh seems unable to start it, though Claude can`**: in your application control policy, allow `ssh` to start the helper (`claude-ssh-askpass` on macOS and Linux, or the program on the `Not working:` line on Windows). Have the user wait until then, because each try can send the host empty passwords, which can count toward an account lockout.
* **`it cannot reach Claude because ssh's stderr is redirected, for example by a wrapper script`**: change the program that `sshClientPath` names, or the first `ssh` on the user's `PATH`, so that it leaves standard error untouched.
* **`its token file could not be written`** (Windows): the app couldn't write a file under the user's `%TEMP%` folder. Have the user try again.
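
If you need a wrapper script around `ssh` on macOS or Linux, it can hand over to the real client with `exec` and no redirection. This is a minimal sketch: `write_ssh_wrapper` and both paths in the usage line are hypothetical.

```bash
# Hypothetical helper: write a wrapper that leaves standard error untouched.
write_ssh_wrapper() {
  wrapper=$1 real_ssh=$2
  cat > "$wrapper" <<EOF
#!/bin/sh
# No redirection or pipe here, so ssh inherits standard error as it is.
exec "$real_ssh" "\$@"
EOF
  chmod 0755 "$wrapper"
}

# Usage, with your own paths:
#   write_ssh_wrapper /usr/local/bin/corp-ssh /usr/bin/ssh
```

Any setup that the wrapper does, such as exporting a variable, goes before the `exec` line.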

### This computer's ssh refuses a backslash or dollar sign in user names

On a macOS or Linux device, Claude Desktop couldn't pass a user name such as `DOMAIN\user` to the OpenSSH client. Select **View details** and match the last line:

* **`needs the Include line in this file to use a full path`**: in the file that the line names, write the `Include` path in full, starting with `/`.
* **`couldn't find which system ssh_config this ssh reads` or `couldn't write that file`**: have the user try again.
* **`the name is the jump host's`**, on the card "This computer's ssh refuses the jump host's user name": in the user's `~/.ssh/config`, move the name from `ProxyJump` to a `User` line in the jump host's own `Host` block.
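
The `Include` fix and the jump host fix can look like this sketch. The host names, the user name `CORP\jdoe`, and the `Include` path are placeholders for your own values.

```text
# In the file that the details name: write the Include path in full (placeholder path).
Include /etc/ssh/ssh_config.d/*.conf

# In ~/.ssh/config (placeholder names).
# Before: ProxyJump CORP\jdoe@bastion.corp.example.com
Host build01
  HostName build01.corp.example.com
  ProxyJump bastion.corp.example.com

# The jump host's user name moves to its own Host block.
Host bastion.corp.example.com
  User CORP\jdoe
```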

## Credential and launcher errors

Claude Code on the host needs an inference credential that works there.

### SSH sessions can't use your model provider settings

The card's details name one of these causes:

* **The credential kind is refused**: switch to a kind that [works on a remote host](/docs/third-party/claude-desktop/ssh-remote-sessions#inference-credentials-on-the-remote-host). For an Amazon Bedrock named profile, check [its requirements](/docs/third-party/claude-desktop/ssh-bedrock#amazon-bedrock-with-a-named-profile).
* **The inference endpoint is on the device itself**: point the app at an endpoint that the host can reach.

If `claudeCodeProcessWrapperEnabled` is on and a Linux or macOS host names no launcher, a refused credential kind shows the card `Your organization's launcher isn't set up on <host>` instead.

### Couldn't start Claude Code: No AWS config found

The card `Couldn't start Claude Code on <host>`, with `No AWS config found` in its details, means that Claude Desktop sees neither a `config` nor a `credentials` file in the host's AWS folder.

[Add the named profile on the host](/docs/third-party/claude-desktop/ssh-bedrock#set-up-the-profile-on-each-host), or make the files readable for the user's account, then have the user try again. If a launcher should start Claude Code, check that the host names one.
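
To check the files as the SSH user on the host, you can test that they are readable and hold the profile. This is a minimal sketch that assumes the AWS folder is `~/.aws`. `check_aws_profile` and the profile name `bedrock-dev` are hypothetical.

```bash
# Hypothetical helper: report the AWS files and look for a named profile.
# Assumes the AWS folder is ~/.aws unless a second argument names another.
check_aws_profile() {
  profile=$1 dir=${2:-$HOME/.aws}
  for f in config credentials; do
    if [ -r "$dir/$f" ]; then
      echo "readable: $dir/$f"
    else
      echo "missing or unreadable: $dir/$f"
    fi
  done
  # config uses [profile NAME] for a named profile; credentials uses [NAME].
  if grep -qsxF "[profile $profile]" "$dir/config" ||
     grep -qsxF "[$profile]" "$dir/credentials"; then
    echo "profile found: $profile"
  else
    echo "profile not found: $profile"
    return 1
  fi
}

# Usage on the host, with your own profile name:
#   check_aws_profile bedrock-dev
```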

### Couldn't start Claude Code: no sign-in on the host

In Claude Desktop 20.12914.0 or later, if the host has no [AWS or Google sign-in that fits](/docs/third-party/claude-desktop/ssh-remote-sessions#sign-in-on-the-host-with-aws-or-google), the card `Couldn't start Claude Code on <host>` names the command to run there, or where to put the Google credentials file. Have the user do that, and then select **Try again**.

### Claude Code couldn't sign in to your model provider

The card `Claude Code on <host> couldn't sign in to your model provider` (in earlier versions, `to AWS`) means that Claude Code got no working credentials from the AWS or Google sign-in on the host, or that the provider refused the request.

1. In a terminal on the host, check that the AWS profile or the Google credentials file exists and has permission for your provider.
2. Sign in to AWS or Google on the host again.
3. Have the user select **Try again**.
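
To see whether the sign-in on the host still yields credentials, you can ask the provider's own CLI. This is a minimal sketch that assumes the `aws` or `gcloud` CLI is installed on the host, that the AWS profile uses single sign-on, and that Google access uses Application Default Credentials. Both function names are hypothetical.

```bash
# Hypothetical helper: succeeds if the AWS profile yields working credentials.
check_aws_signin() {
  if aws sts get-caller-identity --profile "$1" >/dev/null; then
    echo "AWS sign-in works"
  else
    # Assumes a single sign-on profile; other profiles renew differently.
    echo "sign in again, for example: aws sso login --profile $1 --use-device-code"
    return 1
  fi
}

# Hypothetical helper: succeeds if Application Default Credentials yield a token.
check_google_signin() {
  if gcloud auth application-default print-access-token >/dev/null; then
    echo "Google sign-in works"
  else
    echo "sign in again, for example: gcloud auth application-default login --no-launch-browser"
    return 1
  fi
}
```

A working sign-in proves the identity only. The provider can still refuse the request if that identity lacks permission for the model.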

### This session needs your organization's launcher

A launcher started either this session or the session that it was created from. To continue the session, make sure that the host still names the launcher and that `claudeCodeProcessWrapperEnabled` is on.

Claude Desktop shows this card only if a new session can use [an AWS or Google sign-in on the host](/docs/third-party/claude-desktop/ssh-remote-sessions#sign-in-on-the-host-with-aws-or-google). The user can select **New session**. The new session uses that sign-in, if the host has one.

In Claude Desktop 18.57950.1 or later, the user sees the card `Continue without your organization’s launcher?` instead if `claudeCodeProcessWrapperEnabled` is on and the host's managed settings, which named the launcher that started the session, now name none. If the user selects **Continue without launcher**, the session permanently moves to the AWS or Google sign-in on the host, outside any sandbox that the launcher set up.

## Setup on the host fails after SSH connects

If Claude Desktop can't place or start [the remote server or the engine](/docs/third-party/claude-desktop/ssh-remote-sessions#how-a-remote-session-works) on the host, select **View details** and match the code in square brackets or the start of the message. A cause with no card of its own appears under `Couldn't copy Claude Code to <host>` or `Couldn't install Claude Code on <host>`.

### SSH server and shell errors

* **`[SFTP_UNAVAILABLE]`**: enable `Subsystem sftp` in the host's `sshd_config`, or see [Hosts without SFTP](/docs/third-party/claude-desktop/ssh-hosts#hosts-without-sftp).
* **`[SFTP_NOT_STARTED]`** (`SFTP doesn't start on <host>`): in a terminal on the device, run `sftp` with the same host to see what stops it. Then check the settings and files that the message names, or see [Hosts without SFTP](/docs/third-party/claude-desktop/ssh-hosts#hosts-without-sftp).
* **`[SESSION_LIMIT]`** (`<host> allows too few SSH sessions per connection`): raise `MaxSessions` in the host's `sshd_config`, for example to OpenSSH's default of 10, and reload the SSH server. If the host must keep its limit, [use the device's OpenSSH client](/docs/third-party/claude-desktop/ssh-hosts#hosts-that-allow-one-session-per-connection).
* **`[EXEC_NO_INPUT]`** (`Commands on <host> get no input`): have the user keep their shell startup files on the host, such as `~/.bashrc` or `~/.zshenv`, from asking questions in non-interactive shells. If none asks, have the host's administrator let SSH commands receive input.

  To test a host, run `echo hi | ssh user@build01.corp.example.com cat` in a terminal on the device, with your own user and host. It prints `hi` if commands get input.
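
For `[SFTP_UNAVAILABLE]` and `[SESSION_LIMIT]`, `sshd -T` on the host prints the settings that the SSH server would use. This is a minimal sketch that assumes the host runs OpenSSH. `check_sshd` is a hypothetical helper.

```bash
# Hypothetical helper: reads `sshd -T` output on stdin and reports the
# SFTP subsystem and the session limit.
check_sshd() {
  awk '
    tolower($1) == "subsystem" && $2 == "sftp" { sftp = 1 }
    tolower($1) == "maxsessions" { limit = $2 }
    END {
      if (sftp) print "sftp: enabled"; else print "sftp: not enabled"
      note = ""
      if (limit + 0 < 10) note = " (below the default of 10)"
      print "maxsessions: " limit note
    }'
}

# Usage on the host:
#   sudo sshd -T | check_sshd
```

A `Match` block in `sshd_config` can set a different `MaxSessions` for some users, so check those blocks too.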

### Install errors

* **`[ENOSPC]` or `[EDQUOT]`**: a disk or quota is full. If the message starts with `Couldn't prepare the deploy locally`, free space on the device. Otherwise, free [enough space](/docs/third-party/claude-desktop/ssh-hosts#host-requirements) in the SSH user's home directory on the host.
* **`Unsupported remote platform`**: use a host with a [supported operating system and processor](/docs/third-party/claude-desktop/ssh-hosts#host-requirements).
* **`[CLI_NOT_RUNNABLE]`** (`Claude Code didn't run on <host>`): one cause is a glibc older than 2.17. Run `ldd --version` on the host to check.
* **`[NO_INSTALL_RESULT]`**: the install step printed no result. One cause is a home directory mounted `noexec`.
* **`[SERVER_NOT_RUNNABLE]` or `[SETUP_DIR_NOEXEC]`** (`Ask <host>'s administrator to let Claude's server run`): have the host's administrator make sure that the SSH user can run programs from `~/.claude/remote`. Causes include a home directory mounted `noexec`, security software on the host (for the first code), and a restricted login shell (for the second).
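
The glibc version and the `noexec` cause can both be tested as the SSH user on a Linux host. This is a minimal sketch with two hypothetical helpers. It assumes that the first line of `ldd --version` ends in the version number, as it does with glibc.

```bash
# Hypothetical helper: reads `ldd --version` on stdin and succeeds for glibc 2.17 or later.
glibc_at_least_2_17() {
  awk 'NR == 1 {
         split($NF, v, ".")
         ok = (v[1] + 0 > 2 || (v[1] + 0 == 2 && v[2] + 0 >= 17))
       }
       END { exit !ok }'
}

# Hypothetical helper: write, run, and remove a small script in an existing folder.
can_run_in() {
  probe=$1/.exec-probe.$$
  rc=0
  { printf '#!/bin/sh\nexit 0\n' > "$probe" && chmod 0700 "$probe" && "$probe"; } || rc=$?
  rm -f "$probe"
  return "$rc"
}

# Usage on the host:
#   df -h "$HOME"
#   ldd --version | glibc_at_least_2_17 || echo "glibc is older than 2.17, or isn't glibc"
#   can_run_in "$HOME/.claude/remote" || echo "can't write or run programs here"
```

If `~/.claude/remote` doesn't exist yet, test the home directory instead. Security software can allow this script and still block the remote server.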

### Download errors

These errors mean that the device couldn't download the remote server (`(server binary)` in the message) or the engine (`(cli archive)`). If your network blocks `downloads.claude.ai`, allow it. If you can't, and your SSH hosts run Linux on x64 or arm64, install Claude Desktop with the [offline installer](/docs/third-party/claude-desktop/offline-installation#ssh-remote-sessions-with-the-offline-installer).

* **`[DOWNLOAD_BUSY]`** (`Try again in a few minutes`): if the error keeps coming back, check whether a proxy limits downloads from `downloads.claude.ai`.
* **`[DOWNLOAD_FAILED]`** (`Check your internet connection or ask your IT team to allow <address>`): check the device's connection. Do the same for `Couldn't prepare the deploy locally` with a network code such as `[ETIMEDOUT]`.
* **`[DOWNLOAD_BLOCKED]`** (`Check your proxy or firewall settings, or ask your IT team to allow <address>`): a proxy, a firewall, or the download server refused the download, for example with HTTP `403` or `407` or a certificate error.
* **`[DOWNLOAD_GOT_WEB_PAGE]`** (`Sign in to your network or ask your IT team to allow <address>`): a web page, such as the network's sign-in page or a proxy's block page, came back in place of the download.
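
To tell these causes apart from a terminal on the device, you can request one byte from the address with `curl`. This is a minimal sketch: `probe_download` is a hypothetical helper, its labels are its own, and `curl` might not use the same proxy as Claude Desktop.

```bash
# Hypothetical helper: request one byte and sort the result into a rough cause.
probe_download() {
  rc=0
  # http_connect is the proxy's answer to CONNECT, or 000 if there was none.
  result=$(curl -sS -L -o /dev/null --max-time 30 -r 0-0 \
    -w '%{http_code} %{http_connect} %{content_type}' "$1") || rc=$?
  read -r code connect ctype <<EOF
$result
EOF
  # curl exits with 60 when it can't verify the certificate.
  if [ "$code" = 403 ] || [ "$code" = 407 ] ||
     [ "$connect" = 403 ] || [ "$connect" = 407 ] || [ "$rc" = 60 ]; then
    echo "refused"
  elif [ "$rc" != 0 ]; then
    echo "connection failed (curl exit $rc)"
  else
    case $ctype in
      text/html*) echo "web page (HTTP $code)" ;;
      *) echo "reached (HTTP $code)" ;;
    esac
  fi
}

# Usage, with the address from the card in $DOWNLOAD_URL (placeholder):
#   probe_download "$DOWNLOAD_URL"
```

A server's root address can answer with an error or a web page even when downloads work, so a full file address gives a clearer result.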

## Errors with preinstalled programs

These errors appear on devices that have [`sshHostProgramsPreinstalled`](/docs/third-party/claude-desktop/ssh-hosts#preinstall-the-remote-server-and-claude-code-on-ssh-hosts) on.

### Ask your admin to set up Claude

The card `Ask your admin to set up Claude on <host>` says that the host lacks Claude Code or the SSH helper (the remote server), or `doesn’t have the version of Claude this app needs`.

1. Have the user select **View details**, then **Copy details**, and send you the text, which gives the missing versions. For Claude Code, the text can give a range, and any version in the range works. If the text names no version, ask for `ssh.log` from the device's [logs directory](/docs/third-party/claude-desktop/data-storage#where-data-lives), which names each missing file.
2. [Install the missing versions on the host](/docs/third-party/claude-desktop/ssh-hosts#install-the-remote-server-and-claude-code-on-a-host).
3. Check that the SSH user can enter every parent folder of the installed files.
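
The parent folder check can be done by walking up from the file to `/`. This is a minimal sketch to run as the SSH user on the host. `check_parents` is a hypothetical helper that expects an absolute path.

```bash
# Hypothetical helper: print each parent folder that the current user can't enter.
check_parents() {
  dir=$(dirname "$1")
  rc=0
  while :; do
    # On a folder, the execute permission is the permission to enter it.
    if [ ! -x "$dir" ]; then
      echo "can't enter: $dir"
      rc=1
    fi
    parent=$(dirname "$dir")
    if [ "$parent" = "$dir" ]; then break; fi
    dir=$parent
  done
  return "$rc"
}

# Usage, with the installed file's path in $INSTALLED_FILE (placeholder):
#   check_parents "$INSTALLED_FILE"
```

A closed folder also hides everything below it, so fix the last folder in the output first. Don't run the check as root, because root can enter any folder.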

### Ask your admin to check Claude's installation

The card `Ask your admin to check Claude’s installation on <host>` says `Claude is installed on this host but didn’t pass its startup check.`

Find the path and the reason in `ssh.log` in the device's [logs directory](/docs/third-party/claude-desktop/data-storage#where-data-lives). Then, as the SSH user, run the commands under **Check the result** in the [install steps](/docs/third-party/claude-desktop/ssh-hosts#install-the-remote-server-and-claude-code-on-a-host). Causes include the following:

* A file or a parent folder doesn't meet the [conditions for the installed files](/docs/third-party/claude-desktop/ssh-hosts#conditions-for-the-installed-files).
* The SSH user can't run the file, the build is for another processor or C library, or an application allowlist on the host doesn't trust the file yet.
* Claude Code reports a version that differs from its file's name.

### Connect to a Linux host that your organization has set up

The card says `Your organization allows SSH sessions only on Linux hosts it has set up for Claude.` Have the user connect to a Linux host where you preinstalled the programs. If the host already runs Linux and the SSH user's login shell is PowerShell, change it to another shell.
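
The login shell is the last field of the user's account entry on the host. This is a minimal sketch that assumes PowerShell is installed under a name such as `pwsh`. `uses_powershell` and the user name `jdoe` are hypothetical.

```bash
# Hypothetical helper: succeeds if the user's login shell looks like PowerShell.
uses_powershell() {
  # Field 7 of the passwd entry is the login shell.
  login_shell=$(getent passwd "$1" | cut -d: -f7)
  case $login_shell in
    */pwsh | */pwsh-* | */powershell) return 0 ;;
    *) return 1 ;;
  esac
}

# Usage on the host, with your own user name:
#   uses_powershell jdoe && sudo chsh -s /bin/bash jdoe
```

`chsh` changes local accounts. For an account from a directory service, change the shell there.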

## Errors when a session starts or runs

The host's sandbox, its settings file, and the user's MCP servers can each cause an error after SSH connects.

### A required sandbox isn't available

Claude Code exits as it starts, because it requires a sandbox that isn't available on the host. The card's details give the reason.

* **`dependencies are missing` on a Linux host**: [check the host first](/docs/third-party/claude-desktop/code-sandbox#user-namespaces), then install the [sandbox dependencies](https://code.claude.com/docs/en/sandbox-setup#set-up-linux-and-wsl2), and have the user send a message in the session.
* **A Windows host**: use a macOS or Linux host, because Claude Code reports no sandbox on Windows.

If the details show the hint `Set sandbox.failIfUnavailable=false to allow unsandboxed execution`, don't follow it, because that setting switches the sandbox requirement off.

The requirement comes from [`sshHostSandboxUnavailable`](/docs/third-party/claude-desktop/ssh-policy#refuse-sessions-on-a-host-without-a-working-sandbox) set to `refuse` in your configuration, or from `sandbox.failIfUnavailable`. That setting can be in Claude Code settings on the host, server-managed settings, a gateway's `code` settings, or a policy helper's output.

### Git commands fail with Read-only file system

On a Linux host where [your policy's sandbox runs](/docs/third-party/claude-desktop/ssh-policy#sandbox-status-on-the-remote-host), Git commands in a session opened in a subfolder of the repository fail with a message such as `Unable to create '<path>/.git/index.lock': Read-only file system`. Have the user start a new session at the top of the repository.
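
Git can tell you whether the session's folder is a subfolder and where the top of the repository is. This is a minimal sketch to run on the host. `check_session_folder` and the path in the usage line are hypothetical.

```bash
# Hypothetical helper: report whether a folder is the top of its Git repository.
check_session_folder() {
  top=$(git -C "$1" rev-parse --show-toplevel) || return 2
  # The prefix is the path below the top, and is empty at the top itself.
  prefix=$(git -C "$1" rev-parse --show-prefix)
  if [ -n "$prefix" ]; then
    echo "subfolder: start the session in $top"
    return 1
  fi
  echo "already at the top: $top"
}

# Usage, with the folder that the session was opened in:
#   check_session_folder "$HOME/src/app/web"
```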

> [!NOTE]
>
> These cases are covered elsewhere:
>
> * **An `allowedWorkspaceFolders` entry with `mode` set to `ro`**: see [Read-only folders on the remote host](/docs/third-party/claude-desktop/ssh-policy#read-only-folders-on-the-remote-host)
> * **A message with `unable to unlink old`**: see [Claude Code's sandbox troubleshooting](https://code.claude.com/docs/en/sandbox-troubleshooting#a-git-command-fails-with-unable-to-unlink-old)

### This message went without your MCP servers

With Claude Desktop 4.4212.0 or later and the device's OpenSSH client, the first message can wait up to ten seconds (`Setting up your MCP servers on <host>…`) for the local servers that the user added under **Settings > Developer**.

If the engine doesn't get those servers in time, the user sees `This message went without your MCP servers. If you need them, send it again once they're connected.` Have the user wait until Claude finishes responding before they resend the message.

In Claude Desktop 20.10192.0 or later, the first message of a new session can also go out without a server that takes more than about five seconds to start. Claude can use that server's tools in a later message, once the server has connected. Where [tool search is off](/docs/third-party/claude-desktop/gateway-requirements#mcp-tool-search), and in earlier versions, the first message waits up to about 30 seconds for such a server.

### Claude Code fails to start because of the settings file on the host

The card `Couldn't start Claude Code on <host>` reads "Send the details to your IT team so they can fix the settings file on `<host>`." The remote server starts no new engines until `/etc/claude-desktop-ssh/settings.json` and the folders above it meet the conditions under [Set the time limit on the host](/docs/third-party/claude-desktop/ssh-disconnects#set-the-time-limit-on-the-host).

> [!WARNING]
>
> Don't run `chown` or `chmod` on the existing file, even where the details suggest it, because an account that has it open can still write to it.

Select **View details**, and go through these checks in order:

1. If only the file's contents are wrong, [write the file again](/docs/third-party/claude-desktop/ssh-disconnects#set-the-time-limit-on-the-host) with your own time limit, and stop here.
2. If the details name a file system, changing an owner or mode doesn't help. If they say that `/` or `/etc` is on that file system or shows uid 65534, or they name a 9p share, replacing the folder doesn't help either, so follow the details or [remove the file](/docs/third-party/claude-desktop/ssh-disconnects#set-the-time-limit-on-the-host), and stop here.
3. If the details mention the owner or mode of `/` or `/etc`, check whether an account other than root owned that folder or could write to it. If so, treat the host as compromised and stop this repair. Otherwise, fix the owner and mode of that folder alone, without `-R`. Leave every other folder that the details name as it is.
4. If the details mention any of the following, replace the whole `/etc/claude-desktop-ssh` folder, because another account may have been able to change what it holds:
   * An owner, a mode, a symbolic link, or a file system
   * That the file isn't a regular file
   * A file or folder outside `/etc/claude-desktop-ssh`, other than `/` and `/etc`
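
To compare the details with the host before you change anything, you can list the owner, mode, type, and file system of each path. This is a minimal, read-only sketch that assumes GNU `stat`. `show_paths` is a hypothetical helper.

```bash
# Hypothetical helper: print owner, mode, type, and file system for each path.
# It changes nothing. Without -L, the first stat describes a symbolic link itself.
show_paths() {
  for p in "$@"; do
    printf '%s fs=%s\n' \
      "$(stat -c 'uid=%u mode=%a type=%F name=%n' "$p")" \
      "$(stat -f -c %T "$p")"
  done
}

# Usage on the host:
#   show_paths / /etc /etc/claude-desktop-ssh /etc/claude-desktop-ssh/settings.json
```

The output shows the current state only. It can't show whether another account owned a folder or could write to it earlier.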

> **Replace the settings folder**
>
> Read the [warning about lost turns](/docs/third-party/claude-desktop/ssh-disconnects#set-the-time-limit-on-the-host) first, because it applies to this repair too. Run the commands as root in a terminal on the host.
>
> 1. Make a new folder beside the old one, with your own number in place of 60:
>
>    ```bash theme={null}
>    case $(stat -f -c %t /etc) in ef53 | 58465342 | 9123683e | 2fc12fc1) ;; *) echo "these lines are not for this kind of /etc"; false ;; esac &&
>    mkdir -m 0755 /etc/claude-desktop-ssh.new &&
>    printf '%s\n' '{"unattendedLimitMinutes": 60}' > /etc/claude-desktop-ssh.new/settings.json &&
>    chmod 0644 /etc/claude-desktop-ssh.new/settings.json
>    ```
>
>    * If `mkdir` says that `/etc/claude-desktop-ssh.new` exists, rename that folder and run the commands again.
>    * If the commands print `these lines are not for this kind of /etc`, stop. On an overlay or a share, as in most running containers, `mv` can copy and delete the folder instead of renaming it. Rebuild the image, or remake that layer, so that root makes the folder and its files as at the first setup.
>
> 2. If you want no limit, run `rm -f /etc/claude-desktop-ssh.new/settings.json`.
>
> 3. If your administrators keep other files in the old folder, put them into `/etc/claude-desktop-ssh.new` now, from your own copies and not from the old folder.
>
> 4. Swap the folders. The old one is kept as `/etc/claude-desktop-ssh.old`:
>
>    ```bash theme={null}
>    test -d /etc/claude-desktop-ssh.new &&
>    mv -fT /etc/claude-desktop-ssh /etc/claude-desktop-ssh.old &&
>    mv -fT /etc/claude-desktop-ssh.new /etc/claude-desktop-ssh && echo swapped
>    ```
>
>    * If the commands print neither `swapped` nor an error, the new folder wasn't there. Repeat every step from step 1.
>    * If `mv` can't overwrite `/etc/claude-desktop-ssh.old`, rename that folder and run the three lines again.
>    * If `mv` says `Device or resource busy`, unmount what is mounted on the folder, take it out of `/etc/fstab`, and run the three lines again.
>    * If `mv` says that there is no `/etc/claude-desktop-ssh`, run the last line.
>
> 5. Restart any container or sandbox into which the folder is mounted.
>
> To remove the old folder, as root:
>
> 1. If `ls -ld /etc/claude-desktop-ssh.old` shows a link, run `rm /etc/claude-desktop-ssh.old`, with no slash at the end, and skip the remaining steps.
> 2. Close the folder to other accounts with `[ ! -L /etc/claude-desktop-ssh.old ] && chown root:root /etc/claude-desktop-ssh.old && chmod 0700 /etc/claude-desktop-ssh.old`.
> 3. Unmount whatever `grep ' /etc/claude-desktop-ssh\.old' /proc/self/mountinfo` lists. Otherwise, removing the folder empties those mounts.
> 4. Once you no longer need the folder, and after the host's next restart, run `rm -rf -- /etc/claude-desktop-ssh.old`.

## Resume is missing or fails on an SSH host

If `/resume` is missing from the slash menu, check the following:

* The device has the [Claude Desktop version that `/resume` requires](/docs/third-party/claude-desktop/ssh-bedrock#resume-a-session-that-is-saved-on-the-host).
* The device [sends requests straight to Amazon Bedrock](/docs/third-party/claude-desktop/ssh-bedrock#where-resuming-a-saved-session-is-available). If it doesn't, users can run `claude --resume` in a terminal on the host.
* On a version before 18.19841.0, the user is in a new session and hasn't sent a message yet.

### The list of saved sessions fails to load

* **`Your organization's settings don't allow resuming sessions from this host or folder.`** Check that `sshHostAllowlist` allows the host, that `allowedWorkspaceFolders` allows the folder, and that the credential kind [works on a remote host](/docs/third-party/claude-desktop/ssh-remote-sessions#inference-credentials-on-the-remote-host).
* **`Can't list this host's sessions.`** The host doesn't [hold the session to Amazon Bedrock](/docs/third-party/claude-desktop/ssh-bedrock#where-resuming-a-saved-session-is-available). Check first whether its managed settings lack both `"parentSettingsBehavior": "merge"` and an `allowedProviders` list. For other causes, [check the log](#find-why-resume-refuses-a-host).
* **`Sessions on this host can't be listed.`** The device or the host doesn't [qualify](/docs/third-party/claude-desktop/ssh-bedrock#where-resuming-a-saved-session-is-available), for example because the host runs Windows. For other causes, [check the log](#find-why-resume-refuses-a-host).
* **`Couldn't load sessions from the host.`** The connection is down, or the host gave no usable answer. Have the user select **Try again**. If the message returns, [check the log](#find-why-resume-refuses-a-host), and check that any launcher [answers correctly and in time](/docs/third-party/claude-desktop/ssh-bedrock#resume-through-a-corporate-launcher).

### A saved session is missing from the list

If the list is empty (`No Claude Code sessions found in this folder on the host.`) or lacks a session, check for these causes:

* Claude Desktop already has the session for this host, in the sidebar or archived.
* The session was saved for another folder, even a subfolder. The list covers the real path of the folder that the user picked, and that folder's Claude Code worktrees.
* A program started the session, for example with `claude -p`.
* The folder has many newer session files, or the session's file is over 64 MiB, is too slow to check, or holds another provider's reply. The user can see `Only recent sessions that ran on Amazon Bedrock are listed.` Have them resume the session in a terminal on the host.
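
To check the size limit, you can list the session files over 64 MiB as the SSH user on the host. This is a minimal sketch that assumes session files end in `.jsonl` under `~/.claude/projects`. `large_session_files` is a hypothetical helper.

```bash
# Hypothetical helper: list session files larger than 64 MiB (65536 KiB).
# Assumes that session files end in .jsonl.
large_session_files() {
  find "${1:-$HOME/.claude/projects}" -type f -name '*.jsonl' -size +65536k
}

# Usage on the host:
#   large_session_files
```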

### The selected session fails to resume

A failure at the first message can appear on the card `Couldn't start Claude Code on <host>`. If the card is titled `Something went wrong`, have the user try again to see the reason.

* **`Couldn't resume that session.`** Check the [conditions for resuming](/docs/third-party/claude-desktop/ssh-bedrock#where-resuming-a-saved-session-is-available).

* **`This session can only continue on Amazon Bedrock.`** (`Claude Code wasn't started, because this session can only continue on Amazon Bedrock.`) Check that the device, the host, and the session file still meet the [conditions for resuming](/docs/third-party/claude-desktop/ssh-bedrock#where-resuming-a-saved-session-is-available).

* **`That session's file is missing or didn't pass a safety check.`** Check that the file exists under `~/.claude/projects` on the host, and check its [owner and mode](/docs/third-party/claude-desktop/ssh-bedrock#security-limits-of-a-resumed-session).

* **`The host says that another user owns or can change that session's file`**: check the file's owner and mode under `~/.claude/projects`. For example, `sudo claude` might have written the file as root, or its mode might be `0664`.

* **`This session's file or folder on the host is missing or didn't pass a safety check.`** Check that the folder that the session ran in exists and that the SSH user can enter it. Then check that the file exists under `~/.claude/projects`, and check its owner and mode.

  At the first message, Claude Desktop checks the session's files again, and refuses one that records a deferred tool call. The details read `Claude Code wasn't started, because this session's file on the host couldn't be checked, can be changed by another user, or holds a command that would run by itself.`

* **`Claude Code on <host> had no working credentials`**: have the user sign in again on the host, for example to the company sign-in behind the launcher's credential, then select **Try again**.

* **`A check on the host didn't finish.`** (`Claude Code wasn't started, because a check on the host didn't finish.`) Have the user try again. If the message returns and you have a launcher, [check the launcher](/docs/third-party/claude-desktop/ssh-bedrock#resume-through-a-corporate-launcher).

* **`Resumed sessions need Amazon Bedrock's own address, which isn't set on the host.`** Before Claude Desktop 19.9903.0, the message starts `A resumed session can only use Amazon Bedrock's own address`. Apply the fix that matches, or have the user start a new session or resume this one in a terminal on the host:
  * If the launcher points requests at a proxy or gateway, have it send resumed sessions to Amazon Bedrock's own address.
  * If `AWS_ENDPOINT_URL`, `AWS_ENDPOINT_URL_BEDROCK`, or `AWS_ENDPOINT_URL_BEDROCK_RUNTIME` in the SSH user's environment on the host isn't an Amazon Bedrock endpoint, unset the variable.
  * Don't widen `allowedProviders` in the host's managed settings unless a new session fails too. In that case, add the provider in use to the list, and no provider other than `bedrock` and `mantle`.
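
The owner, mode, and endpoint checks in this list can be run as the SSH user on the host. This is a minimal sketch with two hypothetical helpers. It assumes that session files end in `.jsonl`, and the app's own safety check can be stricter.

```bash
# Hypothetical helper: list session files that another user owns, or that the
# group or others can write to. Assumes that session files end in .jsonl.
unsafe_session_files() {
  find "${1:-$HOME/.claude/projects}" -type f -name '*.jsonl' \
    \( ! -user "$(id -u)" -o -perm -0020 -o -perm -0002 \)
}

# Hypothetical helper: print the three endpoint variables, if they are set.
endpoint_overrides() {
  env | grep -E '^AWS_ENDPOINT_URL(_BEDROCK(_RUNTIME)?)?=' || true
}

# Usage on the host:
#   unsafe_session_files
#   endpoint_overrides
```

Interactive and non-interactive shells can read different startup files, so check the variables in both.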

### Find why resume refuses a host

For a Linux or macOS host, open `main.log` in the device's [logs directory](/docs/third-party/claude-desktop/data-storage#where-data-lives), and find the newest line that contains `[SSH] Whether conversations on <host> may be resumed here:`. Before Claude Desktop 18.19841.0, look for `[SSH] Whether Claude Code on <host> goes to Amazon Bedrock and is held to it:`.

The line's last word gives the result:

| The line ends in | What it means |
| - | - |
| `bound` | The host qualifies |
| `other_provider` | Claude Code on the host, started through the launcher if there is one, names a provider other than Amazon Bedrock |
| `no_list_in_force` | No provider list is in force on the host: its managed settings lack both `"parentSettingsBehavior": "merge"` and an `allowedProviders` list, or a launcher doesn't pass on every option |
| `wider_list_in_force` | The `allowedProviders` list in the host's managed settings holds more than `bedrock` and `mantle` |
| `install_lacks_launcher`, `host_goes_by_launcher`, `launcher_file` | The host has a launcher that locates Claude Code itself |
| `install_lacks_bedrock` | The device isn't set up to send requests straight to Amazon Bedrock |
| `preinstalled` | The device has `sshHostProgramsPreinstalled` on |
| `credential_stays_here` | The credential kind doesn't [work on a remote host](/docs/third-party/claude-desktop/ssh-remote-sessions#inference-credentials-on-the-remote-host), and the host's managed settings name no launcher |
| `timed_out`, `silence` | The host or the launcher took too long to answer |
| `run_failed`, `not_json`, `too_much` | `claude auth status --json` exited with an error, or printed something other than its answer |
| `launcher_not_told` | The host's managed settings can't be read, the launcher that they name can't be used, or the host gave no answer about it |
| `lost`, `no_claude_code`, `launcher_file_not_told` | The connection dropped, or the host hasn't yet said which Claude Code or launcher it has. Have the user try again |
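
To get that last word without reading the whole log, you can match both wordings of the line and keep the last match. This is a minimal sketch that assumes `main.log` appends newer lines at the end. `resume_verdict` is a hypothetical helper.

```bash
# Hypothetical helper: print the last word of the newest matching line.
# Arguments: the host name as the log writes it, and the path to main.log.
resume_verdict() {
  grep -F \
    -e "[SSH] Whether conversations on $1 may be resumed here:" \
    -e "[SSH] Whether Claude Code on $1 goes to Amazon Bedrock and is held to it:" \
    "$2" |
    tail -n 1 | tr -d '\r' | awk '{ print $NF }'
}

# Usage in the logs directory, with your own host in place of build01:
#   resume_verdict build01 main.log
```

Empty output means that no line in the log matches that host name.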