# Prepare Windows devices for SSH remote sessions
Source: https://claude.com/docs/third-party/claude-desktop/ssh-windows

Set up Microsoft OpenSSH, Git for Windows, or a per-user OpenSSH client for SSH remote sessions from Windows devices

A Windows device connects to the host of an [SSH remote session](/docs/third-party/claude-desktop/ssh-remote-sessions) through an OpenSSH client or Claude Desktop's built-in SSH client. The [settings for the SSH client](/docs/third-party/claude-desktop/ssh-clients) apply to Windows devices too.

## Prepare Windows devices for the OpenSSH client

With Claude Desktop 4.16336.0 or later, a Windows device uses its OpenSSH client for new hosts by default. Hosts that the device already connects to [stay on the built-in client](#when-windows-devices-use-the-built-in-client). Earlier versions default to the built-in client for every host.

1. Choose a client with [`sshTransport`](/docs/third-party/claude-desktop/configuration#sshtransport):
   * **OpenSSH for new hosts and new PCs**: leave the key unset.
   * **OpenSSH for every host**: set the key to `system-openssh`.
   * **The built-in client for every host**: set the key to `builtin`. If `sshClientPath` starts with `%LOCALAPPDATA%\`, remove `sshClientPath`. Otherwise, SSH connections fail.
2. Unless you chose `builtin`, check the [OpenSSH client requirements](#openssh-client-requirements-on-windows) and decide whether to allow [saved passwords](#saved-passwords).
3. If you set `sshTransport`, [deliver the setting](#deliver-the-sshtransport-setting).
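
Before you deliver the settings, you can check them for the combination that breaks connections. This minimal sketch assumes that the planned settings are a flat dictionary and that the values named on this page are the only valid ones. The function name `check_ssh_settings` is hypothetical.

```python
# Assumption: only the sshTransport values named on this page are valid.
KNOWN_TRANSPORTS = (None, "auto", "system-openssh", "builtin")


def check_ssh_settings(settings):
    """Hypothetical helper: return a list of problems in the planned settings."""
    problems = []
    transport = settings.get("sshTransport")  # None means the key is unset
    client_path = settings.get("sshClientPath", "")

    if transport not in KNOWN_TRANSPORTS:
        problems.append("unknown sshTransport value")

    # A per-user path works only together with system-openssh.
    per_user = client_path.upper().startswith("%LOCALAPPDATA%\\")
    if per_user and transport != "system-openssh":
        problems.append("per-user sshClientPath needs system-openssh")

    return problems
```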

### Deliver the sshTransport setting

If you use a [bootstrap server](/docs/third-party/claude-desktop/bootstrap) or the Enterprise Admin Console, set your `sshTransport` and `sshClientPath` values there, not only in the registry. An available bootstrap response or the console's configuration replaces both registry values, even if it leaves the keys out.

Values from the server or the console also reach the macOS and Linux devices that it serves. On those devices, `builtin` switches to the built-in client, and a Windows path in `sshClientPath` makes SSH connections fail.

* **Bootstrap server**: return Windows-specific values to Windows devices only. If a response leaves out one of these keys and the registry sets it, Claude Desktop 4.29.0 or later writes `the device profile sets` and the key's name to `ssh.log` in the [logs directory](/docs/third-party/claude-desktop/data-storage#where-data-lives).
* **Enterprise Admin Console**: a client that isn't Microsoft's, or a path that starts with `%LOCALAPPDATA%\`, doesn't connect when it comes from the console. See [Devices that move to an admin console organization](/docs/third-party/claude-desktop/ssh-access#devices-that-move-to-an-admin-console-organization).

An open app applies an `sshTransport` change in the registry at its next configuration check. For a new value from a bootstrap server or the console, an open app applies only `builtin`, and only after two configuration checks in a row return it. Other values apply, at the latest, once the app has been reopened and has downloaded the configuration.
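
To estimate when a change reaches an app that stays open, you can model these timing rules. This is a simplified sketch of the behavior described here, not the app's code. The function name and the `source` labels are hypothetical.

```python
def transport_after_checks(current, source, checks):
    """Hypothetical model: the value in effect after each configuration check.

    Assumption: `source` is "registry", "bootstrap", or "console", and the
    app stays open for all checks.
    """
    in_effect = []
    previous = None
    for value in checks:
        if source == "registry":
            current = value  # registry changes apply at the next check
        elif value == "builtin" and previous == "builtin":
            current = value  # needs two checks in a row that return builtin
        previous = value
        in_effect.append(current)
    return in_effect
```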

To apply a change immediately on a Windows device, have the user quit and reopen Claude Desktop. A connected host keeps its client until the connection drops, which can take days. The reopened app can [fail to rejoin the engine](/docs/third-party/claude-desktop/ssh-disconnects#reconnect-to-a-running-session), which cuts short any turn that is still running on the host.

Going back to `builtin` doesn't undo anything that was written while the OpenSSH client was in use. Saved passwords, new entries in the user's `known_hosts` file, and [tightened access lists on key files](#check-key-files) all remain.

## OpenSSH client requirements on Windows

The device needs a usable OpenSSH client, and your security software has to let that client run.

### Check the client version

Unless you set [`sshClientPath`](/docs/third-party/claude-desktop/configuration#sshclientpath), a usable client is Microsoft OpenSSH (Win32-OpenSSH) 9.4 or later.

1. Signed in as the user, run `ssh -V` in a Command Prompt window. Look for a version that starts with `OpenSSH_for_Windows_` and is 9.4 or later.
2. If you see anything else, run `ssh.exe -V` in `%SystemRoot%\System32\OpenSSH`, and then in `%ProgramFiles%\OpenSSH`. Claude Desktop uses the first usable client on the `PATH`, then in those folders in that order.
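
To run this check on many devices, you can script the same search order. This minimal sketch only compares version numbers, so treat its result as an estimate of what Claude Desktop picks. The function names are hypothetical.

```python
import os
import re
import subprocess


def is_usable(banner):
    """Hypothetical helper: True for Microsoft OpenSSH 9.4 or later."""
    match = re.match(r"OpenSSH_for_Windows_(\d+)\.(\d+)", banner.strip())
    if match is None:
        return False
    # Compare numbers, not strings, so that 10.0 ranks above 9.4.
    return (int(match.group(1)), int(match.group(2))) >= (9, 4)


def first_usable_client():
    """Hypothetical helper: search the PATH, then the two fixed folders."""
    folders = [d for d in os.environ.get("PATH", "").split(os.pathsep) if d]
    folders.append(os.path.expandvars(r"%SystemRoot%\System32\OpenSSH"))
    folders.append(os.path.expandvars(r"%ProgramFiles%\OpenSSH"))
    for folder in folders:
        path = os.path.join(folder, "ssh.exe")
        if not os.path.isfile(path):
            continue
        try:
            result = subprocess.run([path, "-V"], capture_output=True, text=True)
        except OSError:
            continue  # Windows refused to start this program
        # ssh -V writes its version to standard error.
        if is_usable(result.stderr or result.stdout):
            return path
    return None
```

Call `first_usable_client()` while signed in as the user, because the `PATH` differs between accounts.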

If you set `sshClientPath`, check that program instead. With `sshTransport` set to `system-openssh`, the program can also be [a client that isn't Microsoft's](#use-the-openssh-client-of-git-for-windows).

### Install a usable client

If a device has no usable client, install one:

1. Add the **OpenSSH Client** optional feature in Windows and install pending Windows updates, or install [Microsoft's newer build](https://learn.microsoft.com/en-us/troubleshoot/windows-server/system-management-components/upgrade-in-box-openssh-to-latest-openssh-release).
2. Check the version again, then have the user quit and reopen Claude Desktop.
3. To [move the hosts that the device already uses](#move-a-host-to-the-openssh-client) to the new client, set `sshTransport` to `system-openssh`.

### Allow the programs in application control

Allow these programs in your application control policy:

* **The OpenSSH client**: allow the `ssh.exe` that the [version check](#check-the-client-version) found, and the `ssh-keygen.exe` beside it.
* **Claude Desktop's sign-in helpers**: allow `claude-ssh-askpass.exe`, `claude-ssh-broker.exe`, and `claude-ssh-proxy.exe` by their publisher, `Anthropic, PBC`, because their folder changes with each update. Let the rule match any product name and any file version.

If [Windows refuses to start the helpers](/docs/third-party/claude-desktop/ssh-troubleshooting#this-computer-won%E2%80%99t-start-claude%E2%80%99s-ssh-sign-in-helper), `ssh` can't show its prompts, and it refuses a host whose key isn't on record.

### Allow the programs in firewalls and endpoint security

Allow `ssh.exe` outbound wherever you allow Claude Desktop. If `ssh.exe` starts but can't reach the network, its connections fail or time out, and the built-in client doesn't take over. The error points to the network or the host, not to `ssh.exe`.

Until you can allow `ssh.exe`, [set `sshTransport`](#deliver-the-sshtransport-setting) to `builtin` for Windows devices only. The session's terminal stays blocked, because it runs `ssh.exe` with either client.

If your security software blocks a sign-in helper after a Claude Desktop update, see [Endpoint security software](/docs/third-party/claude-desktop/installation-troubleshooting#endpoint-security-software).

### Check key files

`ssh` ignores a private key file that any account other than the user, SYSTEM, or Administrators can read. After a sign-in fails because of such a file, Claude Desktop tightens the file's access list where it can, and connects again. `ssh.log` records the list before and after the change.
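
To find such files in advance, compare each file's readers with the three allowed accounts. This sketch assumes that your inventory tool already lists the security identifiers (SIDs) with read access. The function name `extra_readers` is hypothetical.

```python
SYSTEM_SID = "S-1-5-18"              # well-known SID of SYSTEM
ADMINISTRATORS_SID = "S-1-5-32-544"  # well-known SID of Administrators


def extra_readers(reader_sids, user_sid):
    """Hypothetical helper: return readers that make ssh ignore the key.

    Assumption: `reader_sids` lists every SID that can read the key file.
    """
    allowed = {user_sid, SYSTEM_SID, ADMINISTRATORS_SID}
    return sorted(set(reader_sids) - allowed)
```

An empty list means that only the allowed accounts can read the file.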

> [accordion] PuTTY key files (.ppk)
>
> `ssh` doesn't read `.ppk` files. If a connection's identity file in the app is a `.ppk` file, Claude Desktop 18.35363.0 or later gives `ssh` a copy in OpenSSH format, unless that file keeps the host [on the built-in client](#when-windows-devices-use-the-built-in-client).
>
> Claude Desktop keeps the copy in the `ssh\ppk-keys` folder of its [application-data directory](/docs/third-party/claude-desktop/data-storage#where-data-lives) for as long as a saved connection names the `.ppk` file. Only the user, SYSTEM, and Administrators can open the copy. If the key has a passphrase, the copy is encrypted with the same passphrase. Otherwise, the copy isn't encrypted.
>
> In the following cases, Claude Desktop doesn't convert the key. Export it in OpenSSH format, and have the user select the exported file as the connection's identity file.
>
> * The key has no passphrase, and its file is on a network share, on a different drive from the application-data directory, or encrypted by Windows.
> * Only `~/.ssh/config` names the file.
> * The device runs a version of Claude Desktop before 18.35363.0.
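
The `.ppk` rules can be written as one check that tells you which keys need a manual export. This is a sketch of the listed cases only, and the function and parameter names are hypothetical.

```python
def needs_manual_export(app_version, named_in_app, has_passphrase,
                        on_network_share=False, on_other_drive=False,
                        windows_encrypted=False):
    """Hypothetical helper: True if the .ppk key must be exported by hand.

    Assumption: `app_version` is a tuple of integers, such as (18, 35363, 0).
    """
    if app_version < (18, 35363, 0):
        return True  # this version doesn't convert keys
    if not named_in_app:
        return True  # only ~/.ssh/config names the file
    # The file's location matters only for a key with no passphrase.
    risky_location = on_network_share or on_other_drive or windows_encrypted
    return not has_passphrase and risky_location
```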

### Check SSH configuration files

Connections fail if `ssh` rejects the user's `~/.ssh/config`. To test the file, run `ssh -G build01.corp.example.com` with your own host, as the user in a Command Prompt window. Use the client's full path if it isn't the first `ssh` on the `PATH`. If `ssh` accepts the file, it prints the host's settings.
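
The same test can run from a script. This minimal sketch treats a nonzero exit code as a rejected file and collects the printed settings. The function names are hypothetical.

```python
import subprocess


def parse_settings(output):
    """Hypothetical helper: turn `ssh -G` output into {keyword: [values]}."""
    settings = {}
    for line in output.splitlines():
        keyword, _, value = line.partition(" ")
        if keyword:
            # A keyword such as identityfile can appear more than once.
            settings.setdefault(keyword, []).append(value)
    return settings


def check_config(host, ssh="ssh"):
    """Hypothetical helper: raise an error if ssh rejects the configuration."""
    result = subprocess.run([ssh, "-G", host], capture_output=True, text=True)
    if result.returncode != 0:
        raise RuntimeError(result.stderr.strip())
    return parse_settings(result.stdout)
```

For example, call `check_config("build01.corp.example.com")` with your own host, and pass the client's full path as `ssh` if needed.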

## Sign-ins with the OpenSSH client on Windows

With the OpenSSH client, a Windows device signs in at least twice each time it connects or reconnects, and once more for each terminal. If the host also runs Windows, each connection needs at least one more sign-in.

* **Login limits**: the sign-ins stay open together, so leave room for them in any per-user login limit on the host.
* **Load balancers and round-robin DNS**: send all connections from one device to the same machine.
* **Prompts**: Claude Desktop repeats a typed password or key passphrase for the other sign-ins of that connection. A host that asks for a one-time code, a push approval, or a security key touch asks again at each sign-in.
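
To size a login limit, add up the minimum counts. This sketch gives a lower bound for one device and one host, so leave extra room above it. The function name `min_sign_ins` is hypothetical.

```python
def min_sign_ins(terminals, windows_host):
    """Hypothetical helper: lower bound on sign-ins for one connection."""
    count = 2           # at least two for each connect or reconnect
    count += terminals  # one more for each terminal
    if windows_host:
        count += 1      # at least one more for a Windows host
    return count
```

For example, a Windows host with two terminals needs at least 2 + 2 + 1 = 5 sign-ins, and a host that asks for a one-time code asks at each of them.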

### Saved passwords

When the session's host asks for the account password, the sign-in dialog has a **Remember password for `<host>`** checkbox.

To turn off saved passwords, set [`disableSshSavedPasswords`](https://code.claude.com/docs/en/desktop#managed-settings) to `true` before devices start to use the OpenSSH client. Follow [Add a key to Claude Code managed settings](/docs/third-party/claude-desktop/ssh-access#add-a-key-to-claude-code-managed-settings) to put the setting on the device. Neither the Enterprise Admin Console nor a bootstrap server can deliver the setting.

With the setting on, the dialog has no checkbox, and the app doesn't use saved passwords when it connects to a host. The setting doesn't delete those passwords.
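
If you deliver managed settings as JSON, add the key without dropping the keys that are already there. This sketch leaves out where the settings are stored. The function name `turn_off_saved_passwords` is hypothetical.

```python
import json


def turn_off_saved_passwords(existing_json):
    """Hypothetical helper: add the key and keep all other settings."""
    settings = json.loads(existing_json) if existing_json.strip() else {}
    settings["disableSshSavedPasswords"] = True  # JSON true, not the string "true"
    return json.dumps(settings, indent=2)
```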

> [accordion] Delete a saved password
>
> Have the user follow these steps:
>
> 1. In the [environment picker](https://code.claude.com/docs/en/desktop#start-a-session), hover over the connection and click its gear icon.
> 2. Click **Edit connection…** if it appears.
> 3. Next to **Password saved**, click **Forget**.
>
> Removing the connection in the app also deletes its saved password, unless another connection in the app has the same **SSH host** and **SSH port**.
>
> If **Forget** is hidden on a version before Claude Desktop 18.19841.0, have the user remove the connection instead, or update Claude Desktop if the connection comes from `sshConfigs`.

## When Windows devices use the built-in client

With `sshTransport` unset or `auto`, a host that the device has reached only with the built-in client stays on that client, unless the cause was [temporary](#other-cases-that-use-the-built-in-client). A device with no usable OpenSSH client and no `sshClientPath` uses the built-in client for every connection, whatever `sshTransport` says.
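
These two rules can be sketched as a short decision. The model is simplified: it leaves out `.ppk` files, blocked helpers, temporary causes, and the conditions for a named client. The function and parameter names are hypothetical.

```python
def expected_client(transport, has_usable_openssh, has_client_path, host_kept):
    """Hypothetical model: which client a host is expected to use.

    Assumption: `host_kept` is True if the device has reached the host only
    with the built-in client, for a cause that wasn't temporary.
    """
    if not has_usable_openssh and not has_client_path:
        return "builtin"  # sshTransport doesn't matter in this case
    if transport == "builtin":
        return "builtin"
    if transport == "system-openssh":
        return "openssh"
    # sshTransport is unset (None) or "auto".
    return "builtin" if host_kept else "openssh"
```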

The built-in client's [host key check](/docs/third-party/claude-desktop/ssh-clients#host-key-checks-with-the-built-in-client) reads the user's `known_hosts` file alone, not the system-wide one or a `RevokedHostKeys` file. To use `ssh`'s own check, [move hosts to the OpenSSH client](#move-a-host-to-the-openssh-client).

> [accordion] Other cases that use the built-in client
>
> With `sshTransport` unset or `auto`, the app also uses the built-in client in these cases, and in those under [Choose the SSH client](/docs/third-party/claude-desktop/ssh-clients#choose-the-ssh-client):
>
> * The host's identity file in the app is a PuTTY `.ppk` file that the built-in client can read, such as a version 2 RSA key with no passphrase.
> * The host asks for a password or a one-time code while a user waits, and Windows doesn't let the app start its sign-in helper.
> * `sshClientPath` names a client that isn't Microsoft OpenSSH 9.4 or later, and doesn't [start with `%LOCALAPPDATA%\`](#use-an-openssh-client-installed-per-user). The app still runs that program to read the user's SSH configuration and to run the session's terminal.
>
> These cases are temporary, and don't keep a new host on the built-in client:
>
> * The configuration from the Enterprise Admin Console or a bootstrap server hasn't loaded yet at this launch. If your bootstrap response sets `system-openssh`, set it in the registry too, so that it applies in this case.
> * The app can't read its record of earlier connections.
> * Windows won't start `ssh.exe`, or the program in `sshClientPath` gives no answer.

> [accordion] Find which client connected
>
> Search `ssh.log` in the [logs directory](/docs/third-party/claude-desktop/data-storage#where-data-lives) for `master ready for` (the OpenSSH client) or `[SSH2Connection] Connected to` (the built-in client). If both appear for one connection, the later one counts.
>
> To find out why that client was used, search for `this connection attempt uses`. For example, that line ends with `host_kept` for a host that the device was already using.
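
The log search can be scripted with the same search strings. This sketch assumes that you pass only the lines for one connection, in the order they were written. The function name `connected_client` is hypothetical.

```python
def connected_client(lines):
    """Hypothetical helper: return (client, reason line) for one connection.

    Assumption: `lines` holds the ssh.log lines of one connection, oldest first.
    """
    client = None
    reason = None
    for line in lines:
        # Later matches overwrite earlier ones, so the last one counts.
        if "master ready for" in line:
            client = "openssh"
        elif "[SSH2Connection] Connected to" in line:
            client = "builtin"
        if "this connection attempt uses" in line:
            reason = line.strip()
    return client, reason
```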

### Move a host to the OpenSSH client

On a device with a usable OpenSSH client, set `sshTransport` to `system-openssh`. After one connection succeeds with that setting, earlier use doesn't keep any host on the built-in client, even if you remove the setting. Users can't move a host by editing its saved connection, or by removing the connection and adding it again at the same address.

A host that is given a jump host also moves to the OpenSSH client, at its first connection after the user quits and reopens Claude Desktop. Until then, the built-in client connects to the host without the jump host.

## Use the OpenSSH client of Git for Windows

With Claude Desktop 3.6556.1 or later, you can name an OpenSSH client that isn't Microsoft's, such as the `ssh.exe` of Git for Windows. Claude Desktop never uses such a client for the connection just because it is first on the `PATH`. Name another client only on devices with one user, not on devices that several users share.

1. Install the client before you deliver the settings. On a device that lacks the file, every SSH connection fails, and the built-in client doesn't take over.
2. In your application control policy, allow the client, the `ssh-keygen.exe` beside it, and the [sign-in helpers](#allow-the-programs-in-application-control).
3. In [machine policy](/docs/third-party/claude-desktop/mdm#4-deploy-the-configuration) (`HKLM\SOFTWARE\Policies\Claude`), set [`sshClientPath`](/docs/third-party/claude-desktop/configuration#sshclientpath) to the client's absolute path and [`sshTransport`](/docs/third-party/claude-desktop/configuration#sshtransport) to `system-openssh`.
4. If you use a bootstrap server, [return both settings](#deliver-the-sshtransport-setting) to Windows devices. A response that leaves out `sshClientPath` cancels your choice of client.

The client makes the connection only if both settings are in place and all of these conditions hold:

* **Folder**: the client is an `.exe` file under Program Files or Program Files (x86). With Claude Desktop 4.4212.0 or later, the path must still resolve to one of those folders with every link and junction followed. For `AppData\Local`, see [Use an OpenSSH client installed per user](#use-an-openssh-client-installed-per-user).
* **Version**: the client is OpenSSH 8.5 or later and accepts the options that Claude Desktop passes, as a current Git for Windows does. To see the version, run the client with `-V` in a Command Prompt window, for example `"C:\Program Files\Git\usr\bin\ssh.exe" -V`.
* **Source of both settings**: both values come from machine policy, or from the bootstrap server that machine policy names. Values from a user's own configuration file or from `HKCU` don't count. Neither do values from an admin console organization that a user's own sign-in points the device to.
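
You can check most of these conditions before rollout. This sketch assumes that Program Files is on drive `C:` and that you pass a path with links and junctions already followed. It can't tell whether the client accepts the options that Claude Desktop passes. The function name and the source labels are hypothetical.

```python
import re
from pathlib import PureWindowsPath

# Assumption: Program Files is on drive C:.
PROGRAM_DIRS = (
    PureWindowsPath(r"C:\Program Files"),
    PureWindowsPath(r"C:\Program Files (x86)"),
)
# Hypothetical labels: machine policy, or the bootstrap server it names.
TRUSTED_SOURCES = {"machine-policy", "policy-bootstrap"}


def failed_conditions(resolved_path, banner, path_source, transport_source):
    """Hypothetical helper: return the names of the conditions that fail."""
    failed = []
    path = PureWindowsPath(resolved_path)  # compares without regard to case
    in_program_dir = any(d in path.parents for d in PROGRAM_DIRS)
    if path.suffix.lower() != ".exe" or not in_program_dir:
        failed.append("Folder")

    match = re.match(r"OpenSSH_(?:for_Windows_)?(\d+)\.(\d+)", banner.strip())
    if match is None or (int(match.group(1)), int(match.group(2))) < (8, 5):
        failed.append("Version")

    if not {path_source, transport_source} <= TRUSTED_SOURCES:
        failed.append("Source of both settings")
    return failed
```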

### SSH files and prompts with a named client

With a client that isn't Microsoft's, plan for these differences:

* **SSH files**: the client uses the `.ssh` folder of the user's Windows profile. Git Bash can use another folder, so a key or `known_hosts` entry that works in Git Bash can be missing for Claude Desktop. For system-wide settings, the client reads `etc\ssh` under Git's folder, not `%ProgramData%\ssh`.
* **Prompts**: Claude Desktop asks for a password, a one-time code, or a key passphrase only on a direct connection. A connection is direct if the SSH configuration gives the host no jump host, `ProxyCommand`, `KnownHostsCommand`, `PKCS11Provider`, or `SecurityKeyProvider`, and has no `Match exec` line. Prompts also need a working `ssh-keygen.exe` beside the client.

When Claude Desktop can't ask, only an SSH key that needs nothing typed signs in. A sign-in that needs a prompt fails with the card "Ask your IT team about your organization's SSH program", and `ssh.log` names the cause.
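
To spot configurations that can turn off prompts, scan the SSH configuration text for these keywords. This rough sketch assumes that a jump host is set with `ProxyJump`. It flags a keyword in any `Host` block and doesn't follow `Include` lines, so review what it finds. The function name `prompt_blockers` is hypothetical.

```python
import re

# Assumption: a jump host appears as ProxyJump.
BLOCKING_KEYWORDS = {
    "proxyjump", "proxycommand", "knownhostscommand",
    "pkcs11provider", "securitykeyprovider",
}


def prompt_blockers(config_text):
    """Hypothetical helper: return lines that can make a connection not direct."""
    found = []
    for line in config_text.splitlines():
        # Keywords ignore case and end at whitespace or "=". Comments don't match.
        match = re.match(r"\s*(\w+)[\s=]+(.*)", line)
        if match is None:
            continue
        keyword, arguments = match.group(1).lower(), match.group(2)
        is_match_exec = keyword == "match" and re.search(
            r"(^|\s)!?exec(\s|=|$)", arguments, re.IGNORECASE)
        if keyword in BLOCKING_KEYWORDS or is_match_exec:
            found.append(line.strip())
    return found
```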

### Find why a named client fails

If `sshTransport` is `system-openssh` and a [condition](#use-the-openssh-client-of-git-for-windows) doesn't hold, connections fail with the card [Ask your IT team to fix the configured SSH program](/docs/third-party/claude-desktop/ssh-troubleshooting#ask-your-it-team-to-fix-the-configured-ssh-program). Select **View details** and read the `Claude needs:` line. If that line is missing or names only Microsoft's OpenSSH, read `ssh.log` in the [logs directory](/docs/third-party/claude-desktop/data-storage#where-data-lives).

With `system-openssh` and a named client, the built-in client tries the connection only if the named file exists and either Windows won't start it or it gives no answer when Claude Desktop tests it.

## Use an OpenSSH client installed per user

With Claude Desktop 4.4212.0 or later, you can name an OpenSSH client under each user's `AppData\Local` folder, such as a per-user copy of Git for Windows. Use a per-user client only on devices with one user, not on devices that several users share.

> [!WARNING]
>
> Install the client under Program Files where your packaging allows it. Under `AppData\Local`, the user, and any program that runs as the user, can replace the client and the files that it loads. On these devices, the user can get around `sshClientPath` and `sshHostAllowlist`. A replaced client also sees SSH passwords and key passphrases, saved passwords included, and everything that the session sends and receives.

1. Install the client, and update Claude Desktop. Versions before 4.4212.0 reject a per-user path, and every SSH connection on the device fails.
2. In your application control policy, allow the client and the `ssh-keygen.exe` beside it.
3. In machine policy (`HKLM\SOFTWARE\Policies\Claude`), set [`sshTransport`](/docs/third-party/claude-desktop/configuration#sshtransport) to `system-openssh`. Set [`sshClientPath`](/docs/third-party/claude-desktop/configuration#sshclientpath) to a path that starts with `%LOCALAPPDATA%\`, such as `%LOCALAPPDATA%\Programs\Git\usr\bin\ssh.exe`. Write it as `REG_SZ`, not `REG_EXPAND_SZ`.
4. Read the path back from the registry, and check that your tool didn't expand the variable.
5. If you use a bootstrap server, [return both settings](#deliver-the-sshtransport-setting) to Windows devices only. In JSON, write each backslash twice.
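
Steps 3 to 5 can be sketched with Python's `winreg` module, which stores the string as given and doesn't expand the variable. The function names are hypothetical, and `write_policy` needs administrator rights on Windows.

```python
import json

POLICY_KEY = r"SOFTWARE\Policies\Claude"
SETTINGS = {
    "sshTransport": "system-openssh",
    "sshClientPath": r"%LOCALAPPDATA%\Programs\Git\usr\bin\ssh.exe",
}


def is_unexpanded(path):
    """Hypothetical helper: True if the variable is still in the path."""
    return path.startswith("%LOCALAPPDATA%\\")


def write_policy():
    """Hypothetical helper: write both values, then read the path back."""
    import winreg  # available on Windows only

    access = winreg.KEY_READ | winreg.KEY_WRITE
    with winreg.CreateKeyEx(winreg.HKEY_LOCAL_MACHINE, POLICY_KEY, 0, access) as key:
        for name, value in SETTINGS.items():
            winreg.SetValueEx(key, name, 0, winreg.REG_SZ, value)
        stored, value_type = winreg.QueryValueEx(key, "sshClientPath")
    return value_type == winreg.REG_SZ and is_unexpanded(stored)


def bootstrap_path_json():
    """Hypothetical helper: json.dumps writes each backslash twice."""
    return json.dumps(SETTINGS["sshClientPath"])
```

Building the registry value and the JSON from one constant keeps the two values identical.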

The client makes the connection only if it meets the **Version** and **Source of both settings** [conditions for Git for Windows](#use-the-openssh-client-of-git-for-windows), and all of these conditions too:

* **Value in machine policy**: machine policy holds the unexpanded path as a `REG_SZ` value. Claude Desktop accepts the value from a bootstrap response only if machine policy has the same value, character for character. It rejects a value from an [admin console organization](/docs/third-party/claude-desktop/admin-console), even if machine policy has the same value.
* **Real location**: with every link and junction followed, the path resolves to a file in `AppData\Local` under the signed-in user's profile folder. Claude Desktop checks where the client is, not who can write to its folder, so make sure that no other user can.
* **No administrator rights**: Claude Desktop runs without administrator rights.
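
The three per-user conditions can be modeled as one check. This sketch assumes that you pass a path with links and junctions already followed, and it doesn't check who can write to the folder. The function name, parameters, and source labels are hypothetical.

```python
from pathlib import PureWindowsPath


def per_user_client_allowed(source, value, policy_value, policy_type,
                            resolved_path, profile_folder, runs_as_admin):
    """Hypothetical model of the three per-user conditions.

    Assumption: `source` is "machine-policy", "bootstrap", or "admin-console".
    """
    # Value in machine policy: an unexpanded REG_SZ path.
    if policy_type != "REG_SZ" or not policy_value.startswith("%LOCALAPPDATA%\\"):
        return False
    if source == "admin-console":
        return False  # rejected even when the values match
    if source == "bootstrap" and value != policy_value:
        return False  # must match character for character

    # Real location: under AppData\Local in the signed-in user's profile.
    local = PureWindowsPath(profile_folder) / "AppData" / "Local"
    if local not in PureWindowsPath(resolved_path).parents:
        return False

    return not runs_as_admin
```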

The differences in [SSH files and prompts](#ssh-files-and-prompts-with-a-named-client) apply to a per-user client too.

After you change or remove the path, have users quit and reopen Claude Desktop, because a running app can keep using the old client. If the client's folder name contains a version number, change the path in machine policy and the bootstrap response together at each upgrade.

### Find why a per-user client fails

If a [condition](#use-an-openssh-client-installed-per-user) doesn't hold, or `sshTransport` is unset, `auto`, or `builtin`, connections fail with the card [Ask your IT team to fix the configured SSH program](/docs/third-party/claude-desktop/ssh-troubleshooting#ask-your-it-team-to-fix-the-configured-ssh-program). Select **View details** and read the `Claude needs:` line. If the card has no such line, read the `ssh:` line:

* **The line shows `%LOCALAPPDATA%`**: Claude Desktop rejected the value. For the cause, find the last line with `sshClientPath begins with` in `ssh.log` in the [logs directory](/docs/third-party/claude-desktop/data-storage#where-data-lives).
* **The line shows a path without the variable**: the user has no `.exe` file at that path.

A path in another account's folder, such as `C:\Windows\System32\config\systemprofile`, means that the tool that wrote the value expanded the variable.
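
A help desk script can sort the `ssh:` line into these causes. The function name and the returned labels are hypothetical.

```python
def likely_cause(ssh_line, profile_folder):
    """Hypothetical helper: classify the text of the card's ssh: line."""
    text = ssh_line.lower()  # Windows paths ignore case
    if "%localappdata%" in text:
        return "value rejected"
    # The trailing backslash keeps C:\Users\al from matching C:\Users\alex.
    own_folder = profile_folder.lower().rstrip("\\") + "\\"
    other_user = "\\users\\" in text and own_folder not in text
    # A path in another account's folder means the variable was expanded.
    if other_user or "\\config\\systemprofile\\" in text:
        return "variable expanded"
    return "file missing"
```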

> [accordion] Administrator rights, moved profiles, and blocked clients
>
> * **Administrator rights**: Claude Desktop has these rights when it is started as administrator, when it runs under the built-in Administrator account, and when an administrator runs it on a device with User Account Control turned off. It can also have them when a service, a scheduled task, or an SSH session starts it.
> * **Moved or mounted profiles**: Claude Desktop looks in `AppData\Local` under the user's profile folder, even if `LOCALAPPDATA` points elsewhere. It refuses a profile folder that is a UNC path. If you use profile containers, test one device first.
> * **A blocked client**: if application control blocks the client, the built-in client tries the connection, and `ssh.log` says that the program gave no answer. If the `ssh-keygen.exe` beside the client is blocked too, the connection fails.