# Show a status line
Source: https://claude.com/docs/third-party/claude-desktop/status-line

Show a status line above the message box in Claude Desktop on 3P: one line of your organization's own text, such as budget used, printed by a program you install.

The status line is one line of your organization's own text, such as budget used or a data-handling label, above the message box in the Claude and Code tabs. [Claude Desktop on third-party (3P)](/docs/third-party/claude-desktop/overview) runs a program that you install on the user's device and shows the first line the program prints.

![The Claude Desktop message box. Above it, right-aligned in small gray text, a ten-square bar and the words 82% of \$500 used this month. The first eight squares and the 82% are colored.](https://mintcdn.com/claude-ai/_XP3pgAHpW92TgGc/images/third-party/status-line-budget.png?fit=max\&auto=format\&n=_XP3pgAHpW92TgGc\&q=85\&s=1b85b3f879c80bb9cd03b7c192bf92fd)

A status line that shows budget use, with made-up data.

> [!NOTE]
>
> These cases are covered on other pages:
>
> * **A notice across the top of the app window, with no program to install**: set the [`banner`](/docs/third-party/claude-desktop/configuration#banner) key
> * **A message that each user can close, on the start screen or in a dialog**: set the [`organizationAnnouncement`](/docs/third-party/claude-desktop/configuration#organizationannouncement) key
> * **Your own message when your gateway blocks a user at a spend limit**: see [Block requests at a spend limit](/docs/third-party/claude-desktop/gateway-spend-limits#block-requests-at-a-spend-limit)

## Turn on the status line

The status line requires Claude Desktop 4.4212.0 or later and is off until you set the [`sessionStatusLine`](/docs/third-party/claude-desktop/configuration#sessionstatusline) key.

**1. Install the program**

Put the program where users can't change it. Claude Desktop runs it only from a location that meets these rules:

* **macOS and Linux**: root owns the file and every parent folder, with no write access for group or others, and the path isn't under `/home`, `/net`, or `/Volumes`
* **Windows**: the file is under `Program Files` or `Program Files (x86)` on the drive where Windows is installed

To try the [macOS and Linux sample](#sample-status-line-programs) on a test device, save it as `status-line` and run these commands in your terminal:

```bash theme={null}
sudo mkdir -p /opt/example/bin
sudo cp status-line /opt/example/bin/status-line
echo "410 500" | sudo tee /opt/example/budget.txt
sudo chown -R 0:0 /opt/example
sudo chmod 755 /opt/example /opt/example/bin /opt/example/bin/status-line
sudo chmod 644 /opt/example/budget.txt
```
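
To check a macOS or Linux path before you deploy, you can walk from the file up to `/` and test each level. This is a minimal sketch of the location rules as stated on this page, not Claude Desktop's own check. The `check_location` helper is hypothetical, it assumes a path with no symbolic links, and it ignores access control lists.

```sh
#!/bin/sh
# Hypothetical helper: reports each level of a path that breaks the location rules.
# Assumption: the path contains no symbolic links. ACLs aren't checked.
check_location() {
  path=$1
  case "$path" in
    /home/*|/net/*|/Volumes/*) echo "not allowed: $path"; return 1 ;;
    /*) ;;
    *) echo "not a full path: $path"; return 1 ;;
  esac
  [ -e "$path" ] || { echo "missing: $path"; return 1; }

  result=0
  while :; do
    # -prune tests only this entry. It matches if root isn't the owner,
    # or if group (020) or others (002) have write access.
    bad=$(find "$path" -prune \( ! -user root -o -perm -020 -o -perm -002 \) -print)
    if [ -n "$bad" ]; then
      echo "fix owner or mode: $path"
      result=1
    fi
    [ "$path" = / ] && break
    path=$(dirname "$path")
  done
  return "$result"
}

check_location /opt/example/bin/status-line && echo "location looks fine"
```

The loop includes `/opt` and `/` because one writable parent folder is enough to break the rule.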

**2. Set the key**

Set the key's `command` field to the program's full path, with no arguments or shell syntax:

```json theme={null}
{ "sessionStatusLine": { "command": "/opt/example/bin/status-line" } }
```

In JSON, double each backslash in a Windows path:

```json theme={null}
{ "sessionStatusLine": { "command": "C:\\Program Files\\Example\\status-line.ps1" } }
```

Add the key to the same [configuration source](/docs/third-party/claude-desktop/configuration-format#which-configuration-source-applies-on-a-device) as your other keys.

* **macOS profile or Windows registry**: write the value as a [JSON string](/docs/third-party/claude-desktop/configuration-format#value-types-in-a-profile-or-registry-policy)
* **Bootstrap server**: the key applies after the user approves it in a dialog, unless the device [trusts the server's values without prompting](/docs/third-party/claude-desktop/bootstrap#keys-that-require-user-consent)
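
If you generate profiles or policies from a script, you can build the JSON text from a plain path instead of escaping it by hand. This is a minimal sketch, assuming the string you store holds the key's value (the object with `command`) and the path has no control characters. The `status_line_value` helper is hypothetical.

```sh
#!/bin/sh
# Hypothetical helper: prints the key's value as one line of JSON.
# Assumption: the path contains no control characters.
status_line_value() {
  # Put a backslash before each backslash or double quote, as JSON requires.
  escaped=$(printf '%s\n' "$1" | sed 's/[\\"]/\\&/g')
  printf '{"command":"%s"}\n' "$escaped"
}

status_line_value '/opt/example/bin/status-line'
# {"command":"/opt/example/bin/status-line"}

status_line_value 'C:\Program Files\Example\status-line.ps1'
# {"command":"C:\\Program Files\\Example\\status-line.ps1"}
```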

In a macOS profile, a Windows registry policy, or the [Linux configuration file](/docs/third-party/claude-desktop/configuration-format#the-linux-configuration-file), set only `command`. If one configuration serves several operating systems, such as a bootstrap server's response, add `platformOverrides` with a `command` under `win32` (Windows), `darwin` (macOS), or `linux`.

Add `platformOverrides` only after every device has updated to 4.16336.0 or later. Earlier versions reject the whole key when it contains `platformOverrides` and show no status line. The top-level `command` is still required and runs on any system you don't list:

```json theme={null}
{
  "sessionStatusLine": {
    "command": "/opt/example/bin/status-line",
    "platformOverrides": {
      "win32": { "command": "C:\\Program Files\\Example\\status-line.ps1" }
    }
  }
}
```
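
If you script the version check across devices, compare each part of the version as a number: as text, `4.4212.0` sorts after `4.16336.0`, even though it's the earlier version. This is a minimal sketch, assuming versions always have three numeric parts. The `version_at_least` helper is hypothetical, and collecting each device's version is left to your own inventory tool.

```sh
#!/bin/sh
# Hypothetical helper: succeeds when the first version is the second or later.
# Assumption: both versions have three numeric parts, such as 4.16336.0.
version_at_least() {
  have=$1 need=$2
  for part in 1 2 3; do
    h=${have%%.*} n=${need%%.*}        # leading part of each version
    [ "$h" -gt "$n" ] && return 0
    [ "$h" -lt "$n" ] && return 1
    have=${have#*.} need=${need#*.}    # drop that part and compare the next
  done
  return 0                             # all three parts are equal
}

for version in 4.4212.0 4.16336.0; do
  if version_at_least "$version" 4.16336.0; then
    echo "$version: accepts platformOverrides"
  else
    echo "$version: update first"
  fi
done
# 4.4212.0: update first
# 4.16336.0: accepts platformOverrides
```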

**3. Restart Claude Desktop and check the line**

Quit and reopen Claude Desktop, then open an existing session, or start a new one and send a message. The line appears above the message box.

On Claude Desktop 4.16336.0 or later, if [`inferenceModelPricingEnabled`](/docs/third-party/claude-desktop/configuration#inferencemodelpricingenabled) is also on, the status line replaces the "Session cost (estimate)" line.

## Write the status line program

Claude Desktop starts the status line program with no arguments and no window, as the user who runs Claude Desktop.

* **File type**:
  * **macOS and Linux**: an executable file, such as a compiled program or a script that starts with `#!`. Claude Desktop doesn't check the interpreter that a `#!` line names, so also install that interpreter where users can't change it. Python also runs code from the user's folders unless you start it with `-I`, for example `#!/usr/bin/python3 -I`.
  * **Windows**: an `.exe` file or a `.ps1`, `.cmd`, or `.bat` script

* **Input**: one line of JSON on standard input, with the session ID, the model, and the [session cost](#session-cost-in-the-status-line-input). A field with no value is left out, so handle a missing `model` or `cost`. Later versions can add fields, so ignore any that the program doesn't use. Don't build a file path from these values.

  ```json theme={null}
  {"session_id":"local_1f0c2a9e-7b3d-4c58-9a16-5e2d8b40c7f3","model":{"id":"claude-sonnet-5","display_name":"Claude Sonnet 5"},"cost":{"total_cost_usd":1.24}}
  ```

* **Output**: the first non-empty line of standard output, read as UTF-8, up to 200 characters. Markup and links show as plain text. A line wider than the message box ends in "…" and shows in full on hover.

* **Colors**: text is gray by default. ANSI codes `31` to `36` and `91` to `96` each show red, green, yellow, blue, magenta, and cyan, in that order, and `0` or `39` returns to gray. Other colors show as gray, and style codes such as bold have no effect.

* **Paths**: on macOS and Linux, the working directory is `/` and `PATH` is `/usr/bin:/bin:/usr/sbin:/sbin`. On Windows, the working directory is `System32` and `PATH` holds the System32, Windows, and Windows PowerShell folders. Call tools outside those folders by their full path.

* **Environment**: the app's variables, minus `ANTHROPIC_*`, `CLAUDE_*`, `ELECTRON_*`, `GIT_*`, and variables that change which code a program loads, such as `PYTHONPATH` or `LD_LIBRARY_PATH`.

* **Time limit**: 10 seconds, after which Claude Desktop stops the program and anything it started.
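
The input, output, and color rules above can be combined in a short program that prints a data-handling label and adds the model name when one is present. This is a minimal sketch, assuming the input is compact JSON like the sample and the display name contains no quotation marks. The label text and the `status_line` function name are made up for illustration.

```sh
#!/bin/sh
# Hypothetical function: reads the JSON input on standard input, prints one line.
# Assumption: compact JSON, and no quotation marks inside display_name.
status_line() {
  model=$(sed -n 's/.*"display_name":"\([^"]*\)".*/\1/p')
  # 33 is yellow, 0 returns to gray. The label text is a made-up example.
  printf '\033[33mInternal data only\033[0m'
  # A missing model leaves the label on its own.
  [ -z "$model" ] || printf ' | %s' "$model"
  printf '\n'
}

# Test inputs, with and without a model.
echo '{"session_id":"test","model":{"id":"claude-sonnet-5","display_name":"Claude Sonnet 5"}}' | status_line
echo '{"session_id":"test"}' | status_line
```

In the installed program, replace the two test lines with a bare `status_line` call so that it reads the input Claude Desktop sends.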

### Session cost in the status line input

`cost.total_cost_usd` is the session's estimated cost so far. Claude Desktop sends it only while [`inferenceModelPricingEnabled`](/docs/third-party/claude-desktop/configuration#inferencemodelpricingenabled) is on and the session has an estimate. The value is a number in US dollars with up to six decimal places and no exponent. It's for display only and can differ from your provider's bill.

* **Source**: Claude Desktop's own sum for the session, added up on the user's device. It covers sessions in the Claude and Code tabs, including [Code sessions over SSH](/docs/third-party/claude-desktop/ssh-remote-sessions). With no status line set, the built-in "Session cost (estimate)" line above the message box shows the same sum.
* **Models with no price**: a model ID that can't be matched to a Claude model, such as an opaque gateway alias, adds nothing to the sum. After you give that ID a rate in [`inferenceModelPricing`](/docs/third-party/claude-desktop/configuration#inferencemodelpricing), only its later usage counts. The input doesn't show that the sum is partial.
* **Missing `cost`**: don't show \$0. Check for each of these causes:
  * `inferenceModelPricingEnabled` is off
  * The session has no priced estimate yet, such as before Claude Desktop records the cost of the session's first turn or when the session has used only models with no price
  * Claude Desktop [couldn't read its usage ledger](#troubleshoot-a-missing-status-line), the local record of these estimates
* **Scripts written for Claude Code**: [Claude Code's status line](https://code.claude.com/docs/en/statusline) always sends `cost`, among many other fields. Claude Desktop sends only the fields in the [sample input](#write-the-status-line-program), so check whether a script that you carry over reads other fields or falls back to 0 when `cost` is missing. Claude Desktop's sum can also differ from Claude Code's total, for example after `/clear`.

This macOS and Linux script prints the cost. While `cost` is missing it prints nothing, so no line shows:

```sh theme={null}
#!/bin/sh
# Prints, for example: Session cost (estimate): $1.24
LC_ALL=C
export LC_ALL
cost=$(sed -n 's/.*"total_cost_usd":\([0-9.]*\).*/\1/p')
[ -n "$cost" ] || exit 0
printf 'Session cost (estimate): $%.2f\n' "$cost"
```
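
If you'd rather keep the line visible while `cost` is missing, print a placeholder instead of \$0. This is a minimal sketch under the same input assumptions. The `cost_line` function name and the placeholder wording are made up for illustration.

```sh
#!/bin/sh
# The C locale keeps "." as the decimal separator for printf.
LC_ALL=C
export LC_ALL

# Hypothetical function: prints the cost, or a placeholder when cost is missing.
cost_line() {
  cost=$(sed -n 's/.*"total_cost_usd":\([0-9.]*\).*/\1/p')
  if [ -n "$cost" ]; then
    printf 'Session cost (estimate): $%.2f\n' "$cost"
  else
    # Don't default to 0 here: a missing value isn't a zero cost.
    echo 'Session cost (estimate): not available'
  fi
}

echo '{"session_id":"test","cost":{"total_cost_usd":1.24}}' | cost_line
# Session cost (estimate): $1.24

echo '{"session_id":"test"}' | cost_line
# Session cost (estimate): not available
```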

### Status line scripts on Windows

A `.ps1` script runs in Windows PowerShell, not PowerShell 7.

* **Execution policy**: if Group Policy allows only signed scripts, sign the `.ps1` script with a certificate that each device trusts, and add that certificate to each device's Trusted Publishers store. If Group Policy turns scripts off, use a `.cmd` or `.exe` file.
* **Encoding**: a script must print UTF-8, or characters outside ASCII can show as "�" or "?". In a `.ps1` script, set UTF-8 output in the first statement, as the [Windows sample](#sample-status-line-programs) does, and save the file as UTF-8 with BOM. In a `.cmd` or `.bat` script, put `chcp 65001 >nul` right after `@echo off`, and save the file as UTF-8 without BOM.
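
If you package the Windows scripts on a macOS or Linux machine, you can check the BOM rule before you ship them. A UTF-8 BOM is the three bytes `EF BB BF` at the start of the file. This is a minimal sketch that checks only the BOM, not whether the rest of the file is valid UTF-8. The `has_bom` and `check_bom` helpers are hypothetical.

```sh
#!/bin/sh
# Hypothetical helper: succeeds when the file starts with the bytes EF BB BF.
has_bom() {
  [ "$(od -A n -t x1 -N 3 "$1" | tr -d ' \n')" = efbbbf ]
}

# Hypothetical helper: .ps1 files need a BOM, .cmd and .bat files must not have one.
check_bom() {
  case "$1" in
    *.ps1)
      if ! has_bom "$1"; then echo "add a BOM"; return 1; fi ;;
    *.cmd|*.bat)
      if has_bom "$1"; then echo "remove the BOM"; return 1; fi ;;
  esac
  echo "ok"
}

# Demo files in a temporary folder. \357\273\277 is the BOM in octal.
dir=$(mktemp -d)
printf '\357\273\277Write-Output 1\n' > "$dir/status-line.ps1"
printf '@echo off\nchcp 65001 >nul\n' > "$dir/status-line.cmd"

check_bom "$dir/status-line.ps1"   # ok
check_bom "$dir/status-line.cmd"   # ok
```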

### Sample status line programs

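Both samples print a budget line, `■■■■■■■■□□ 82% of $500 used this month`. The macOS and Linux sample reads its numbers from a file, and the Windows sample uses fixed numbers.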

> [tab] macOS and Linux
>
> ```sh theme={null}
> #!/bin/sh
> # Prints, for example: ■■■■■■■■□□ 82% of $500 used this month
> # Your own scheduled job keeps this file up to date. It holds dollars used and
> # the limit as two whole numbers, for example: 410 500
> BUDGET_FILE=/opt/example/budget.txt
>
> # Unless the file holds two whole numbers, print nothing so no line shows.
> [ -r "$BUDGET_FILE" ] || exit 0
> read -r used limit < "$BUDGET_FILE"
> case "$used" in ''|0?*|*[!0-9]*) exit 0 ;; esac
> case "$limit" in ''|0*|*[!0-9]*) exit 0 ;; esac
>
> percent=$((used * 100 / limit))
> if [ "$percent" -ge 90 ]; then color=31      # red
> elif [ "$percent" -ge 70 ]; then color=33    # yellow
> else color=32                                # green
> fi
>
> full="" empty=""
> for step in 10 20 30 40 50 60 70 80 90 100; do
>   if [ "$percent" -ge "$step" ]; then full="${full}■"; else empty="${empty}□"; fi
> done
>
> printf '\033[%sm%s\033[0m%s \033[%sm%s%%\033[0m of $%s used this month\n' \
>   "$color" "$full" "$empty" "$color" "$percent" "$limit"
> ```

> [tab] Windows
>
> ```powershell theme={null}
> # Print UTF-8, so that characters outside ASCII show correctly.
> [Console]::OutputEncoding = New-Object Text.UTF8Encoding $false
>
> # Read the session data, one line of JSON. Use fields such as $session.model.display_name.
> $line = [Console]::In.ReadLine()
> $session = $line | ConvertFrom-Json
>
> # Fixed numbers keep the sample short. Replace them with your own budget data.
> $esc = [char]27
> $yellow = $esc + '[33m'
> $reset = $esc + '[0m'
> $full = ([string][char]0x25A0) * 8
> $empty = ([string][char]0x25A1) * 2
> $bar = $yellow + $full + $reset + $empty
> Write-Output ($bar + ' ' + $yellow + '82%' + $reset + ' of $500 used this month')
> ```
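
The macOS and Linux sample depends on a scheduled job of your own to update `/opt/example/budget.txt`. This is a minimal sketch of the writing side, assuming the job runs as root. The `write_budget` helper is hypothetical, and the fixed `410 500` stands in for numbers from your own billing source.

```sh
#!/bin/sh
# Hypothetical helper: write_budget FILE USED LIMIT
# Assumption: runs as root, so it can write to the root-owned folder.
write_budget() {
  file=$1 used=$2 limit=$3
  # Apply the same checks as the sample, so a bad value keeps the old file.
  case "$used" in ''|0?*|*[!0-9]*) return 1 ;; esac
  case "$limit" in ''|0*|*[!0-9]*) return 1 ;; esac

  # Write a temporary file in the same folder, then rename it into place.
  tmp=$(mktemp "$file.XXXXXX") || return 1
  printf '%s %s\n' "$used" "$limit" > "$tmp" && chmod 644 "$tmp" && mv "$tmp" "$file"
}

# Placeholder numbers: replace them with your own budget data.
write_budget /opt/example/budget.txt 410 500 || echo "budget file not updated" >&2
```

Renaming within one folder replaces the file in a single step, so the status line program reads either the old numbers or the new ones, never a half-written file.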

## When the status line updates

Claude Desktop runs the status line program at these moments:

* A session opens
* Claude finishes a turn
* A turn's result arrives
* The user picks another model
* The app regains focus

The program doesn't run on a timer, so new data shows only the next time one of these happens.

A turn's result closes the turn, and Claude Desktop doesn't add the turn to the [session cost](#session-cost-in-the-status-line-input) until the result arrives. That can be seconds after Claude's answer ends, for example when a [Stop hook](https://code.claude.com/docs/en/hooks#stop) runs first. The program can then run twice for the turn, and the first run's `cost` may not include the turn yet.

If the program exits with a code other than 0, prints nothing, or takes longer than 10 seconds, the line disappears and the user sees no error. The next successful run brings the line back.
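
A program that fetches data over the network can hit any of these three cases. One way to keep the line visible is to set a timeout well under 10 seconds and print fallback text on failure. This is a minimal sketch, assuming `curl` is in `/usr/bin` and the server returns one line of plain text. The URL, the `budget_line` function, and the fallback text are hypothetical.

```sh
#!/bin/sh
# Hypothetical endpoint: replace it with your own service.
BUDGET_URL=https://budget.example.com/line

# Hypothetical function: prints the server's text, or fallback text on failure.
budget_line() {
  # --max-time 5 stays under the 10-second limit. --fail treats HTTP errors as failures.
  body=$(curl --silent --fail --max-time 5 "$1" 2>/dev/null) || body=""
  # An empty or failed response prints the fallback, and the exit code stays 0.
  printf '%s\n' "${body:-Budget data unavailable}"
}

budget_line "$BUDGET_URL"
```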

## Troubleshoot a missing status line

Search `main.log` in the [logs directory](/docs/third-party/claude-desktop/data-storage#where-data-lives) on the user's device for `sessionStatusLine`. Claude Desktop doesn't log every failure of the same kind, so restart it after each fix. The entries don't include the program's output.

* **`Failed to parse managed config`** or **`was not applied`**: Claude Desktop rejected the whole key. A `Failed to parse` entry says what is wrong. If the log shows `sessionStatusLine.platformOverrides ignored`, the device runs a version before 4.16336.0, so update it.
* **`was not run`**: fix the cause the entry gives, such as a folder that users can write to or a Windows path outside `Program Files`
* **`ended with exit code`**: any code other than 0 hides the line, even if the program printed one
  * **macOS and Linux**: code 127 means that a command the script runs wasn't found, so call each tool by its full path
  * **Windows**: a `.ps1` script that an [execution policy](#status-line-scripts-on-windows) blocks ends with code 1
* **`was stopped after 10 seconds`**: the program hit the [time limit](#write-the-status-line-program). On Windows, a `.ps1` script can be slow to start for a few minutes after a user first opens Claude Desktop, and a `.cmd` or `.exe` file starts faster. If the line appears after a later turn ends or the app regains focus, nothing needs fixing.
* **`runs without the session's cost`**: Claude Desktop couldn't read its usage ledger, the local record of cost estimates, so the program ran with no `cost` in its input. The entry gives the cause. If `cost` comes back after a later turn ends or the app regains focus, nothing needs fixing.
* **No entry**: the program printed nothing, which isn't logged, or the key hasn't reached the app. Restart Claude Desktop and check [which configuration source applies](/docs/third-party/claude-desktop/configuration-format#which-configuration-source-applies-on-a-device).
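
On macOS and Linux, you can count the log entries for each of these phrases in one pass. This is a minimal sketch, assuming each phrase appears on the same log line as `sessionStatusLine` and that you run it from the logs directory. The `summarize_log` helper is hypothetical.

```sh
#!/bin/sh
# Hypothetical helper: prints a count for each known phrase in the given log file.
# Assumption: the phrase and "sessionStatusLine" share one log line.
summarize_log() {
  [ -r "$1" ] || return 1
  for phrase in "Failed to parse managed config" "was not applied" "was not run" \
    "ended with exit code" "was stopped after 10 seconds" \
    "runs without the session's cost"; do
    # grep -c exits with 1 when the count is 0, so ignore its exit code.
    count=$(grep -F sessionStatusLine "$1" | grep -c -F "$phrase" || true)
    printf '%s: %s\n' "$phrase" "$count"
  done
}

summarize_log ./main.log || echo "can't read main.log" >&2
```

Because Claude Desktop doesn't log every failure of the same kind, read each count as "seen at least this often".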

To see the program's own error messages, run it in a new terminal window with Claude Desktop's working directory and `PATH`:

> [tab] macOS and Linux
>
> ```bash theme={null}
> cd /
> echo '{"session_id":"test","cost":{"total_cost_usd":1.24}}' | env -i HOME="$HOME" PATH=/usr/bin:/bin:/usr/sbin:/sbin /opt/example/bin/status-line
> echo "exit code: $?"
> ```

> [tab] Windows
>
> Paste these lines into PowerShell. They start a `.ps1` script with Claude Desktop's options and module path:
>
> ```powershell theme={null}
> Set-Location "$env:SystemRoot\System32"
> $env:PATH = "$env:SystemRoot\System32;$env:SystemRoot;$env:SystemRoot\System32\WindowsPowerShell\v1.0"
> $env:PSModulePath = "$env:SystemRoot\System32\WindowsPowerShell\v1.0\Modules;$env:SystemRoot\System32\WindowsPowerShell\v1.0\Modules"
> '{"session_id":"test","cost":{"total_cost_usd":1.24}}' | powershell.exe -NoProfile -NonInteractive -ExecutionPolicy Bypass -File "C:\Program Files\Example\status-line.ps1"
> "exit code: $LASTEXITCODE"
> ```
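
On macOS and Linux, you can also wrap the test run to see whether a line would show for several inputs, including ones with missing fields. This is a minimal sketch that approximates the exit code and first-line rules on this page. It doesn't apply the 10-second or 200-character limits, and the `preview` helper is hypothetical.

```sh
#!/bin/sh
# Hypothetical helper: preview PROGRAM JSON
# Approximates the display rules. The time and length limits aren't applied.
preview() {
  if output=$(cd / && printf '%s\n' "$2" |
      env -i HOME="$HOME" PATH=/usr/bin:/bin:/usr/sbin:/sbin "$1"); then
    # Keep only the first non-empty line of standard output.
    line=$(printf '%s\n' "$output" | sed -n '/./{p;q;}')
    if [ -n "$line" ]; then
      printf 'shown: %s\n' "$line"
    else
      echo "hidden: no output"
    fi
  else
    echo "hidden: exit code $?"
  fi
}

# Try an input with a cost and one with only the session ID.
for input in '{"session_id":"test","cost":{"total_cost_usd":1.24}}' '{"session_id":"test"}'; do
  preview /opt/example/bin/status-line "$input"
done
```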