# Telemetry and connections to Anthropic
Source: https://claude.com/docs/third-party/claude-desktop/telemetry

What Claude Desktop on 3P sends to Anthropic, how to turn telemetry and other connections off, and which connections remain

When Claude Desktop on third-party (3P) is configured with Google Cloud's Agent Platform, Amazon Bedrock, or Microsoft Foundry, the app sends conversation content only to your configured inference endpoint.

The app does, by default, send a small amount of operational telemetry (crash reports and product analytics) that helps Anthropic diagnose issues and improve the product. It also checks for updates and fetches the published model catalog, and in [Code](/docs/third-party/claude-desktop/code) sessions Claude Code checks each fetched domain with Anthropic. You can [turn off each of these connections](#turn-off-connections-to-anthropic) in managed configuration, except `apt` updates on Linux and, if you use the Enterprise Admin Console, the model catalog.

![Diagram of where Claude Desktop on a user's device sends data, for a deployment on Google Cloud's Agent Platform or Amazon Bedrock that doesn't use the Enterprise Admin Console. A solid arrow carries conversation content to your inference provider. A second solid arrow is the download of the workspace and the Claude CLI from Anthropic, which devices with the offline installer don't need. A dashed arrow, for connections that you can turn off, carries telemetry, update checks, model catalog requests, and domain checks to Anthropic. A second dashed arrow, for a connection that is off until you set it up, carries the OpenTelemetry export to your own collector.](https://mintcdn.com/claude-ai/a6BdppoXz6Wm4vdx/images/third-party/diagrams/telemetry-data-paths.svg?fit=max\&auto=format\&n=a6BdppoXz6Wm4vdx\&q=85\&s=3881a64a780e0db63b4b6ec6324bf65b)

The diagram shows a deployment on Google Cloud's Agent Platform or Amazon Bedrock that doesn't use the [Enterprise Admin Console](#connections-to-anthropic-that-remain). It leaves out some connections, such as sign-in, artifact previews, MCP App widgets, [optional features](#connections-that-optional-features-add), and third-party hosts.

Data handling at the inference endpoint depends on the provider. For Google Cloud's Agent Platform and Amazon Bedrock, data handling is governed by the cloud provider. For Microsoft Foundry, Anthropic operates the Claude models and handles conversation data as an independent processor for Microsoft. On the Claude API, Claude Platform on AWS, and Claude Models on Google Cloud (Anthropic managed), conversations are sent to Anthropic. See [Data handling by provider](/docs/third-party/claude-desktop/overview#data-handling-by-provider) for each provider's data path.

> [!NOTE]
>
> These cases are covered on other pages:
>
> * **Opening hosts on your firewall**: see [Firewall rules](/docs/third-party/claude-desktop/firewall)
> * **Keeping your own audit trail**: see [Export telemetry to your collector](/docs/third-party/claude-desktop/telemetry-export)

## Turn off connections to Anthropic

Each connection in the following table has a managed-configuration key that turns it off. There are two exceptions: you turn off `apt` updates on Linux on the device itself, and you can't turn off the [model catalog](#model-catalog) in the Enterprise Admin Console. Before you set the keys, check [where the telemetry keys apply](#where-the-telemetry-keys-apply) and the [effect on support](#essential-telemetry). For a complete configuration, see the [Locked down profile](/docs/third-party/claude-desktop/security-profiles#locked-down-profile).

| Connection | What it carries | Key that turns it off |
| - | - | - |
| [Crash, error, and performance reporting](#essential-telemetry) | Diagnostic metadata, never prompt or response content | [`disableEssentialTelemetry`](/docs/third-party/claude-desktop/configuration#disableessentialtelemetry) set to `true` |
| [Product analytics](#non-essential-telemetry) | Feature adoption, session counts, and UI interactions, plus Claude Code usage telemetry, which [includes names](#claude-code-usage-telemetry) such as those of skills and plugins, and the answer to the [question for a new user](/docs/third-party/claude-desktop/unified-claude#first-start-for-a-new-user). No prompt or response content. | [`disableNonessentialTelemetry`](/docs/third-party/claude-desktop/configuration#disablenonessentialtelemetry) set to `true` |
| [Connector and site icons, artifact previews, and MCP App widgets](#non-essential-services) | Icon fetches, and the sandboxed iframe pages that render previews and widgets. Some of these requests go to third-party hosts rather than to Anthropic, such as the icon fetches to `www.google.com` and `*.gstatic.com`. | [`disableNonessentialServices`](/docs/third-party/claude-desktop/configuration#disablenonessentialservices) set to `true` |
| [Auto-updates](#auto-updates) | Requests to Anthropic's update feed, and downloads of new builds | [`disableAutoUpdates`](/docs/third-party/claude-desktop/configuration#disableautoupdates) set to `true`. On Linux, also [keep Anthropic's apt repository off the device](#updates-through-apt-on-linux). |
| [Model catalog](#model-catalog) | Requests for the signed model catalog that labels the model picker | [`modelCatalogEnabled`](/docs/third-party/claude-desktop/configuration#modelcatalogenabled) set to `false`, or [`modelCatalogUrl`](/docs/third-party/claude-desktop/configuration#modelcatalogurl) set to a mirror inside your network. The [Enterprise Admin Console](#model-catalog) has neither key. |
| [Web Fetch domain check](/docs/third-party/claude-desktop/web-tools#web-fetch) in [Code](/docs/third-party/claude-desktop/code) sessions | The hostname of each page Claude Code fetches, sent to `api.anthropic.com` before the fetch | [`skipWebFetchPreflight`](/docs/third-party/claude-desktop/configuration#skipwebfetchpreflight) set to `true`, or `WebFetch` added to [`disabledBuiltinTools`](/docs/third-party/claude-desktop/configuration#disabledbuiltintools) |

> [!WARNING]
>
> These settings control only the application's telemetry, update, model catalog, domain check, and non-essential service connections. They do not change how your inference provider handles conversation content at the endpoint. On Microsoft Foundry, the Claude models behind your inference endpoint run in an Anthropic-operated service, so conversation content reaches Anthropic-operated infrastructure regardless of these settings. The same is true on the Claude API, Claude Platform on AWS, and Claude Models on Google Cloud (Anthropic managed).
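
This minimal sketch collects the keys from the table into one set of values that turns off all six connections. The key names and values come from the table. The function name and the mirror URL are hypothetical. Adapt the output to the format your management tool expects.

```python
import json


def connections_off_config(catalog_mirror=None):
    """Hypothetical helper: key values that turn off the six connections."""
    config = {
        "disableEssentialTelemetry": True,
        "disableNonessentialTelemetry": True,
        "disableNonessentialServices": True,
        "disableAutoUpdates": True,
        "skipWebFetchPreflight": True,
    }
    # The model catalog has two options: turn the fetch off, or use a mirror.
    if catalog_mirror is None:
        config["modelCatalogEnabled"] = False
    else:
        config["modelCatalogUrl"] = catalog_mirror
    return config


print(json.dumps(connections_off_config(), indent=2))

# Hypothetical mirror URL inside your network.
print(json.dumps(connections_off_config("https://mirror.example.com/catalog"), indent=2))
```

These values don't cover `apt` updates on Linux, and the two model catalog keys aren't available in the Enterprise Admin Console.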

### Where the telemetry keys apply

Check where your devices get their configuration and where their sessions run:

* **A [bootstrap server](/docs/third-party/claude-desktop/bootstrap)**: essential and non-essential telemetry are each off unless the server's response sets the category's key to `false`
* **The [Enterprise Admin Console](/docs/third-party/claude-desktop/admin-console)**: you turn the telemetry categories on and off on the console's **Telemetry & updates** page. To find out whether a managed profile's keys apply on a device that uses the console, see [Which settings apply on a device with a managed profile](/docs/third-party/claude-desktop/admin-console-migration#which-settings-apply-on-a-device-with-a-managed-profile).
* **A deployment that runs every session on a server and none on the device**: `disableEssentialTelemetry` and `disableNonessentialTelemetry` don't apply. The app sends Anthropic no crash, error, or performance reports and no product analytics. If that server sends Anthropic a usage report and accepts counts from the app, the app tells the server how many times it started and failed, and the totals go into that report.
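
An unset key means different things depending on where the configuration comes from. This sketch models that for one telemetry key at a time. The function name and the source labels are hypothetical, and it leaves out the Enterprise Admin Console, where you use the **Telemetry & updates** page instead.

```python
def category_is_on(source, disable_key):
    """Hypothetical model: is a telemetry category on, judging by its own key?

    source: "bootstrap", "server-only", or "managed" (hypothetical labels).
    disable_key: True, False, or None when the key isn't set.
    """
    if source == "server-only":
        # The keys don't apply, and the app sends neither category.
        return False
    if source == "bootstrap":
        # Off unless the server's response sets the key to false.
        return disable_key is False
    # Other managed configuration: the key defaults to false, so the
    # category is on unless the key is true.
    return disable_key is not True


print(category_is_on("bootstrap", None))  # False
print(category_is_on("managed", None))    # True
```

The sketch looks at a single key. It doesn't model how `disableEssentialTelemetry` also affects [product analytics](#essential-telemetry).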

In Claude Desktop 20.24353.0 or later, when you set `disableEssentialTelemetry` or `disableNonessentialTelemetry` to `true`, a running app stops sending that category shortly after its next configuration check, without waiting for a restart. `disableNonessentialTelemetry` also applies to Claude Code sessions that are already running on the device. The app still asks the user to restart.

### Connections to Anthropic that remain

With Microsoft Foundry or the Claude API as your provider, conversation content reaches Anthropic-operated infrastructure whichever connections you turn off. The same is true on Claude Platform on AWS and Claude Models on Google Cloud (Anthropic managed).

With all six connections turned off, on a device that doesn't use the Enterprise Admin Console or the [optional features](#connections-that-optional-features-add), what remains depends on the installer:

* **Standard installer**: the only remaining Anthropic-operated egress is `downloads.claude.ai`, for the VM workspace bundle and Claude CLI binary at session start. The only other required egress is your inference provider.
* **[Offline installer variant](/docs/third-party/claude-desktop/offline-installation)**: `downloads.claude.ai` is not needed either, and your inference provider is the only required egress

An app that receives its configuration from the [Enterprise Admin Console](/docs/third-party/claude-desktop/admin-console) still connects to Anthropic with all of these keys set:

* **Configuration**: the app contacts `api.anthropic.com` at every launch and at each configuration check (every 10 minutes by default) to download its configuration
* **Sign-in**: the app contacts `claude.ai` when the user signs in. For the other sign-in hosts, see [Required hosts](/docs/third-party/claude-desktop/admin-console#required-hosts).
* **Model catalog**: in Claude Desktop 20.10192.0 or later, the app requests the [model catalog](#model-catalog) from `downloads.claude.ai`
* **Usage analytics**: while the organization's **Report desktop usage to this organization** switch is on, the app also sends [usage analytics](/docs/third-party/claude-desktop/admin-console-analytics#usage-analytics) counts to `api.anthropic.com` every few minutes during use
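
The installer and console cases can be combined into a rough inventory of the Anthropic hosts that remain with every key set. This is a sketch for planning, not a complete allowlist. The function and parameter names are hypothetical, it assumes that the installer rule also holds on a device that uses the console, and it leaves out the other sign-in hosts and the optional features.

```python
from collections import defaultdict


def remaining_anthropic_hosts(offline_installer, uses_console, version,
                              report_usage=False):
    """Hypothetical helper: map each remaining host to the reasons for it.

    version is a tuple of integers, such as (20, 10192, 0).
    """
    hosts = defaultdict(list)
    # Assumption: this rule applies with or without the console.
    if not offline_installer:
        hosts["downloads.claude.ai"].append("VM workspace bundle and Claude CLI")
    if uses_console:
        hosts["api.anthropic.com"].append("configuration")
        hosts["claude.ai"].append("sign-in")  # Other sign-in hosts omitted.
        if version >= (20, 10192, 0):
            hosts["downloads.claude.ai"].append("model catalog")
        if report_usage:
            hosts["api.anthropic.com"].append("usage analytics")
    return dict(hosts)


# Offline installer without the console: no Anthropic host remains.
print(remaining_anthropic_hosts(True, False, (20, 24353, 0)))  # {}
```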

Some connections to other hosts also remain. The virtual machine that runs tasks [checks for its own updates](/docs/third-party/claude-desktop/firewall#updates-inside-the-virtual-machine) directly, and the [Locked down profile](/docs/third-party/claude-desktop/security-profiles#locked-down-profile) names the hosts that the app reaches for Code sessions. For Windows devices, also see [Windows Error Reporting](/docs/third-party/claude-desktop/data-storage#windows-error-reporting) and [Certificate checks on Windows](/docs/third-party/claude-desktop/firewall#certificate-checks-on-windows).

### Connections that optional features add

These optional features add connections to Anthropic when you turn them on. For the hosts that each one needs, see [Hosts for optional features](/docs/third-party/claude-desktop/firewall#hosts-for-optional-features).

* **[SSH remote sessions](/docs/third-party/claude-desktop/ssh-remote-sessions)**: they download the remote-session components from `downloads.claude.ai`. See [SSH remote sessions with the offline installer](/docs/third-party/claude-desktop/offline-installation#ssh-remote-sessions-with-the-offline-installer).
* **Python-based [desktop extensions](/docs/third-party/claude-desktop/configuration#isdesktopextensionenabled)**: unless [`disableAutoUpdates`](/docs/third-party/claude-desktop/configuration#disableautoupdates) is `true`, the app can request programs that these extensions need, such as the `uv` package manager, from `downloads.claude.ai`
* **Sign in with Claude Console**: the app uses this sign-in for the [Claude API](/docs/third-party/claude-desktop/claude-api) when there is no static key or credential helper
* **[Import from claude.ai](/docs/third-party/claude-desktop/import)**: the app connects only while a user signs in to claude.ai and fetches an export in the import wizard
* **The [built-in browser](/docs/third-party/claude-desktop/browser)**: the app connects for the browser's [site safety check](/docs/third-party/claude-desktop/browser#site-safety-check)
* **The [remote Microsoft 365 connector](/docs/third-party/claude-desktop/connectors-m365-remote)**: the app connects to the connector service that Anthropic hosts, at the host in the entry's `url` (`microsoft365.mcp.claude.com` in the setup steps)
* **Slack, if users sign in through Anthropic's Slack app**, as they also do with Slack's own plugin for Claude: Slack notifies Anthropic when a user's sign-in is revoked or a workspace removes the app. The notice names the workspace and the user. To avoid these notices, enter the [client ID](/docs/third-party/claude-desktop/mcp-sign-in#oauth-fields) of your own Slack app in the connector's entry before users sign in. With either app, the connection from the user's device to Slack doesn't go through Anthropic. Slack messages that Claude reads or writes become part of the conversation, which goes to your [inference provider](/docs/third-party/claude-desktop/overview#data-handling-by-provider).

## Telemetry categories

Each category has its own key. Check [where the telemetry keys apply](#where-the-telemetry-keys-apply).

### Essential telemetry

Essential telemetry consists of crash reports, error stack traces, and performance timings. It contains diagnostic metadata (app version, OS, error type, redacted stack frames) but **never prompt or response content**. It's tagged with an organization ID. Set [`deploymentOrganizationUuid`](/docs/third-party/claude-desktop/configuration#deploymentorganizationuuid) so Anthropic support can find issues you report.

With `disableEssentialTelemetry` set to `true`, the app and Claude Code send Anthropic no crash or error reports. In Claude Desktop 20.24353.0 or later, the key also stops [product analytics](#non-essential-telemetry) and [Claude Code's usage telemetry](#claude-code-usage-telemetry). In earlier versions, set both `disableEssentialTelemetry` and `disableNonessentialTelemetry` to `true` to stop them. With the Claude API as your provider, usage metrics for your organization's own reports continue unless you also set `disableNonessentialTelemetry` to `true`. To keep sending product analytics, set both keys to `false`.

The default of `disableEssentialTelemetry` is `false`. With a bootstrap server, both keys count as `true` until the server's response sets them. For where the reports go, see [Essential telemetry hosts](/docs/third-party/claude-desktop/firewall#essential-telemetry-hosts).
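
The two keys interact, so this sketch shows which kinds of data a given pair of values leaves on. The function, parameter, and result names are hypothetical. Before Claude Desktop 20.24353.0, `disableEssentialTelemetry` alone doesn't stop product analytics, so set both keys to `true`.

```python
def parse_version(text):
    """Compare versions as integers: 20.3155.0 is older than 20.24353.0."""
    return tuple(int(part) for part in text.split("."))


def telemetry_left_on(disable_essential, disable_nonessential, version,
                      provider_is_claude_api=False):
    """Hypothetical model of what the two keys leave on."""
    if parse_version(version) >= (20, 24353, 0):
        # Either key stops product analytics and Claude Code usage telemetry.
        analytics = not (disable_essential or disable_nonessential)
    else:
        # Older versions: the non-essential key must also be true.
        analytics = not disable_nonessential
    return {
        "crash_and_error_reports": not disable_essential,
        "product_analytics": analytics,
        # With the Claude API, these continue unless the non-essential key is true.
        "organization_usage_metrics": (
            provider_is_claude_api and not disable_nonessential
        ),
    }


# Only the essential key is true: the result depends on the version.
print(telemetry_left_on(True, False, "20.24353.0")["product_analytics"])  # False
print(telemetry_left_on(True, False, "20.10192.0")["product_analytics"])  # True
```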

In Claude Desktop 20.3155.0 or later, an app that gets its configuration from the [Enterprise Admin Console](/docs/third-party/claude-desktop/admin-console) keeps these reports on the device until a user signs in and Anthropic tells the app which data terms your organization has. If your organization has any of these terms, the app deletes the reports and sends none:

* HIPAA: your organization is [HIPAA-ready](https://support.claude.com/en/articles/13296973-hipaa-ready-enterprise-plans)
* Zero data retention, or a retention period other than Anthropic's default for the data that Anthropic stores for your organization. The console's retention periods for chats, tasks, and Code sessions on the device don't count.
* Encryption keys that your organization manages, or approval to add them
* Data storage outside the US

One report can still leave the device: if the app fails to start before it has read your organization's terms for the first time, it sends a report about that failed start. To get help while the app sends no reports, collect application logs from affected devices yourself and send them to Anthropic.
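
For an app that uses the console, this sketch restates the keep, delete, or send decision, including the failed-start exception. The function name and the term labels are hypothetical and aren't values that the app exposes. It assumes that `disableEssentialTelemetry` is `false`.

```python
# Hypothetical labels for the data terms that stop reports.
TERMS_THAT_STOP_REPORTS = {
    "hipaa_ready",
    "zero_data_retention",
    "custom_retention_period",
    "customer_managed_keys",
    "customer_managed_keys_approved",
    "storage_outside_us",
}


def report_action(terms, is_failed_start_report=False):
    """Hypothetical model. Assumes disableEssentialTelemetry is false.

    terms is None until the app has read the organization's terms for the
    first time, and a set of labels after that.
    """
    if terms is None:
        # Only a report about a failed start can leave the device this early.
        return "send" if is_failed_start_report else "keep"
    if terms & TERMS_THAT_STOP_REPORTS:
        return "delete"
    return "send"


print(report_action(None))             # keep
print(report_action({"hipaa_ready"}))  # delete
print(report_action(set()))            # send
```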

> [!WARNING]
>
> Disabling essential telemetry opts you into a **manual support model**. Anthropic receives no crash or error reports from your fleet, so to get help with an issue your team will need to collect application logs from affected machines and send them to Anthropic directly. Leave this enabled during initial rollout.

In Claude Desktop 2.7032.0 or later, the [**Keep only your organization ID and restrictions on disk**](/docs/third-party/claude-desktop/admin-console-data#configuration-kept-on-devices) switch in the [Enterprise Admin Console](/docs/third-party/claude-desktop/admin-console) also stops the app's crash reports, even while `disableEssentialTelemetry` is `false`. The switch doesn't stop error stack traces and performance timings, which still leave the device while that key is `false`.

### Non-essential telemetry

Non-essential telemetry is product-usage analytics: feature adoption, session counts, and UI interactions. It helps Anthropic understand how Claude Desktop is used in aggregate, and it contains no prompt or response content. In Claude Desktop 20.3155.0 or later, it can include a new user's answer to the [question about what kind of work they do](/docs/third-party/claude-desktop/unified-claude#first-start-for-a-new-user). On Claude Platform on AWS and Claude Models on Google Cloud (Anthropic managed), Anthropic can link usage metrics to your organization's workspace.

With `disableNonessentialTelemetry` set to `true`, no product analytics leave the device. The default is `false` (`true` with a bootstrap server).

In Claude Desktop 20.3155.0 or later, the same key also removes **Send feedback** and the `/feedback` command from Code sessions. **Send feedback** [saves a report as a file](/docs/third-party/claude-desktop/data-storage#removing-data) and doesn't send the report to Anthropic.

The same key stops the requests for Anthropic's list of plugins that Claude Code makes for automatic plugin updates in local Code sessions. [Automatic plugin updates](/docs/third-party/claude-desktop/extensions#automatic-plugin-updates-in-local-code-sessions) in local Code sessions stop, unless a user sets Claude Code's `FORCE_AUTOUPDATE_PLUGINS` variable.

#### Claude Code usage telemetry

Claude Code's usage telemetry is part of non-essential telemetry and goes to `api.anthropic.com`. While the category is on, [allow that host at the perimeter](/docs/third-party/claude-desktop/firewall#non-essential-telemetry-hosts). Claude Code sends this telemetry from outside the agent's sandbox, so the host needs no entry in `allowedEgressHosts`.

Claude Code's usage telemetry includes these names:

* **Skills, slash commands, and plugins**: Claude Code sends their names.
* **Marketplaces**: Claude Code sends the name of a marketplace that is in the device's [Claude Code managed settings](/docs/third-party/claude-desktop/code#interaction-with-claude-code%E2%80%99s-own-managed-settings). In Code sessions, Claude Code also sends the name of a marketplace that the user adds or that a project's Claude Code settings list. For plugins from [`allowedPluginMarketplaces`](/docs/third-party/claude-desktop/configuration#allowedpluginmarketplaces) or the [`org-plugins/` directory](/docs/third-party/claude-desktop/organization-plugins), Claude Code sends the word `inline` instead of a marketplace name.
* **Connectors and their tools**: Claude Code sends a hash of each connector's name, each connector's address, and each tool's name. Someone who guesses a name or an address can match the guess to its hash. Claude Code can send the names without hashing when Anthropic lists the connector publicly, or when a user runs a slash command that the connector provides.
* **Models**: Claude Code sends a placeholder word or the name of the Claude model, such as `claude-opus-4-6` for the ID `acme/claude-opus-4-6`. Usage metrics for your organization's own reports, and usage telemetry from versions before Claude Desktop 20.24353.0, can carry the model ID as you entered it, with the AWS account ID in an Amazon Bedrock ARN masked.

The hashes for connector and tool names in the Claude tab, and the masked AWS account ID, require Claude Desktop 18.19841.1 or later.
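
A hash hides a name only from someone who can't guess it. This sketch shows why a correct guess can be matched to its hash. The sketch uses SHA-256 as its own example hash. This page doesn't name the algorithm that Claude Code uses, and the function and connector names are hypothetical.

```python
import hashlib


def digest(value):
    # An example hash function for this sketch.
    return hashlib.sha256(value.encode("utf-8")).hexdigest()


def matching_guesses(observed_hashes, guesses):
    """Return the guesses whose hash appears in the observed set."""
    return [guess for guess in guesses if digest(guess) in observed_hashes]


# Hypothetical connector names.
observed = {digest("payroll"), digest("x7-internal-ledger")}
print(matching_guesses(observed, ["crm", "payroll", "wiki"]))  # ['payroll']
```

The same input always produces the same hash, so a common name is easy to confirm, and a name that nobody guesses stays unmatched.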

### Non-essential services

Non-essential services include icons for connectors and websites shown in the UI, the sandboxed iframe that renders interactive artifact previews, and the sandboxed iframes that render [MCP Apps](/docs/connectors/building/mcp-apps/getting-started), the interactive widgets connectors can display. For each host, see [Non-essential service hosts](/docs/third-party/claude-desktop/firewall#non-essential-service-hosts).

In Claude Desktop 20.10192.0 or later, the app shows an icon for each website that Claude finds in a web search or cites. The app asks Google for the icon by the site's main domain, such as `example.com`, and doesn't send the address of the page. For a name without a public domain, such as an intranet host, the app sends no request. In a [HIPAA-ready](https://support.claude.com/en/articles/13296973-hipaa-ready-enterprise-plans) organization that uses the Enterprise Admin Console, the app sends none of these requests. In any other organization that handles protected health information, set `disableNonessentialServices` to `true` to stop them.
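
This sketch illustrates how much of a page's address is left after it's reduced to the main domain. It isn't the app's code. The function name and the example addresses are hypothetical, and the short suffix set is a stand-in for a full list of public suffixes.

```python
from urllib.parse import urlsplit

# Assumption: a tiny stand-in for a full list of public suffixes.
PUBLIC_SUFFIXES = {"com", "org", "net", "co.uk"}


def icon_domain(url):
    """Hypothetical helper: the main domain, or None if it isn't public."""
    labels = (urlsplit(url).hostname or "").rstrip(".").split(".")
    # Try the longest possible suffix first, then keep one label before it.
    for i in range(1, len(labels)):
        if ".".join(labels[i:]) in PUBLIC_SUFFIXES:
            return ".".join(labels[i - 1:])
    return None  # No public domain, so no request.


print(icon_domain("https://docs.example.com/a/page?q=1"))  # example.com
print(icon_domain("https://wiki.corp.internal/home"))      # None
```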

With `disableNonessentialServices` set to `true` (the default is `false`), icon, artifact-preview, and MCP App widget fetches are blocked, with these effects:

* **Connectors, websites, and artifacts**: connectors and websites show generic icons. In the Claude tab, HTML files that Claude creates still open in the app as working pages. In Claude Desktop 20.3155.0 or later, React files that Claude creates in the Claude tab also open as working pages, which the app shows without Anthropic's preview page.
* **Videos on slides**: [videos in slide decks](/docs/third-party/claude-desktop/design-and-slides#videos-on-slides) don't play
* **MCP App widgets**: in place of a widget, the conversation shows "There was a problem displaying content from" and the connector's name
* **Spellcheck**: on Linux, the app doesn't download spellcheck dictionaries. In Claude Desktop 20.24353.0 or later, the app also doesn't download them on Windows, for the languages that Windows can't check itself. Without a language's dictionary, misspelled words in that language aren't underlined.
* **Code sessions**: the app doesn't read the status of GitLab merge requests or Gerrit changes. The setting doesn't affect GitHub pull requests. To find a session's pull request, the app looks up the name of the session's branch on the repository's GitHub host with the user's own GitHub sign-in, even before the branch is pushed.

The key doesn't turn off [drawings and charts in conversations](#drawings-and-charts-in-conversations).

### Auto-updates

The app checks Anthropic's update feed and downloads new builds. With `disableAutoUpdates` set to `true` (the default is `false`), the app never checks for or downloads updates, and your IT team must redistribute new builds. [Automatic plugin updates](/docs/third-party/claude-desktop/extensions#automatic-plugin-updates-in-local-code-sessions) in local Code sessions also stop, unless a user sets Claude Code's `FORCE_AUTOUPDATE_PLUGINS` variable.

#### Updates through apt on Linux

On Linux, installing the standard `claude-desktop` package adds Anthropic's apt repository. `apt upgrade` then installs new versions from `downloads.claude.ai`, and so do unattended upgrades on devices that have them turned on, whatever the value of `disableAutoUpdates`. To keep Linux devices on the versions you distribute:

* **Before you install the package**: add the line `CLAUDE_DESKTOP_ADD_REPO=false` to `/etc/default/claude-desktop`, creating the file if it doesn't exist
* **On a device that already has the package**: add the same line, and also delete `claude-desktop.list` and `claude-desktop-updates.sources` from `/etc/apt/sources.list.d/`, if the files exist
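
One function can cover both cases, as in this minimal sketch for Python 3.8 or later. The paths, file names, and setting come from the steps. The function name and the `root` parameter are hypothetical, and replacing an existing `CLAUDE_DESKTOP_ADD_REPO` line is a choice of this sketch.

```python
from pathlib import Path

KEY = "CLAUDE_DESKTOP_ADD_REPO"
SOURCE_FILES = ("claude-desktop.list", "claude-desktop-updates.sources")


def keep_apt_repo_off(root="/"):
    """Hypothetical helper. `root` lets you try it on a scratch directory."""
    root = Path(root)

    # Write the setting, creating the file if it doesn't exist.
    defaults = root / "etc/default/claude-desktop"
    defaults.parent.mkdir(parents=True, exist_ok=True)
    lines = defaults.read_text().splitlines() if defaults.exists() else []
    # Assumption: drop any earlier value so the file has exactly one.
    lines = [line for line in lines if not line.startswith(KEY + "=")]
    lines.append(KEY + "=false")
    defaults.write_text("\n".join(lines) + "\n")

    # Delete the repository files, if they exist.
    for name in SOURCE_FILES:
        (root / "etc/apt/sources.list.d" / name).unlink(missing_ok=True)
```

To change a real device, call `keep_apt_repo_off()` with root privileges. Running it again leaves the files in the same state.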

The [offline package for Linux](/docs/third-party/claude-desktop/offline-installation#install-the-offline-package-on-linux) doesn't add the repository. If the device had the standard package before, [remove the repository](/docs/third-party/claude-desktop/offline-installation#from-the-standard-package-to-the-offline-package) that it added.

### Model catalog

The signed model catalog labels the model picker. The app fetches it from `downloads.claude.ai` at launch and then every 5 to 15 minutes, including on devices installed with the offline installer. In Claude Desktop 20.10192.0 or later, an app that receives its configuration from the [Enterprise Admin Console](/docs/third-party/claude-desktop/admin-console) fetches the catalog too, and you can't turn the fetch off or use a mirror in the console. In earlier versions, such an app never fetches the catalog. The console's settings for a model take priority over the catalog.

The catalog isn't needed to run the app, and a blocked catalog request affects nothing else. While the catalog is unreachable, sessions still start and the model picker keeps the names and effort options the app last fetched or shipped with. If you don't use the Enterprise Admin Console, you can [turn the fetch off or use a mirror](#turn-off-connections-to-anthropic).
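
The fallback behavior resembles a last-known-good refresh, sketched here for illustration only. The function names and catalog contents are hypothetical.

```python
def refresh_catalog(fetch, last_good):
    """Hypothetical helper: return the new catalog, or keep the last one."""
    try:
        return fetch()
    except OSError:
        # A blocked or failed request changes nothing.
        return last_good


def blocked_fetch():
    raise ConnectionError("blocked at the perimeter")


shipped = {"model-a": "Model A"}  # Hypothetical catalog shipped with the app.
print(refresh_catalog(blocked_fetch, shipped) is shipped)  # True
```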

## Drawings and charts in conversations

Claude can draw charts, diagrams, and question forms in a conversation, without an approval prompt. Claude Desktop shows each drawing in a frame that the app serves itself. Drawings require Claude Desktop 19.9903.0 or later.

In Claude Desktop 20.3155.0 or later, a drawing can load code libraries, map data, and fonts from six public sites: `cdnjs.cloudflare.com`, `cdn.jsdelivr.net`, `unpkg.com`, `esm.sh`, `fonts.googleapis.com`, and `fonts.gstatic.com`. A drawing reaches a site only if an entry in [`allowedEgressHosts`](/docs/third-party/claude-desktop/configuration#allowedegresshosts) allows it, for example `"*"`. Entries that are [objects](/docs/third-party/claude-desktop/web-tools#open-public-pages-or-package-sites) don't count. Your perimeter firewall must [allow the site](/docs/third-party/claude-desktop/firewall#hosts-for-optional-features) too. Two cases differ:

* **No `allowedEgressHosts` list**: drawings in tasks and chats reach no site. In a Code session on a device whose only configuration is the local configuration file, a drawing can reach all six.
* **[`disableNonessentialServices`](/docs/third-party/claude-desktop/configuration#disablenonessentialservices) is `true`**: drawings still work, but reach no site.

Before Claude Desktop 20.3155.0, a drawing's frame has no network access.
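
This sketch applies the rules for Claude Desktop 20.3155.0 or later to estimate which of the six sites a drawing can reach. The function and parameter names are hypothetical. The sketch checks only for exact hostnames and `"*"`, and it doesn't model your perimeter firewall.

```python
DRAWING_SITES = frozenset({
    "cdnjs.cloudflare.com", "cdn.jsdelivr.net", "unpkg.com",
    "esm.sh", "fonts.googleapis.com", "fonts.gstatic.com",
})


def reachable_sites(allowed_egress_hosts, disable_nonessential_services=False,
                    local_config_code_session=False):
    """Hypothetical model. allowed_egress_hosts is None when there's no list."""
    if disable_nonessential_services:
        return set()
    if allowed_egress_hosts is None:
        # Only a Code session with nothing but the local file reaches all six.
        return set(DRAWING_SITES) if local_config_code_session else set()
    # Object entries don't count, so keep only the strings.
    plain = {e for e in allowed_egress_hosts if isinstance(e, str)}
    # This sketch checks only for "*" and exact hostnames.
    if "*" in plain:
        return set(DRAWING_SITES)
    return plain & DRAWING_SITES


print(sorted(reachable_sites(["unpkg.com", "example.com"])))  # ['unpkg.com']
```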

> [!WARNING]
>
> When the user clicks in a drawing, the drawing can open a web link without asking the user, and the link's address can carry text from the conversation to that site. Claude Desktop still asks the user first if there was no click, and for some links, such as an address of about 150 characters or more. Before Claude Desktop 19.28495.1, Claude Desktop asks about every link in a drawing, except in a [project chat](/docs/third-party/claude-desktop/data-storage#project-chats).

These settings and conditions control drawings, cards, and charts:

* **Turn drawings off**: add `mcp__visualize__show_widget` to [`disabledBuiltinTools`](/docs/third-party/claude-desktop/configuration#disabledbuiltintools)
* **Offer ready-made cards**: in Claude Desktop 20.10192.0 or later, set [`mcpAppWidgetsEnabled`](/docs/third-party/claude-desktop/configuration#mcpappwidgetsenabled) to `true` to let Claude also answer with ready-made cards, such as a comparison, a quiz, an itinerary, or a list of products. The cards are off by default. If your collector [records Claude's responses](/docs/third-party/claude-desktop/telemetry-export#content-capture), the records leave the cards out.
* **Turn Claude Code's charts off**: in Claude Desktop 19.28495.1 or later, in a Code session on a macOS or Linux device, or over SSH on a macOS or Linux host, Claude can also draw charts with Claude Code's own chart tool. A session on Windows or in WSL has no such charts. To turn those charts off, add `mcp__easel__chart` to `disabledBuiltinTools`.
* **In an organization managed from the [Enterprise Admin Console](/docs/third-party/claude-desktop/admin-console)**: Claude doesn't draw if the organization is [HIPAA-ready](https://support.claude.com/en/articles/13296973-hipaa-ready-enterprise-plans), and Claude Code's chart tool is off if the organization has zero data retention
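
Drawings and Claude Code's charts use the same key, so this sketch adds both tool names without dropping entries that are already there. The key and tool names come from this page. The function name is hypothetical. An entry in the list can be a plain tool name or an object with a `tool` attribute.

```python
import json

DRAWING_TOOLS = ("mcp__visualize__show_widget", "mcp__easel__chart")


def turn_off_drawings_and_charts(config):
    """Hypothetical helper: return a copy of config with both tools disabled."""
    # Entries are plain tool names or objects with a "tool" attribute.
    tools = list(config.get("disabledBuiltinTools", []))
    listed = {e["tool"] if isinstance(e, dict) else e for e in tools}
    for name in DRAWING_TOOLS:
        if name not in listed:  # Keep existing entries and avoid duplicates.
            tools.append(name)
    return {**config, "disabledBuiltinTools": tools}


updated = turn_off_drawings_and_charts({"disabledBuiltinTools": ["WebFetch"]})
print(json.dumps(updated, indent=2))
```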

## Telemetry for your own collector

Independently of what's sent to Anthropic, you can [export session activity to your own OpenTelemetry collector](/docs/third-party/claude-desktop/telemetry-export).

* **[Content capture](/docs/third-party/claude-desktop/telemetry-export#content-capture)**: content is exported only to your configured `otlpEndpoint`. Anthropic does not receive it.
* **[User attribution](/docs/third-party/claude-desktop/telemetry-export#user-attribution)**: the `enduser.id` and `process.owner` attributes are attached only to the OpenTelemetry export. The Anthropic-bound telemetry does not carry them.
* **[Traces (beta)](/docs/third-party/claude-desktop/telemetry-export#traces-beta)**: spans for model requests and tool executions
* **[Tags (beta)](/docs/third-party/claude-desktop/usage-tags)**: what work costs, by a tag that you define
* **[EDR install events](/docs/third-party/claude-desktop/telemetry-edr-events)**: what Claude's virtual machine reports about an EDR sensor's install
* [Store the logs in files](/docs/third-party/claude-desktop/telemetry-export#store-the-opentelemetry-logs-in-files), and [check content capture on a device](/docs/third-party/claude-desktop/telemetry-export#check-content-capture-on-a-device)

## Hosts to allow on your firewall

Follow [Firewall rules](/docs/third-party/claude-desktop/firewall) to allow these hosts on your firewall, which [differs from the agent egress allowlist](/docs/third-party/claude-desktop/firewall#perimeter-firewall-versus-agent-egress-allowlist):

* [Always required hosts](/docs/third-party/claude-desktop/firewall#always-required-hosts)
* [Inference provider hosts](/docs/third-party/claude-desktop/firewall#inference-provider-hosts)
* [Hosts for updates, telemetry, and services](/docs/third-party/claude-desktop/firewall#hosts-for-updates-telemetry-and-services)
* [Hosts for optional features](/docs/third-party/claude-desktop/firewall#hosts-for-optional-features)
* [Updates inside the virtual machine](/docs/third-party/claude-desktop/firewall#updates-inside-the-virtual-machine)

If devices connect through a proxy, see [Network proxy](/docs/third-party/claude-desktop/network-proxy).