# EDR install events
Source: https://claude.com/docs/third-party/claude-desktop/telemetry-edr-events

Read the events that Claude Desktop sends to your OpenTelemetry collector about installing an endpoint detection and response (EDR) sensor in Claude's virtual machine

If you [run an EDR sensor in Claude's virtual machine](https://support.claude.com/en/articles/17828685-run-your-endpoint-detection-and-response-edr-sensor-in-claude-cowork), Claude Desktop reports the result of the install to [your collector](/docs/third-party/claude-desktop/telemetry-export) on the `claude-desktop` stream each time the virtual machine (VM) starts.

## Events for each start

For each start, Claude Desktop sends at most one record, which is one of these two events:

| Event | Severity | Sent when |
| - | - | - |
| `lam_vm_edr_extension_install_completed` | `info` | The VM reports that the package's `install.sh` exited with code 0, and Claude Desktop accepts the report. |
| `lam_vm_edr_extension_install_failed` | `error` | The run ended any other way. If the cause persists, it is reported again at every start. |

Your collector receives both events at every [`otlpDesktopLogLevel`](/docs/third-party/claude-desktop/configuration#otlpdesktoploglevel) value except `off`, including the default, `error`. The completed event still has `info` severity, so a collector pipeline that keeps only `error` records drops it. Filter on the event name instead.
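
The following minimal sketch compares the two filters. It assumes that each record is already flattened into a dictionary. The `event_name` and `severity` keys, both function names, and the third sample record are hypothetical, so map them to the fields that your pipeline uses.

```python
from typing import Any

COMPLETED = "lam_vm_edr_extension_install_completed"
FAILED = "lam_vm_edr_extension_install_failed"
EDR_EVENTS = frozenset({COMPLETED, FAILED})

# Assumption: a record is a flat dict with hypothetical
# "event_name" and "severity" keys.
Record = dict[str, Any]


def keep_errors_only(records: list[Record]) -> list[Record]:
    """Severity filter: drops the info-level completed event."""
    return [r for r in records if r.get("severity") == "error"]


def keep_edr_events(records: list[Record]) -> list[Record]:
    """Name filter: keeps both EDR events, whatever their severity."""
    return [r for r in records if r.get("event_name") in EDR_EVENTS]


sample = [
    {"event_name": COMPLETED, "severity": "info"},
    {"event_name": FAILED, "severity": "error"},
    # Hypothetical unrelated event on the same stream.
    {"event_name": "some_other_event", "severity": "error"},
]

print([r["event_name"] for r in keep_errors_only(sample)])
print([r["event_name"] for r in keep_edr_events(sample)])
```

The severity filter loses the completed event and keeps the unrelated error. The name filter keeps only the two EDR events.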

Before Claude Desktop 5.1231.0, the completed event is sent only when `otlpDesktopLogLevel` is `info` or `debug`.
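
If your fleet runs a mix of versions, it helps to know which events a device can send at all. This sketch encodes the level and version rules in this section. The function names are hypothetical. It assumes that versions are dot-separated integers and that older builds send the failed event at every level except `off`.

```python
COMPLETED = "lam_vm_edr_extension_install_completed"
FAILED = "lam_vm_edr_extension_install_failed"

# First version that sends the completed event at every level except off.
COMPLETED_AT_ANY_LEVEL = (5, 1231, 0)


def parse_version(version: str) -> tuple[int, ...]:
    """Assumption: the version has only dot-separated integers."""
    return tuple(int(part) for part in version.split("."))


def possible_events(app_version: str, log_level: str) -> set[str]:
    """Hypothetical helper: the EDR events a device can send."""
    if log_level == "off":
        return set()
    # Assumption: older builds also send the failed event at any other level.
    events = {FAILED}
    is_recent = parse_version(app_version) >= COMPLETED_AT_ANY_LEVEL
    if is_recent or log_level in ("info", "debug"):
        events.add(COMPLETED)
    return events


# "5.1000.0" is a hypothetical older version at the default level.
print(COMPLETED in possible_events("5.1000.0", "error"))  # False
print(COMPLETED in possible_events("5.1231.0", "error"))  # True
```

Compare versions as tuples of integers: as strings, `19.28495.0` sorts before `5.1231.0`.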

## Limits of EDR install events

Read these events as a report from the VM, not as proof that a sensor is protecting a device:

* A completed event means only that the script exited 0 at that start. It says nothing about what the script did or whether the sensor still runs.
* The VM reports most of the [event attributes](#event-attributes) about itself, and root in the VM can report anything.
* A missing record proves nothing. Claude Desktop sends each batch once and drops it if your collector doesn't accept it, and a record can be lost when the app quits.
* Claude Desktop sends no record if the VM fails to start, if `workspaceVmEdrPackagePath` (`coworkEDRIntegration` before Claude Desktop 19.28495.0) isn't set, or if its name is misspelled in the managed configuration.
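
These limits suggest tracking a missing record as its own state, and checking the setting name when a device stays silent. The sketch below shows one way to do that. The function names, state labels, and sample path are hypothetical. It assumes that you can read the managed configuration as a dictionary, and it checks the setting names that each version reads: the earlier name before 19.28495.0, and both names from that version on.

```python
from typing import Any, Optional

COMPLETED = "lam_vm_edr_extension_install_completed"
RENAMED_IN = (19, 28495, 0)


def report_state(event_name: Optional[str]) -> str:
    """Label one VM start. The labels are hypothetical and describe only
    what was reported, never whether a sensor protects the device."""
    if event_name is None:
        return "no_report"  # Neither a success nor a failure.
    # event_name is one of the two EDR event names.
    if event_name == COMPLETED:
        return "reported_completed"
    return "reported_failed"


def package_setting_names(app_version: str) -> tuple[str, ...]:
    """Return the setting names for a dot-separated integer version."""
    version = tuple(int(part) for part in app_version.split("."))
    if version >= RENAMED_IN:
        return ("workspaceVmEdrPackagePath", "coworkEDRIntegration")
    return ("coworkEDRIntegration",)


def package_setting_is_set(config: dict[str, Any], app_version: str) -> bool:
    """True only if an exact setting name is present with a value."""
    return any(config.get(name) for name in package_setting_names(app_version))


# Hypothetical configuration whose setting name has a typo ("Edrr").
config = {"workspaceVmEdrrPackagePath": "/example/package"}
print(report_state(None))  # no_report
print(package_setting_is_set(config, "19.28495.0"))  # False
```

A correct setting doesn't guarantee a record, because the VM can fail to start or the batch can be dropped.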

## Event attributes

Each record carries the identity described in [User attribution](/docs/third-party/claude-desktop/telemetry-export#user-attribution), plus these attributes where they apply:

| Attribute | Events | Description |
| - | - | - |
| `edr_outcome_kind` | Failed | How the run ended. See [Failure kinds and reasons](#failure-kinds-and-reasons). |
| `edr_outcome_reason` | Failed | The specific cause within that kind. It is absent when Anthropic switched the integration off for every vendor. |
| `edr_vendor_id` | Both | The vendor the VM says signed the package. For `switched_off` with reason `vendor_blocked`, the vendor you named in `workspaceVmEdrVendorId` (`coworkEDRIntegrationVendor` before Claude Desktop 19.28495.0). |
| `edr_vendor_verified` | Both | Whether the VM says a signature check backs `edr_vendor_id`. |
| `edr_package_sha256` | Both | The SHA-256 of the VM's copy of the package, as the VM reports it. |
| `edr_root_kind` | Both | Which of the VM's key lists matched the signature: `production` or `test`. |
| `edr_signature_expires_epoch_s` | Completed | When the VM says the signature expires, in Unix seconds. |
| `exit_code` | Failed | The script's exit code, for the reasons `script_exit_nonzero` and `script_not_started`. |
| `edr_last_observed` | Failed | For a run that was cut off, the last state Claude Desktop saw. |
| `edr_malformed_check` | Failed | For the reason `malformed_status`, which check the VM's answer failed. |
| `duration_ms` | Both | How long the run took, in milliseconds. A failed event has it only for the kinds `script_failed` and `unknown`. |
| `guest_reported` | Both | `false` for `switched_off` and `refused_host`, which Claude Desktop or its Windows VM service decides. `true` for every other result, including `unknown` when the VM never answered. |
| `test_hooks_latched` | Both | Should be `false`. If it is `true` on a completed event from a released build, treat that install as unconfirmed and check how the app was started. |
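
As a sketch, you could use these attributes to flag completed events that need a closer look. The `test_hooks_latched` check follows the table. The other checks, the 30-day window, the function name, the finding labels, and the sample values are hypothetical policy choices. It assumes that the record comes from a released build, that flags arrive as booleans, and that the hash is a hex string.

```python
from datetime import datetime, timedelta, timezone
from typing import Any


def review_completed(
    attrs: dict[str, Any],
    expected_sha256: str,
    now: datetime,
    expiry_window: timedelta = timedelta(days=30),  # Hypothetical policy.
) -> list[str]:
    """Return hypothetical finding labels for one completed event."""
    findings = []
    # Assumption: released build, with flags delivered as booleans.
    if attrs.get("test_hooks_latched") is True:
        findings.append("install_unconfirmed")
    if attrs.get("edr_vendor_verified") is not True:
        findings.append("vendor_unverified")
    if attrs.get("edr_root_kind") != "production":
        findings.append("not_production_root")
    # Assumption: the hash is hex, so compare it without regard to case.
    reported = str(attrs.get("edr_package_sha256", ""))
    if reported.lower() != expected_sha256.lower():
        findings.append("sha256_mismatch")
    expires = attrs.get("edr_signature_expires_epoch_s")
    if expires is not None:
        expires_at = datetime.fromtimestamp(int(expires), tz=timezone.utc)
        # Also true when the signature has already expired.
        if expires_at - now <= expiry_window:
            findings.append("signature_expiring")
    return findings


# Hypothetical sample values.
now = datetime(2030, 1, 1, tzinfo=timezone.utc)
digest = "ab" * 32
attrs = {
    "test_hooks_latched": False,
    "edr_vendor_verified": True,
    "edr_root_kind": "production",
    "edr_package_sha256": digest,
    "edr_signature_expires_epoch_s": int((now + timedelta(days=10)).timestamp()),
}
print(review_completed(attrs, digest, now))  # ['signature_expiring']
```

An empty list means only that the VM's own report matches what you expect. Root in the VM can still report any value.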

## Failure kinds and reasons

`edr_outcome_kind` has these values:

| Kind | Meaning | Common reasons |
| - | - | - |
| `switched_off` | Anthropic switched the integration off. A fully third-party deployment has no such switch. | `vendor_blocked` |
| `refused_host` | Claude Desktop or its Windows VM service declined, and the script didn't run. Check your device management settings and the package's location. `flag_state_unknown` means that the app couldn't recently check Anthropic's switch, and doesn't occur in a fully third-party deployment. | `not_machine_managed`, `config_invalid`, `vendor_not_named`, `path_unresolvable`, `path_unreadable`, `path_bad_size`, `flag_state_unknown` |
| `refused_guest` | The VM declined, and the script didn't run. Check the package and its signature with your vendor. | `signature_file_missing`, `signature_invalid`, `signature_expired`, `vendor_unknown`, `script_missing` |
| `script_failed` | The script ran and failed, or the VM couldn't start it or lost track of it. | `script_exit_nonzero`, `script_timeout`, `script_signaled`, `script_not_started`, `script_outcome_unknown` |
| `unknown` | Claude Desktop couldn't learn the result: the VM didn't answer in time, stopped or restarted, or gave an answer that the app doesn't accept. The script may or may not have run. | `deadline_exceeded`, `vm_stopped`, `malformed_status` |
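
When you triage a failed event, a useful first question is whether the script ran. This minimal sketch derives that answer from the kinds and reasons in the table. The function name is hypothetical. It reads the `script_failed` reasons by their names.

```python
from typing import Optional

# For these kinds, the table says that the script didn't run.
NEVER_RAN_KINDS = frozenset({"refused_host", "refused_guest"})

# Assumption: these script_failed reasons mean that the script started.
RAN_REASONS = frozenset(
    {"script_exit_nonzero", "script_timeout", "script_signaled"}
)


def script_ran(kind: Optional[str], reason: Optional[str]) -> Optional[bool]:
    """Hypothetical helper: True if the script ran, False if it didn't,
    and None if the record doesn't settle the question."""
    if kind in NEVER_RAN_KINDS:
        return False
    if kind == "script_failed":
        if reason in RAN_REASONS:
            return True
        if reason == "script_not_started":
            return False
    # Covers switched_off, unknown, script_outcome_unknown, and any unlisted value.
    return None


print(script_ran("refused_guest", "signature_expired"))  # False
print(script_ran("script_failed", "script_timeout"))  # True
print(script_ran("unknown", "vm_stopped"))  # None
```

The third value, `None`, keeps an `unknown` result from being counted as a script that never ran.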

The completed and failed events are the only ones for this feature, but the list of reason values can grow as Claude Desktop changes. Treat a value you don't recognize as a failed install.
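
One way to follow this rule is to count only the completed event as a reported install and to mark unlisted values for review. In this sketch, the `Verdict` type, the function name, and the new reason in the sample are hypothetical. It assumes that the input holds only the two EDR events.

```python
from typing import Any, NamedTuple

COMPLETED = "lam_vm_edr_extension_install_completed"
FAILED = "lam_vm_edr_extension_install_failed"

# Common reasons for each kind. None stands for an absent reason, which
# occurs when the integration is switched off for every vendor.
KNOWN_REASONS = {
    "switched_off": {None, "vendor_blocked"},
    "refused_host": {
        "not_machine_managed", "config_invalid", "vendor_not_named",
        "path_unresolvable", "path_unreadable", "path_bad_size",
        "flag_state_unknown",
    },
    "refused_guest": {
        "signature_file_missing", "signature_invalid", "signature_expired",
        "vendor_unknown", "script_missing",
    },
    "script_failed": {
        "script_exit_nonzero", "script_timeout", "script_signaled",
        "script_not_started", "script_outcome_unknown",
    },
    "unknown": {"deadline_exceeded", "vm_stopped", "malformed_status"},
}


class Verdict(NamedTuple):
    reported_installed: bool
    recognized: bool


def classify(event_name: str, attributes: dict[str, Any]) -> Verdict:
    """Hypothetical helper. event_name is one of the two EDR events."""
    if event_name == COMPLETED:
        return Verdict(reported_installed=True, recognized=True)
    # An unlisted kind has no known reasons, so it is never recognized.
    known = KNOWN_REASONS.get(attributes.get("edr_outcome_kind"), set())
    recognized = attributes.get("edr_outcome_reason") in known
    return Verdict(reported_installed=False, recognized=recognized)


new_reason = {
    "edr_outcome_kind": "refused_guest",
    "edr_outcome_reason": "some_future_reason",  # Hypothetical value.
}
# Prints Verdict(reported_installed=False, recognized=False)
print(classify(FAILED, new_reason))
```

Because the table lists only common reasons, `recognized=False` can mean a rare value as well as a new one.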