# Export telemetry to your collector
Source: https://claude.com/docs/third-party/claude-desktop/telemetry-export

Send session activity from Claude Desktop on 3P to your own OpenTelemetry collector, and choose which content, identity, and traces the export carries

Claude Desktop on third-party (3P) can export session activity to your own OpenTelemetry collector, independently of [what's sent to Anthropic](/docs/third-party/claude-desktop/telemetry). This is the recommended way to retain an audit trail in environments that disable Anthropic-bound telemetry. The export isn't a complete record of a session. See [Content capture](#content-capture).

## Set up the export

Set the keys in these steps where your devices [get their configuration](/docs/third-party/claude-desktop/configuration-format#which-configuration-source-applies-on-a-device). Before you start, check [what the export carries](#what-the-export-carries), which includes each user's identity.

**1. Prepare a collector**

Run a receiver that implements the OpenTelemetry protocol (OTLP) over HTTP in both its protobuf and JSON encodings, as an OpenTelemetry Collector does by default.

* **A logging or SIEM platform that accepts only its own HTTP ingestion format**: run an OpenTelemetry Collector that receives OTLP and forwards to that platform, and set `otlpEndpoint` to the collector's address
* **An `https://` endpoint**: each device opens its own connection to the collector, so the collector must present a TLS certificate the operating system trusts. See [TLS-intercepting proxies](/docs/third-party/claude-desktop/network-proxy#tls-intercepting-proxies) if a TLS-intercepting proxy sits in between.
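
As a starting point, this sketch writes a minimal OpenTelemetry Collector configuration with an OTLP/HTTP receiver that serves TLS. The output path, the certificate paths, and the `debug` exporter are assumptions for illustration, so replace them with your own.

```bash
# Hypothetical output path for the collector configuration.
config="${TMPDIR:-/tmp}/otel-collector.yaml"

cat > "$config" <<'EOF'
receivers:
  otlp:
    protocols:
      http:
        endpoint: 0.0.0.0:4318  # accepts the protobuf and JSON encodings
        tls:
          cert_file: /etc/otel/collector.crt  # hypothetical path
          key_file: /etc/otel/collector.key   # hypothetical path
exporters:
  debug: {}  # placeholder: use the exporter for your platform
service:
  pipelines:
    logs:
      receivers: [otlp]
      exporters: [debug]
    metrics:
      receivers: [otlp]
      exporters: [debug]
    traces:
      receivers: [otlp]
      exporters: [debug]
EOF
```

Each signal has its own pipeline, so you can give logs, metrics, and traces different exporters while the devices send everything to one address.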

**2. Allow the collector's host**

Allow the collector's host on your [perimeter firewall](/docs/third-party/claude-desktop/firewall). The export isn't checked against the agent egress allowlist, so `otlpEndpoint` doesn't need an entry in `allowedEgressHosts`.

**3. Set the endpoint**

Set [`otlpEndpoint`](/docs/third-party/claude-desktop/configuration#otlpendpoint) to the base address of your collector's OTLP/HTTP receiver:

```json
{
  "otlpEndpoint": "https://otel-collector.example.com:4318"
}
```

The app appends the OpenTelemetry request paths itself (`/v1/logs`, `/v1/metrics`, and `/v1/traces` when [traces](#traces-beta) are enabled), so enter the address without those suffixes. A path prefix in front of them, such as `https://observability.example.com/otlp`, is kept. Before you change `otlpProtocol` from its default, read [Exporter protocol](#exporter-protocol).
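
To see which URLs your collector must serve, you can model that rule in a few lines. This is a sketch, not the app's code: the `otlp_url` function is hypothetical, and its check for a leftover suffix is an addition that catches a common mistake.

```bash
# Hypothetical helper: print the request URL for one signal.
otlp_url() {
  local base="$1" signal="$2"
  case "$base" in
    # Added check (assumption): reject an address that already has a suffix.
    */v1/logs|*/v1/metrics|*/v1/traces)
      echo "remove the /v1/... suffix from $base" >&2
      return 1
      ;;
  esac
  # Keep any path prefix and append the signal's request path.
  printf '%s/v1/%s\n' "$base" "$signal"
}

otlp_url https://observability.example.com/otlp logs
# https://observability.example.com/otlp/v1/logs
```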

> [!NOTE]
>
> With `otlpEndpoint` set, all signals go to this one address. Sessions in the Claude and Code tabs ignore Claude Code's per-signal endpoint variables (`OTEL_EXPORTER_OTLP_LOGS_ENDPOINT`, `OTEL_EXPORTER_OTLP_METRICS_ENDPOINT`, and `OTEL_EXPORTER_OTLP_TRACES_ENDPOINT`) in Claude Code's own settings on the device, including managed settings. To send signals to different places, route them in your collector.

**4. Add a credential or headers, if your collector needs them**

To send a credential to your collector, use one of these keys:

* **[`otlpHeadersHelper`](/docs/third-party/claude-desktop/configuration#otlpheadershelper)**: set it to the full path of a script on the device that prints the headers as a JSON object, for example `{"Authorization":"Bearer <token>"}`
* **[`otlpAuthMode`](/docs/third-party/claude-desktop/configuration#otlpauthmode)**: set it to `inference-credential` to send the user's own inference bearer token, which suits only a collector you operate
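
A script for `otlpHeadersHelper` might look like this minimal sketch. It assumes that the token is stored in a file on the device and contains no quotes or backslashes. The `print_headers` name and the token file are hypothetical.

```bash
#!/usr/bin/env bash
# Hypothetical helper: print the headers as a JSON object on stdout.
# Assumption: the token has no characters that need JSON escaping.
print_headers() {
  local token
  token="$(cat "$1")" || return 1
  printf '{"Authorization":"Bearer %s"}\n' "$token"
}

# Demonstration with a throwaway token file.
token_file="$(mktemp)"
printf 'example-token\n' > "$token_file"
print_headers "$token_file"
# {"Authorization":"Bearer example-token"}
rm -f "$token_file"
```

In a real helper, replace the demonstration with one call that reads the token from wherever you keep secrets on the device.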

For routing headers, set [`otlpHeaders`](/docs/third-party/claude-desktop/configuration#otlpheaders) to a JSON object that maps each header name to its value, for example `{"X-Scope-OrgID":"tenant-a","X-Tenant":"agency"}`. Write the object as a JSON string, as described under [Value types](/docs/third-party/claude-desktop/configuration-format#value-types).
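
Writing the object as a JSON string means escaping its inner quotes. This sketch does that for the example headers. The `json_string` function is hypothetical and assumes a single-line value without control characters.

```bash
# Hypothetical helper: wrap a single-line value in a JSON string.
# It escapes backslashes first, then double quotes.
json_string() {
  printf '"%s"' "$(printf '%s' "$1" | sed 's/\\/\\\\/g; s/"/\\"/g')"
}

headers='{"X-Scope-OrgID":"tenant-a","X-Tenant":"agency"}'
printf '{"otlpHeaders": %s}\n' "$(json_string "$headers")"
# {"otlpHeaders": "{\"X-Scope-OrgID\":\"tenant-a\",\"X-Tenant\":\"agency\"}"}
```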

> [!WARNING]
>
> If you set a credential in `otlpHeaders` from an MDM profile, the local configuration file, or your own [bootstrap server](/docs/third-party/claude-desktop/bootstrap), the app sends it to the collector. However, the app treats `otlpHeaders` as routing settings rather than a credential, so it doesn't encrypt the value on the device. The [Enterprise Admin Console](/docs/third-party/claude-desktop/admin-console#keep-secrets-out-of-the-console) refuses to save a credential that it recognizes in `otlpHeaders`, such as an `Authorization` header.

**5. Restart the app and check the collector**

The app reads `otlpEndpoint` and `otlpHeaders` at launch, so users must restart the app after a change. Then send a message in the app, and check the collector's own request logs to confirm that data is arriving. If the collector refuses requests or can't be reached, the app keeps working and drops the affected telemetry batches. The app shows an error only to a user who sends a [rating of a reply](#what-the-export-carries), because the rating fails.
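
Because dropped batches are silent, it can help to probe the collector from a device yourself. This sketch posts an empty OTLP JSON logs request and prints the HTTP status code. The `probe_collector` name is hypothetical, and it assumes that `curl` is installed and that the collector needs no credential.

```bash
# Hypothetical helper: send an empty OTLP/HTTP logs request and
# print only the HTTP status code of the response.
probe_collector() {
  curl --silent --show-error --output /dev/null \
    --write-out '%{http_code}\n' \
    --header 'Content-Type: application/json' \
    --data '{"resourceLogs":[]}' \
    "$1/v1/logs"
}

# Usage, from a device that can reach the collector:
# probe_collector https://otel-collector.example.com:4318
```

A `200` suggests that the path through the firewall works. `curl` can use a different certificate store or proxy than the app, so still confirm the result in the collector's logs.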

## What the export carries

For third-party deployments, the export includes session metadata (event names, durations, token counts, result counts, errors) by default, but not message content. It identifies the signed-in user, as [User attribution](#user-attribution) describes, and in Claude Desktop 20.12914.0 or later it carries a project ID, as [Cost by project](#cost-by-project) describes. It carries nothing about [incognito chats](/docs/third-party/claude-desktop/unified-claude#let-users-start-incognito-chats). For the event schema, see [Monitoring](/docs/cowork/monitoring). For the settings, see the [`otlp*` keys](/docs/third-party/claude-desktop/configuration#otlpendpoint) in the configuration reference.

> [!NOTE]
>
> Two kinds of records can carry text from the user even when [content capture](#content-capture) (`otlpContentCapture`) is off:
>
> * **Skill scans**: if you turn on [skill scanning](/docs/third-party/claude-desktop/extensions#skill-scanning), the export also carries `custom3p_skill_scan_completed` records of scan results. In Claude Desktop 20.10192.0 or later, it also carries `custom3p_plugin_scan_completed` records for uploaded plugins. A record's summary can quote the skill or plugin.
> * **Ratings of Claude's replies**: in Claude Desktop 20.3155.0 or later, users can rate a reply in the Claude tab with **Good response** or **Bad response**. For each rating, the export carries a `custom3p_reply_rated` record with the rating, the reason that the user picked, and the comment that the user typed, but not the conversation. Claude Desktop sends ratings to your collector, not to Anthropic. To remove the rating buttons, in Claude Desktop 20.10192.0 or later, set [`rateChatsEnabled`](/docs/third-party/claude-desktop/configuration#ratechatsenabled) to `false`. Update your devices first, because an [earlier version doesn't recognize the key](/docs/third-party/claude-desktop/mdm#keys-that-an-earlier-version-does-not-recognize). In any version, setting [`otlpDesktopLogLevel`](/docs/third-party/claude-desktop/configuration#otlpdesktoploglevel) to `off` also removes the buttons, and stops all of the [desktop application's own events](#streams-in-the-export).

### Streams in the export

The export carries logs and metrics, under these `service.name` values:

* **`cowork`**: chats and [tasks](/docs/third-party/claude-desktop/unified-claude#what-users-see-with-unified-claude)
* **`claude-code-desktop`**: Code sessions, unless [`otlpResourceAttributes`](/docs/third-party/claude-desktop/configuration#otlpresourceattributes) sets another `service.name`
* **`claude-desktop`**: the desktop application's own events
* **`claude-code`**, or the `service.name` that you set: signed-in terminals, if you [manage Claude Code in the terminal from the Enterprise Admin Console](/docs/third-party/claude-desktop/admin-console-claude-code)

Events on the `claude-desktop` stream include:

* **`desktop_ssh_sandbox_check_failed`**: see [Sandbox events in your collector](/docs/third-party/claude-desktop/ssh-policy#sandbox-events-in-your-collector)
* **`desktop_ssh_policy_check_failed`**: see [Policy events in your collector](/docs/third-party/claude-desktop/ssh-policy#policy-events-in-your-collector)
* **`desktop_local_policy_check_failed`**: see [Policy status on the device](/docs/third-party/claude-desktop/code-policy-status)
* **`builtin_m365_call`**: see [Audit local connector tool calls](/docs/third-party/claude-desktop/connectors-m365-local#audit-local-connector-tool-calls)
* **`custom3p_token_limit_reached`**: in Claude Desktop 20.12914.0 or later, a user reached the [token limit](/docs/third-party/claude-desktop/configuration#inferencemaxtokensperwindow) that you set. The event carries the tokens counted, the limit, and the minutes until the limit resets. A device can send the event again in the same window, for example after the app restarts, so count each user once in an alert.
* **`lam_vm_edr_extension_install_completed`** and **`lam_vm_edr_extension_install_failed`**: see [EDR install events](/docs/third-party/claude-desktop/telemetry-edr-events)
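
One way to count each user once for `custom3p_token_limit_reached` is to deduplicate on the user's identity. This sketch assumes that you extracted one limit window of the `claude-desktop` stream into lines of `event,enduser.id`. That format, the function name, and the sample addresses are hypothetical.

```bash
# Hypothetical helper: read "event,enduser.id" lines (assumed format)
# and print each user who reached the token limit once.
users_at_limit() {
  awk -F, '$1 == "custom3p_token_limit_reached" { print $2 }' | sort -u
}

# Sample input: the same device sent the event twice.
printf '%s\n' \
  'custom3p_token_limit_reached,ana@example.com' \
  'builtin_m365_call,ben@example.com' \
  'custom3p_token_limit_reached,ana@example.com' | users_at_limit
# ana@example.com
```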

[`otlpDesktopLogLevel`](/docs/third-party/claude-desktop/configuration#otlpdesktoploglevel) sets the log level of the `claude-desktop` stream. To add attributes, use [`otlpResourceAttributes`](/docs/third-party/claude-desktop/configuration#otlpresourceattributes), or [define tags](/docs/third-party/claude-desktop/usage-tags) that users fill in.

In Claude Desktop 20.10192.0 or later, a value in `otlpResourceAttributes` can also be an unquoted number, `true`, or `false`, such as `{"cost.center": 4711}`. In earlier versions, a single unquoted value makes the app ignore all of the attributes. Keep the quotes around an ID whose digits must arrive unchanged, such as an ID with leading zeros or more than 15 digits.
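
If you generate the attributes from a script, the quoting rule for IDs could be applied as in this sketch. The `attr_json` function is hypothetical and assumes values without quotes or backslashes.

```bash
# Hypothetical helper: print an ID as a JSON value.
# Assumption: the ID has no characters that need JSON escaping.
attr_json() {
  case "$1" in
    # Quote empty values, values with non-digits, and leading zeros.
    ''|*[!0-9]*|0?*) printf '"%s"\n' "$1" ;;
    *)
      if [ "${#1}" -gt 15 ]; then
        printf '"%s"\n' "$1"  # more than 15 digits: keep it a string
      else
        printf '%s\n' "$1"
      fi
      ;;
  esac
}

attr_json 4711              # 4711
attr_json 004711            # "004711"
attr_json 1234567890123456  # "1234567890123456"
```

While any device runs an earlier version, quoting every value is the safer choice.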

### Cost by project

In Claude Desktop 20.12914.0 or later, the telemetry of a chat or task in a project, and of a Code session in a project's folder on the user's computer, carries the project's ID as `claude.project.id`. To see what each project costs, sum the `claude_code.cost.usage` metric by that attribute.
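
Your backend's query language is the usual place for this sum, but the idea fits in a short sketch. It assumes that you exported the data points as lines of `claude.project.id,value` and that each value is an increment, not a running total. The format, function name, and sample values are hypothetical.

```bash
# Hypothetical helper: read "project_id,cost" lines (assumed format,
# assumed to be increments) and print the total for each project.
cost_by_project() {
  LC_ALL=C awk -F, '
    { sum[$1] += $2 }
    END { for (id in sum) printf "%s %.2f\n", id, sum[id] }
  ' | sort
}

printf '%s\n' proj-a,0.50 proj-b,2.00 proj-a,0.75 | cost_by_project
# proj-a 1.25
# proj-b 2.00
```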

The ID reveals nothing about the project. The export includes the project's name, as `claude.project.name`, only in these cases:

* **Projects that you publish with [`managedProjects`](/docs/third-party/claude-desktop/configuration#managedprojects)**: in chats and tasks, always, with the name that you gave the project. Code sessions carry only the ID.
* **Projects that users create**: only if `otlpContentCapture` includes `userPrompts`

To see costs by a label that you define, such as a client, use [tags](/docs/third-party/claude-desktop/usage-tags).

### User attribution

On the streams from the Claude tab, Code sessions, and the app, every record sent to your collector carries the user's identity as two resource attributes. For signed-in terminals, see [Where data goes](/docs/third-party/claude-desktop/admin-console-claude-code-reference#where-data-goes).

`process.owner` is the operating-system login name. `enduser.id` is the signed-in user's identity, the same identity the app shows in the account menu, and its value depends on the sign-in:

| Sign-in | Value of `enduser.id` |
| - | - |
| A sign-in that carries identity claims, for example Workforce Identity Federation or Google sign-in on Google Cloud's Agent Platform | The identity from the provider's claims, normally the user's email address |
| A credential method with no identity claims, on a device managed from the [Enterprise Admin Console](/docs/third-party/claude-desktop/admin-console) | The email address of the user's Claude account |
| A credential method with no identity claims, on other devices | The operating-system login name |

Credential methods that carry no identity claims include a static key, a credential helper, an application default credentials file, [in-app AWS sign-in](/docs/third-party/claude-desktop/bedrock#in-app-aws-sign-in), and a [named AWS profile](/docs/third-party/claude-desktop/bedrock#named-profile).

These keys change the two attributes:

* **[`endUserAttribution`](/docs/third-party/claude-desktop/configuration#enduserattribution)**: set it to `false` to remove the `enduser.id` identity from both the app and the export. `process.owner` is not controlled by that key and is always present.
* **[`otlpResourceAttributes`](/docs/third-party/claude-desktop/configuration#otlpresourceattributes)**: a static value overrides either attribute. A static `enduser.id` takes precedence over the signed-in identity and is still sent when `endUserAttribution` is `false`. A static `process.owner` replaces the login name.

These attributes are attached only to the OpenTelemetry export. The Anthropic-bound telemetry does not carry them.
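
The table and the two keys combine into an order of precedence for `enduser.id`. This sketch models that order as the section describes it. It isn't the app's code, and the function name, arguments, and sample values are hypothetical.

```bash
# Hypothetical model of the value that the export sends as enduser.id.
# Pass an empty string for a value that doesn't apply.
enduser_id() {
  local static="$1" attribution="$2" claim="$3" console_email="$4" login="$5"
  if [ -n "$static" ]; then
    echo "$static"         # static value in otlpResourceAttributes wins
  elif [ "$attribution" = false ]; then
    return 0               # endUserAttribution is false: no enduser.id
  elif [ -n "$claim" ]; then
    echo "$claim"          # sign-in with identity claims
  elif [ -n "$console_email" ]; then
    echo "$console_email"  # no claims, device managed from the console
  else
    echo "$login"          # no claims, other devices
  fi
}

enduser_id '' true ana@example.com '' ana       # ana@example.com
enduser_id kiosk-7 false ana@example.com '' ana # kiosk-7
enduser_id '' true '' '' ana                    # ana
```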

## Content capture

Content is exported only to your configured `otlpEndpoint`. Anthropic does not receive it. To include content in the export, set [`otlpContentCapture`](/docs/third-party/claude-desktop/configuration#otlpcontentcapture) to an array of categories:

| Category | Captures |
| - | - |
| `userPrompts` | User message text, conversation titles, [names of users' projects](#cost-by-project), and, by default, model responses |
| `assistantResponses` | Model response text, up to the [content length limit](#content-length-limit) |
| `toolDetails` | Tool input arguments (for example, the web-search query string) |
| `toolContent` | Tool output content, up to the [content length limit](#content-length-limit). Requires [traces](#traces-beta). |
| `rawApiBodies` | Inference request and response bodies, up to the [content length limit](#content-length-limit) |

Check what these categories include before you list them:

* **Model responses with `userPrompts`**: listing `userPrompts` also captures model responses by default, even if `assistantResponses` isn't listed. Model responses include the messages that Claude sends in the middle of a task. See [Redact model responses](#redact-model-responses).
* **Missing prompts**: some messages that people send don't produce a [`user_prompt`](/docs/cowork/monitoring#user-prompt-event) event in your collector. Claude Desktop 5.11492.5 and later sends the event for more of these messages. Don't rely on content capture alone to keep what people type.
* **Missing tool content**: in Claude Desktop 20.24353.0 or later, the tool call that Claude uses to save to a project's memory from the [project's chat](/docs/third-party/claude-desktop/data-storage#project-chats) arrives without its text. If you don't capture model responses, the results of Claude's tools that read other chats and sessions also arrive without their text. The same text can still arrive in other events.
* **Conversation titles**: titles arrive on the desktop application's own stream (`claude-desktop`) as a `desktop_session_title_set` event that carries the title of each task and Code session and the Claude Code `session.id` to join on. The event is exported only when [`otlpDesktopLogLevel`](/docs/third-party/claude-desktop/configuration#otlpdesktoploglevel) is `info` or `debug`, and the title text is included only when `otlpContentCapture` includes `userPrompts`.
* **Time zone**: with `userPrompts`, a prompt from the Claude tab can also carry the user's time zone and local time, unless the **Location metadata** switch is off.
* **Extended thinking**: with `rawApiBodies`, Claude Code always redacts Claude's extended-thinking content. See [API request body event](https://code.claude.com/docs/en/monitoring-usage#api-request-body-event) in the Claude Code documentation.
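
For example, a configuration that captures prompts, tool inputs, and conversation titles might look like this sketch. The output path is hypothetical, and the sketch assumes a configuration source that accepts a plain JSON array. Check [Value types](/docs/third-party/claude-desktop/configuration-format#value-types) for the form that your source needs.

```bash
# Hypothetical output path. Assumption: the source accepts a JSON array.
capture_config="${TMPDIR:-/tmp}/claude-capture.json"

# userPrompts also captures model responses by default.
# The info log level lets desktop_session_title_set events through.
cat > "$capture_config" <<'EOF'
{
  "otlpEndpoint": "https://otel-collector.example.com:4318",
  "otlpContentCapture": ["userPrompts", "toolDetails"],
  "otlpDesktopLogLevel": "info"
}
EOF
```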

### Redact model responses

To capture user prompts and redact model response text, set `OTEL_LOG_ASSISTANT_RESPONSES` to `0` in the `env` block of [Claude Code's own managed settings](/docs/third-party/claude-desktop/code#interaction-with-claude-code%E2%80%99s-own-managed-settings), and leave `rawApiBodies` out of `otlpContentCapture`. Your collector still receives [`assistant_response`](/docs/cowork/monitoring#model-response-event) events, with `<REDACTED>` in place of the text. Requires Claude Desktop 2.37337.1 or later.
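
The key in the `env` block might look like this sketch. It writes the fragment to a hypothetical scratch file, not to the managed settings themselves, and it assumes that the value is written as a string. Merge the fragment into your existing managed settings rather than replacing them.

```bash
# Hypothetical scratch file. Don't overwrite existing managed settings.
fragment="${TMPDIR:-/tmp}/redact-responses.json"

# Assumption: environment values are written as strings.
cat > "$fragment" <<'EOF'
{
  "env": {
    "OTEL_LOG_ASSISTANT_RESPONSES": "0"
  }
}
EOF
```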

Check these points before you deploy the setting:

* **Where to set it**: in the highest-priority Claude Code managed settings on the device, not in a per-user Windows registry policy. See **More detail** under [`otlpContentCapture`](/docs/third-party/claude-desktop/configuration#otlpcontentcapture).
* **Your Claude Desktop policy**: new managed settings can replace Claude Desktop's policy, including the sandbox, so follow [Add a key to Claude Code managed settings](/docs/third-party/claude-desktop/code-managed-settings)
* **Background agents**: when an agent that Claude runs in the background finishes, Claude Code passes the agent's final response back to the conversation as a prompt. With the variable set to `0`, the `user_prompt` event for that prompt holds `<REDACTED>` in place of the text. The prompt's trace span does the same when [traces](#traces-beta) are on. Before Claude Desktop 5.11492.5, your collector can receive the text in the event and on the span.
* **Agents in Auto mode**: in [**Auto mode**](/docs/third-party/claude-desktop/configuration#automodeenabled), an agent passes its final response back as a tool input, whether it runs in the foreground or the background. With `toolDetails` listed, the [`tool_result`](/docs/cowork/monitoring#tool-result-event) event for that call holds the response, whole or in part, even with the variable set to `0`. New Code sessions start in **Auto mode** by default.
* **Other text that Claude writes**: the variable doesn't redact other text from Claude. For example, with `toolDetails` listed, a `tool_result` event holds the input that Claude wrote for the tool, whole or in part. Some of Claude's text also arrives as a prompt in a `user_prompt` event, such as a message that Claude sends from one Code session to another.

### Content length limit

In the Claude and Code tabs, the OpenTelemetry export by default cuts [captured](#content-capture) model responses, tool content, and request and response bodies at 61,440 characters each. User prompts are not cut. When a request or response body is cut, the [body event](https://code.claude.com/docs/en/monitoring-usage#api-request-body-event) carries `body_truncated` set to `"true"`, and `body_length` holds the full length in characters.

To change the limit, set [`otlpAttrMaxChars`](/docs/third-party/claude-desktop/configuration#otlpattrmaxchars) to a number of characters from 256 to 15,000,000. The key doesn't change the smaller limits of `tool_input`, an attribute of the `toolDetails` category. To capture whole bodies, find the largest `body_length` on the events where `body_truncated` is `"true"`, and set `otlpAttrMaxChars` slightly above it.
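
That calculation can be sketched as follows. It assumes that you extracted the `body_length` values of the truncated events, one per line. The function name, the 5% margin, and the sample values are assumptions for illustration.

```bash
# Hypothetical helper: read body_length values from truncated events
# and print a candidate value for otlpAttrMaxChars.
suggest_attr_max() {
  awk '
    $1 + 0 > max { max = $1 + 0 }
    END {
      limit = max + int(max / 20)             # assumed margin of 5%
      if (limit < 256) limit = 256            # lowest allowed value
      if (limit > 15000000) limit = 15000000  # highest allowed value
      print limit
    }
  '
}

printf '%s\n' 70000 200000 95000 | suggest_attr_max
# 210000
```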

Before you raise the limit, make sure that both of these are true:

* **Collector**: your collector's request size limit is a few times the size of your longest body, since one export request can carry several bodies. The key counts characters and the collector counts bytes, and one character can use more than one byte.
* **Backend**: your backend accepts attribute values of the new length.
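
For a rough estimate of the collector's request size limit, multiply the characters per body by the bodies per request and by the bytes per character. This sketch assumes UTF-8, which uses at most 4 bytes per character. The function name and the sample numbers are hypothetical.

```bash
# Hypothetical helper: estimate the bytes in one export request.
# $1: characters in the longest body, $2: assumed bodies per request.
# Assumption: up to 4 bytes per character (UTF-8), no other overhead.
request_bytes() {
  echo $(( $1 * $2 * 4 ))
}

request_bytes 210000 3
# 2520000
```

The estimate leaves out other attributes and encoding overhead, so leave some room above it.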

## Traces (beta)

The export doesn't include traces unless you set `otlpTracesEnabled` to `true`. Chats, [tasks](/docs/third-party/claude-desktop/unified-claude#what-users-see-with-unified-claude), and Code sessions then record a trace for each user interaction, with spans for model requests and tool executions. Every event emitted during a span carries that span's `trace_id` and `span_id`.

Traces use the same `otlpEndpoint` and `otlpProtocol` as the rest of the export, including the gRPC fallbacks described in [Exporter protocol](#exporter-protocol). Span and span-event content is controlled by the same `otlpContentCapture` categories as events: with no categories enabled, traces carry metadata only (timing, tool names, durations, token counts).

Trace export has these limits:

* The metrics in this export don't carry trace context, so trace-based correlation covers traces and events. Correlate metrics with a session via the `session.id` attribute.
* Trace export uses Claude Code's session-tracing beta, and the span structure may change while the feature is in beta.

With `otlpEndpoint` set, `otlpTracesEnabled` alone decides whether chats, tasks, and Code sessions export traces. In Claude Desktop 1.52386.0 or later, leaving it unset or `false` keeps traces off even when Claude Code's own settings on the device, including managed settings, turn tracing on.
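
Because the `toolContent` category requires traces, the two keys often go together, as in this sketch. The output path is hypothetical, and the sketch assumes a configuration source that accepts plain JSON booleans and arrays.

```bash
# Hypothetical output path. Assumption: plain JSON values are accepted.
traces_config="${TMPDIR:-/tmp}/claude-traces.json"

# Remove otlpContentCapture to keep the traces to metadata only.
cat > "$traces_config" <<'EOF'
{
  "otlpEndpoint": "https://otel-collector.example.com:4318",
  "otlpTracesEnabled": true,
  "otlpContentCapture": ["toolContent"]
}
EOF
```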

## Exporter protocol

The [`otlpProtocol`](/docs/third-party/claude-desktop/configuration#otlpprotocol) key selects the transport for the telemetry export to your collector: `http/protobuf` (the default), `http/json`, or `grpc`. To receive the streams from the Claude tab, Code sessions, and the app with one collector, set `otlpProtocol` to `http/protobuf` and set `otlpEndpoint` to the address of the collector's OTLP/HTTP receiver (conventionally port 4318).

The protocol applies per session type:

* **[Code](/docs/third-party/claude-desktop/code) sessions**: export over the protocol as configured, including `grpc`
* **Sessions in the Claude tab**: export over the protocol as configured, except that when `otlpProtocol` is `grpc` they export over `http/protobuf` instead in these cases:
  * On Windows
  * On other platforms, whenever the Claude Code engine is given an HTTP proxy (from the operating system's proxy settings, a [pinned proxy](/docs/third-party/claude-desktop/network-proxy#pin-a-proxy-from-managed-configuration), or `HTTPS_PROXY`/`HTTP_PROXY` in a Claude Code settings file)
* **The desktop application's own event stream (`claude-desktop`)**: always exports over `http/json`, whatever `otlpProtocol` is set to

These substitutions change the protocol only, not the endpoint. If `otlpProtocol` is `grpc` and `otlpEndpoint` is your collector's OTLP/gRPC receiver (conventionally port 4317), a stream that exports over HTTP never reaches the collector.
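
To predict which protocol each stream uses, you can model these rules as in this sketch. It isn't the app's code, and the function name and argument values (`claude-tab`, `code`, `app`, `windows`, `yes`) are hypothetical labels.

```bash
# Hypothetical model of the protocol that a stream exports over.
effective_protocol() {
  local stream="$1" configured="$2" os="$3" has_proxy="$4"
  case "$stream" in
    app)
      echo http/json  # the claude-desktop stream ignores otlpProtocol
      ;;
    claude-tab)
      # gRPC falls back on Windows, or elsewhere when a proxy is set.
      if [ "$configured" = grpc ] &&
         { [ "$os" = windows ] || [ "$has_proxy" = yes ]; }; then
        echo http/protobuf
      else
        echo "$configured"
      fi
      ;;
    *)
      echo "$configured"  # Code sessions use the configured protocol
      ;;
  esac
}

effective_protocol code grpc windows no        # grpc
effective_protocol claude-tab grpc windows no  # http/protobuf
effective_protocol app grpc macos no           # http/json
```

With `grpc` configured, the app's own stream always uses HTTP, which is why a single OTLP/gRPC receiver can't receive every stream.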

## Store the OpenTelemetry logs in files

To analyze usage later, have your OpenTelemetry Collector write the export's logs to files.

Claude Desktop's records [identify the user](#user-attribution). With [content capture](#content-capture) on, the records also hold content such as what people type and what Claude answers. The other exporters in your logs pipeline also receive that content.

In your collector's configuration, add one of these exporters to the logs pipeline. The files then hold every log that the pipeline receives, including logs from other applications. The [file exporter](https://github.com/open-telemetry/opentelemetry-collector-contrib/tree/main/exporter/fileexporter) and the S3 exporter are part of the OpenTelemetry Collector's contrib distribution.

> [tab] Folder
>
> Before you restart the collector, create the folder `/var/log/claude-otlp`. Give the collector's account write access, and limit read access to that account and the people who analyze the files. If the collector runs in a container, put the folder on a volume that outlives the container.
>
> ```yaml
> exporters:
>   file/claude:
>     path: /var/log/claude-otlp/logs.jsonl
>     # Without rotation, the collector empties the file each time it starts.
>     rotation:
>       max_megabytes: 100  # start a new file at this size
>       max_backups: 0      # no limit on the number of earlier files
>       max_days: <days>    # delete earlier files after this many days
> service:
>   pipelines:
>     logs:
>       receivers: [otlp]
>       exporters: [file/claude]  # plus your existing exporters
> ```
>
> Restart the collector. After someone runs a task or a Code session, `logs.jsonl` gains lines of OTLP JSON.

> [tab] S3 bucket
>
> Give the collector credentials that can write to the bucket, as the [S3 exporter](https://github.com/open-telemetry/opentelemetry-collector-contrib/tree/main/exporter/awss3exporter) documentation describes. Let only the people who analyze the files read the bucket.
>
> ```yaml
> exporters:
>   awss3/claude:
>     s3uploader:
>       region: <region>
>       s3_bucket: <bucket-name>
>       s3_prefix: desktop
>       unique_key_func_name: uuidv7  # no two files get the same name
>     marshaler: otlp_json
> service:
>   pipelines:
>     logs:
>       receivers: [otlp]
>       exporters: [awss3/claude]  # plus your existing exporters
> ```
>
> Restart the collector. After someone runs a task or a Code session, OTLP JSON files appear in the bucket under `desktop/year=<YYYY>/month=<MM>/day=<DD>/hour=<HH>/minute=<mm>/`.
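
To see which streams have reached the files, you can list the distinct `service.name` values. This sketch assumes compact OTLP JSON, where each attribute is written as `"key":"…","value":{"stringValue":"…"}` without spaces. The `list_streams` name is hypothetical.

```bash
# Hypothetical helper: print each service.name found under a folder once.
# Assumption: the files hold compact OTLP JSON without extra spaces.
list_streams() {
  grep -rohE '"service\.name","value":\{"stringValue":"[^"]*"' "$1" |
    cut -d'"' -f8 | sort -u
}

# Usage, on the collector's host:
# list_streams /var/log/claude-otlp
```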

### Check content capture on a device

To check whether a device sends what people type and the inputs of Claude's tools, search the [stored files](#store-the-opentelemetry-logs-in-files) for a test prompt.

**1. Send a test prompt**

On the device, send the prompt `Run this command: echo laptop1-capture-check` in a new task or a new [Code](/docs/third-party/claude-desktop/code) session, and approve the command if Claude asks. For each check, replace `laptop1` in the prompt and in the search with a new name of letters, digits, and hyphens, so that the search finds only this check's lines.

**2. Search the files**

About ten seconds after Claude replies, run this search in a terminal on the collector's host:

```bash
grep -rohE '(prompt|tool_input)"[^}]*laptop1-capture-check' \
  /var/log/claude-otlp | sort -u
```

For an S3 bucket, create an empty folder and download into it the files written since you sent the prompt. Search that folder instead, and then delete it.
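
Those S3 steps could be scripted as in this sketch, which assumes that the AWS CLI is installed and has read access to the bucket. The `search_s3_logs` name is hypothetical. Pass the prefix of the hour in which you sent the prompt.

```bash
# Hypothetical helper: download one S3 prefix, search it, and clean up.
# Assumption: the AWS CLI is configured with read access to the bucket.
search_s3_logs() {
  local prefix="$1" marker="$2" dir
  dir="$(mktemp -d)" || return 1
  aws s3 cp "$prefix" "$dir" --recursive --quiet
  grep -rohE "(prompt|tool_input)\"[^}]*${marker}" "$dir" | sort -u
  rm -rf "$dir"  # the files can hold captured content
}

# Usage, with your bucket name and the time of the prompt filled in:
# search_s3_logs \
#   's3://<bucket-name>/desktop/year=<YYYY>/month=<MM>/day=<DD>/hour=<HH>/' \
#   laptop1-capture-check
```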

A line that starts with `prompt` shows that `userPrompts` is on. A line that starts with `tool_input` shows that `toolDetails` is on.

If the result isn't what you expect:

* **The line for a category that you set is missing**: check [`otlpContentCapture`](/docs/third-party/claude-desktop/configuration#otlpcontentcapture), restart Claude Desktop, and run the check again.
* **The files gained no records**: check [`otlpEndpoint`](#set-up-the-export) and the collector's own log.