# Unified Claude in Claude Desktop on 3P
Source: https://claude.com/docs/third-party/claude-desktop/unified-claude

Unified Claude brings quick chats and longer agentic tasks together in the Claude tab of Claude Desktop on third-party platforms.

With Unified Claude, users of Claude Desktop on third-party (3P) get a single **Claude** tab for both quick chats and longer agentic tasks. [Code](/docs/third-party/claude-desktop/code) stays separate. Unified Claude is [on by default](#enabling-unified-claude) in current versions of Claude Desktop.

## What users see with Unified Claude

With Unified Claude on, users type into the message box on the home screen without first choosing between a chat and a task. Each message sent from the home screen starts a task. On a device without Claude's virtual machine, the user gets [tasks without shell commands](/docs/third-party/claude-desktop/installation#tasks-without-the-virtual-machine).

Earlier versions of Claude Desktop start a [chat](/docs/third-party/claude-desktop/chat) instead of a task in these cases:

* **Before Claude Desktop 20.3155.0**: a device where the app finds that the virtual machine can't run
* **Before Claude Desktop 20.10192.0**: a Windows device with the legacy `.exe` install

A task is a conversation in the Claude tab in which Claude has more tools than in a chat. For example, Claude can create and change files in folders the user attaches, and create scheduled tasks.

In Claude Desktop 20.10192.0 or later, if a user attaches a text file that contains instructions and doesn't say what to do with it, Claude usually asks the user before it follows them. To have Claude follow the instructions right away, the user can say so in the message.

Users keep their earlier chats and tasks, and the sidebar lists them together.

### Research

In Claude Desktop 20.24353.0 or later, a user can turn on **Research** in the **+** menu of the message box. Claude then searches the web and the user's connectors, and writes a report with sources. A single message with **Research** on can send dozens of requests to your inference provider, and those requests count toward the user's [token limit](/docs/third-party/claude-desktop/configuration#inferencemaxtokensperwindow).

Research has no configuration key of its own. Claude searches only the user's connectors if you [turn off web search](/docs/third-party/claude-desktop/web-tools#disabling-web-tools), or if your provider [has no web search](/docs/third-party/claude-desktop/web-tools#web-search) and you don't configure one. In that case, the menu doesn't offer **Research** to a user who has no connector.

### First start for a new user

In Claude Desktop 20.3155.0 or later, the app asks a new user what kind of work they do before it shows the home screen. A user counts as new when the app's [data folder](/docs/third-party/claude-desktop/data-storage#where-data-lives) for their account on the device holds nothing from earlier use, so updating the app doesn't bring up the question. The app also skips the question on a Windows virtual desktop that it recognizes as one that [resets when users sign out](/docs/third-party/claude-desktop/data-storage#virtual-desktops). If [product analytics](/docs/third-party/claude-desktop/telemetry#non-essential-telemetry) are on, they can include the user's answer.

If the user has a connector, a plugin, or a plugin marketplace from your configuration, Claude can then start a guided setup as the user's first task. In that task, Claude shows the user the plugins and connectors that your organization set up. The task sends requests to your inference provider, as any other task does.

In Claude Desktop 20.10192.0 or later, you can skip both the question and the guided setup by setting [`disableFeatureDiscovery`](/docs/third-party/claude-desktop/configuration#disablefeaturediscovery) to `true`. That key also hides the app's announcements of new features. Users can still start the guided setup themselves by entering `/setup-claude` in the message box.
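
The following is a minimal sketch of that setting. It assumes a JSON configuration with the key at the top level and leaves out your other keys. An MDM profile may express the same key in its own format.

```json theme={null}
{
  "disableFeatureDiscovery": true
}
```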

## Enabling Unified Claude

When a current version of Claude Desktop starts, it treats an unset [`desktopHome`](/docs/third-party/claude-desktop/configuration#desktophome) as `standard`, the value that turns on Unified Claude. The [configuration changelog](/docs/third-party/claude-desktop/configuration-changelog) lists the releases that changed this default.

> [!WARNING]
>
> The default turns on chats and tasks even if [`chatTabEnabled`](/docs/third-party/claude-desktop/configuration#chattabenabled), `chatAdvancedFileAnalysisEnabled`, or [`coworkTabEnabled`](/docs/third-party/claude-desktop/configuration#coworktabenabled) is `false`. Since December 17, 2026, this includes a configuration that used those keys to leave only Code on.
>
> To keep only Code, set `desktopHome` to `off`.
>
> * **Enterprise Admin Console**: If your settings left only Code on, the [console](/docs/third-party/claude-desktop/admin-console#unified-claude-in-the-admin-console) does this for you.
> * **A bootstrap server**: Set `desktopHome` in your [bootstrap response](/docs/third-party/claude-desktop/bootstrap). Once Claude Desktop gets a bootstrap response, it ignores `desktopHome` in your [MDM profile](/docs/third-party/claude-desktop/mdm), even if the response leaves the key out.
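
As a sketch, a configuration that keeps only Code could include the key below. The fragment is a JSON configuration with the key under `chatSurface`. It isn't a complete bootstrap response, so check the bootstrap page for the exact shape.

```json theme={null}
{
  "chatSurface": {
    "desktopHome": "off"
  }
}
```

If you use a bootstrap server, put the key in the response itself. A value that is only in the MDM profile has no effect once the app gets a bootstrap response.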

If you use [`chatSessionRetentionDays`](/docs/third-party/claude-desktop/configuration#chatsessionretentiondays), set [`taskSessionRetentionDays`](/docs/third-party/claude-desktop/configuration#tasksessionretentiondays) as well. `taskSessionRetentionDays` covers every task, including new conversations that start as tasks, as described under [Automatic deletion of idle sessions](/docs/third-party/claude-desktop/data-storage#automatic-deletion-of-idle-sessions). On a [Claude apps gateway](https://code.claude.com/docs/en/claude-apps-gateway), or in versions of Claude Desktop before 19.28495.0, use the key's [earlier name](/docs/third-party/claude-desktop/configuration#earlier-names-of-six-keys), `coworkSessionRetentionDays`.
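
These sketches give chats and tasks the same retention period. The value `90` is a hypothetical example. Both keys take a number of days from 1 to 3650, and the fragments use the flat JSON format, with the key names at the top level. With the current key name:

```json theme={null}
{
  "chatSessionRetentionDays": 90,
  "taskSessionRetentionDays": 90
}
```

With the earlier key name, for a Claude apps gateway or a version before 19.28495.0:

```json theme={null}
{
  "chatSessionRetentionDays": 90,
  "coworkSessionRetentionDays": 90
}
```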

With Unified Claude on, a device that can run Claude's virtual machine needs the VM workspace bundle. A device that doesn't have the bundle downloads it (more than 1 GB) from `downloads.claude.ai` when the user starts their first new conversation. If a proxy or firewall limits downloads on your network, make the changes described under [Workspace or Claude CLI fails to download](/docs/third-party/claude-desktop/installation-troubleshooting#workspace-or-claude-cli-fails-to-download).

To control Unified Claude, use the setting for your deployment:

* **Enterprise Admin Console**: In **Organization settings**, go to the **Capabilities** page under **Desktop 3P** and find the **Unified Claude** switch under **Allowed surfaces**, as described under [Unified Claude in the admin console](/docs/third-party/claude-desktop/admin-console#unified-claude-in-the-admin-console).
* **MDM or a bootstrap server**: Set [`desktopHome`](/docs/third-party/claude-desktop/configuration#desktophome):
  * **`standard`**: Unified Claude is on. Use this value to turn on Unified Claude in earlier versions of Claude Desktop.
  * **`off`**: the Claude tab is off.
  * **A value that Claude Desktop doesn't recognize**, such as `Standard`: Claude Desktop reads it as `off`.
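
For example, this sketch turns on Unified Claude explicitly, which also covers earlier versions where it isn't the default. It shows a JSON configuration with the key under `chatSurface`.

```json theme={null}
{
  "chatSurface": {
    "desktopHome": "standard"
  }
}
```

Write the value in lowercase, because `"Standard"` turns the Claude tab off.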

## How Unified Claude interacts with other settings

Claude Desktop ignores [`chatTabEnabled`](/docs/third-party/claude-desktop/configuration#chattabenabled), `chatAdvancedFileAnalysisEnabled`, and [`coworkTabEnabled`](/docs/third-party/claude-desktop/configuration#coworktabenabled) when your configuration sets `desktopHome`, whether to `standard` or to `off`. It also ignores them while Unified Claude is on by default.

Your other settings still apply, including [`isClaudeCodeForDesktopEnabled`](/docs/third-party/claude-desktop/configuration#isclaudecodefordesktopenabled), which controls Code.
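
The two keys control separate surfaces, so you can combine them. To keep the Claude tab and turn off Code, set `desktopHome` to `standard` and `isClaudeCodeForDesktopEnabled` to `false`.

Setting `chatTabEnabled` to `false` in this configuration would change nothing, because `desktopHome` is set.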

To limit what Claude can do in a task, use settings such as [`disabledBuiltinTools`](/docs/third-party/claude-desktop/configuration#disabledbuiltintools), [`builtinToolPolicy`](/docs/third-party/claude-desktop/configuration#builtintoolpolicy), [`allowedWorkspaceFolders`](/docs/third-party/claude-desktop/configuration#allowedworkspacefolders), and [`scheduledTasksEnabled`](/docs/third-party/claude-desktop/configuration#scheduledtasksenabled). For example, to stop Claude from running shell commands, add `"Bash"` to `disabledBuiltinTools`. That entry applies in Code sessions too, as described under [Sandbox network access](/docs/third-party/claude-desktop/chat#sandbox-network-access).
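
A minimal sketch that blocks shell commands and turns off scheduled tasks could look like this. It assumes that `disabledBuiltinTools` takes a list of tool names and that `scheduledTasksEnabled` takes a boolean. Check the configuration reference for the exact types in your deployment.

```json theme={null}
{
  "disabledBuiltinTools": ["Bash"],
  "scheduledTasksEnabled": false
}
```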

## Give users ready-made projects

In Claude Desktop 20.10192.0 or later, you can prepare projects with instructions for Claude and add them to every user's projects. Update your devices first, because an [earlier version doesn't recognize the key](/docs/third-party/claude-desktop/mdm#keys-that-an-earlier-version-does-not-recognize). Then list the projects in [`managedProjects`](/docs/third-party/claude-desktop/configuration#managedprojects):

```json theme={null}
{
  "managedProjects": [
    {
      "id": "release-notes",
      "name": "Release notes",
      "description": "Draft release notes in the company's format",
      "instructions": "Write one short paragraph for each change, and name the team that made it."
    }
  ]
}
```

Each user gets their own copy of the project on the device, under **Projects**. Claude gets the project's instructions in every task in the project. In the [in-app configuration window](/docs/third-party/claude-desktop/in-app-configuration), the **Add** menu of **Managed projects** also offers **Ask your org**, a project in which Claude answers questions about your organization using the connectors that the user has turned on.

* **If you change an entry**: the change reaches only the copies whose name, description, and instructions the user hasn't changed.
* **If a user deletes their copy**: the project doesn't come back for that user. An entry with a new `id` makes a new project for everyone.
* **If you remove an entry**: users keep their copy.
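
These rules suggest one way to reach users who changed or deleted their copy: publish the project under a new `id`. In this sketch, the `id` `release-notes-v2` and the name `Release notes v2` are hypothetical.

```json theme={null}
{
  "managedProjects": [
    {
      "id": "release-notes-v2",
      "name": "Release notes v2",
      "description": "Draft release notes in the company's format",
      "instructions": "Write one short paragraph for each change, and name the team that made it."
    }
  ]
}
```

Because removing the `release-notes` entry doesn't delete existing copies, users who kept theirs would then have both projects. A different name helps them tell the two apart.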

## Let users start incognito chats

In Claude Desktop 20.10192.0 or later, you can let users start incognito chats. An incognito chat stays out of the user's history and search, and Claude doesn't use [memory](/docs/third-party/claude-desktop/data-storage#memory) in it. Update your devices first, because an [earlier version doesn't recognize the key](/docs/third-party/claude-desktop/mdm#keys-that-an-earlier-version-does-not-recognize). Then set [`incognitoChatsEnabled`](/docs/third-party/claude-desktop/configuration#incognitochatsenabled) to `true`. The key is off by default.
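
A minimal sketch, assuming a JSON configuration with the key at the top level:

```json theme={null}
{
  "incognitoChatsEnabled": true
}
```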

Users then start an incognito chat with **Use incognito**, the ghost icon at the top right of the home screen.

* **When the app deletes the chat**: Claude Desktop deletes an incognito chat from the device when the app quits or restarts, or when the user signs out. After a crash, the app deletes the chat the next time the user starts the app. While the app stays open, it deletes an incognito chat that nobody has used for 30 days, or for the number of days in [`chatSessionRetentionDays`](/docs/third-party/claude-desktop/configuration#chatsessionretentiondays) if you set that key. Deleted chats can't be recovered, so leave `incognitoChatsEnabled` unset if your organization must keep users' conversations.
* **Who gets the content**: your inference provider gets the same content as it does for any other chat, and a connector gets the calls that Claude makes to it. Your [OpenTelemetry collector](/docs/third-party/claude-desktop/telemetry-export) gets nothing about incognito chats.
* **What Claude can't do**: Claude can read the files that the user attaches, but it can't create or change files or artifacts, and it can't run code.
* **Plugins**: plugins that the user uploaded, or installed from a marketplace that isn't your organization's, don't load. Your organization's plugins load, and so do plugins from its marketplaces. Their [hooks](/docs/third-party/claude-desktop/hooks#plugin-hooks) receive prompts and tool results, as in any chat.
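
To shorten how long an unused incognito chat stays on a device where the app remains open, you could set a retention period alongside the key. In this sketch, `7` is a hypothetical value, and the fragment assumes that the key takes a number of days.

```json theme={null}
{
  "incognitoChatsEnabled": true,
  "chatSessionRetentionDays": 7
}
```

`chatSessionRetentionDays` isn't specific to incognito chats, so check its effect on other chats before you lower it.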

If you turn the key off again, users can't start new incognito chats. Incognito chats that are already open continue, and the app still deletes them.

## Location metadata in Claude Desktop

Claude Desktop tells Claude each user's time zone so that Claude can work with the user's dates and times. In Claude Desktop 20.10192.0 or later, you can withhold the time zone from Claude:

* **For one user**: the user turns off the **Location metadata** switch in **Settings > Privacy**.
* **For everyone**: set [`locationMetadataEnabled`](/docs/third-party/claude-desktop/configuration#locationmetadataenabled) to `false`. Users then see the switch off and can't turn it on. Update your devices first, because an [earlier version doesn't recognize the key](/docs/third-party/claude-desktop/mdm#keys-that-an-earlier-version-does-not-recognize).
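
To turn the switch off for everyone, a minimal sketch, assuming a JSON configuration with the key at the top level, is:

```json theme={null}
{
  "locationMetadataEnabled": false
}
```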

With the switch off, Claude Desktop doesn't tell Claude the time zone, except in Code sessions that the user started on an SSH host before the change. In a task or a Code session on the user's computer, Claude can still find out the time zone from that computer's clock. Claude Desktop doesn't tell Claude the user's city or region, whether the switch is on or off.