# Manage Claude Desktop updates
Source: https://claude.com/docs/third-party/claude-desktop/updates

Control when Claude Desktop on 3P installs updates, switch to a slower release channel, or disable auto-update and distribute each version yourself.

On macOS and Windows, Claude Desktop downloads updates from Anthropic's update server automatically by default. On Linux, new versions of the standard package arrive [through apt](/docs/third-party/claude-desktop/telemetry#auto-updates), regardless of the value of `disableAutoUpdates`.

In third-party (3P) deployments you can:

* **[Leave auto-update enabled](#when-automatic-updates-install)** (recommended) so fixes reach users without IT intervention
* **[Switch to a slower release channel](#switch-to-a-slower-release-channel)** so devices get releases later
* **[Disable auto-update](#disable-auto-update)** and distribute new versions through your MDM on your own schedule

See [Auto-update hosts](/docs/third-party/claude-desktop/firewall#auto-update-hosts) for the network paths the updater uses.

## When automatic updates install

Once Claude Desktop has downloaded an update, it restarts itself to install the update after 10 minutes with no Claude window in use and no task running. It also waits while an export or import that someone started is still running. On macOS it reopens by itself; on Windows, it may stay closed until someone opens it.

If the update still isn't installed 72 hours after the download, the app waits for 10 minutes of user inactivity and then restarts itself. A notification appears one minute before that restart. This enforcement is always on. The hours count only while the app is open and the computer is awake.
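
Because sleep doesn't count, the window can span far more than three calendar days. This minimal sketch shows the counting rule; the `Interval` type, the `counted_hours` function, and the usage pattern are hypothetical and don't come from the app.

```python
from __future__ import annotations

from dataclasses import dataclass


@dataclass
class Interval:
    """Hypothetical slice of time after the download finishes."""

    hours: float
    app_open: bool
    awake: bool


def counted_hours(intervals: list[Interval]) -> float:
    """Sum only the time when the app is open and the computer is awake."""
    return sum(i.hours for i in intervals if i.app_open and i.awake)


# Assumed pattern: 8 hours awake, then 16 hours asleep, for three days.
three_days = [Interval(8, True, True), Interval(16, True, False)] * 3
print(counted_hours(three_days))  # 24
```

Under that assumed pattern, 72 wall-clock hours count as 24, so reaching 72 counted hours takes nine such days.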

To install updates sooner, set either of these keys:

* [`autoUpdaterEnforcementHours`](/docs/third-party/claude-desktop/configuration#autoupdaterenforcementhours): shortens the 72-hour enforcement window (1 to 72 hours; values above 72 are rejected). The key sets a deadline, not a delay, and an update usually installs before the window ends. Setting the key also has these effects:
  * The restart happens as soon as the window ends, without waiting for a pause in user activity.
  * An automatic update skips the wait of up to 12 hours that otherwise applies on a Low Data or metered network.
* [`autoUpdaterIdleRestartHours`](/docs/third-party/claude-desktop/configuration#autoupdateridlerestarthours): lets an update install sooner on an idle device where a Claude window stays in front. Set it to a number of hours below the enforcement window.
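
If you generate configuration with a script, you can check both limits before you deploy. This is a minimal sketch; both keys take integer values, and `update_timing` is a hypothetical helper.

```python
from __future__ import annotations

DEFAULT_WINDOW_HOURS = 72


def update_timing(
    enforcement_hours: int | None = None,
    idle_restart_hours: int | None = None,
) -> dict[str, int]:
    """Hypothetical helper that builds and validates the two timing keys."""
    config: dict[str, int] = {}
    window = DEFAULT_WINDOW_HOURS

    if enforcement_hours is not None:
        if not 1 <= enforcement_hours <= DEFAULT_WINDOW_HOURS:
            raise ValueError("autoUpdaterEnforcementHours must be 1 to 72")
        config["autoUpdaterEnforcementHours"] = enforcement_hours
        window = enforcement_hours

    if idle_restart_hours is not None:
        # Set the idle restart to a number of hours below the enforcement window.
        if not 1 <= idle_restart_hours < window:
            raise ValueError("Set autoUpdaterIdleRestartHours to at least 1 and below the window")
        config["autoUpdaterIdleRestartHours"] = idle_restart_hours

    return config


# 24 and 4 are examples.
print(update_timing(24, 4))
```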

With or without `autoUpdaterEnforcementHours`, the enforced restart waits while Claude is working on a task or while the update server isn't responding.
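
The enforcement rules in this section can be summarized as one decision. This sketch models the documented behavior rather than the app's code; the function and its parameters are hypothetical, and it leaves out the one-minute notification.

```python
from __future__ import annotations


def enforced_restart_due(
    counted_hours: float,
    idle_minutes: float,
    task_running: bool,
    server_responding: bool,
    enforcement_hours: int | None = None,
) -> bool:
    """Hypothetical model of when the enforced restart can happen."""
    # These holds apply whether or not autoUpdaterEnforcementHours is set.
    if task_running or not server_responding:
        return False
    if enforcement_hours is not None:
        # Key set: restart when the window ends, even during user activity.
        return counted_hours >= enforcement_hours
    # Key unset: 72 counted hours, then 10 minutes of user inactivity.
    return counted_hours >= 72 and idle_minutes >= 10


print(enforced_restart_due(72, 0, False, True))      # False
print(enforced_restart_due(72, 0, False, True, 72))  # True
```

Setting the key to 72 keeps the default length of the window but removes the wait for inactivity, which is why the two calls differ.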

## Switch to a slower release channel

To switch, set [`releaseChannel`](/docs/third-party/claude-desktop/configuration#releasechannel) to `staggered`. The key has no effect on Linux or on installs from the Microsoft Store. The channels differ as follows:

* **`stable`** (default): devices take each release as it rolls out.
* **`staggered`**: devices typically trail `stable` by 7 to 14 days. Usually once a week, Anthropic marks a tested release from `stable` as the new `staggered` release. Urgent fixes may be released sooner. Features and fixes, including security fixes, reach `staggered` devices later.

> [!WARNING]
>
> Moving a device from `staggered` to `stable` updates it to a newer release, and setting `staggered` again doesn't move it back to the older one. Because `stable` is the default, removing `releaseChannel`, or setting it only in a source the device doesn't read, has the same effect. A device on `staggered` that's ahead of the `staggered` release gets no updates until `staggered` passes its version.
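
The behavior in this warning is consistent with a simple rule: a device moves only to a version newer than the one it has. This sketch assumes dotted numeric versions; `next_update` and the version numbers are hypothetical.

```python
from __future__ import annotations


def parse(version: str) -> tuple[int, ...]:
    """Turn a dotted version such as 'v1.12.0' into a comparable tuple."""
    return tuple(int(part) for part in version.lstrip("v").split("."))


def next_update(
    installed: str, stable: str, staggered: str, channel: str | None = None
) -> str | None:
    """Hypothetical model: return the version to install, or None."""
    # An unset releaseChannel falls back to stable. A value that cannot be
    # read, such as "Stable", is read as staggered.
    target = stable if channel in (None, "stable") else staggered
    # The device never moves to an older version.
    return target if parse(target) > parse(installed) else None


# Made-up versions: the key is removed, then set to staggered again.
print(next_update("1.11.0", "1.12.0", "1.11.0"))               # 1.12.0
print(next_update("1.12.0", "1.12.0", "1.11.0", "staggered"))  # None
```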

### See which release is next

You can usually tell a week ahead which release devices on `staggered` get next, so you have time to tell your users. Anthropic aims to move `staggered` every Thursday, to the newest `stable` release that has been out for at least a week. That's usually the release that the [changelog](/docs/cowork/changelog) dates to the Thursday before.

If Anthropic has since released a fix for that release, `staggered` gets the fixed version, and only the last part of the version number differs. For example, v19.9903.0 and its fix v19.9903.1 came out on a Thursday, and Anthropic moved `staggered` to v19.9903.1 the following Thursday.
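
To estimate the next `staggered` release, you can apply these two rules to release dates copied from the changelog. This is a rough sketch that yields a guess, not Anthropic's selection process; `predict_staggered`, the versions, and the dates are hypothetical.

```python
from __future__ import annotations

from datetime import date, timedelta


def parse(version: str) -> tuple[int, ...]:
    """Turn a dotted version into a comparable tuple."""
    return tuple(int(part) for part in version.lstrip("v").split("."))


def predict_staggered(releases: dict[str, date], move_day: date) -> str | None:
    """Hypothetical estimate of the release that staggered moves to."""
    cutoff = move_day - timedelta(days=7)
    # Rule 1: the newest stable release that has been out for at least a week.
    eligible = [v for v, released in releases.items() if released <= cutoff]
    if not eligible:
        return None
    base = max(eligible, key=parse)
    # Rule 2: prefer a later fix that differs only in the last version part.
    same_line = [
        v
        for v, released in releases.items()
        if parse(v)[:-1] == parse(base)[:-1] and released <= move_day
    ]
    return max(same_line, key=parse)


# Made-up release history; January 15, 2026 is a Thursday.
history = {
    "1.10.0": date(2026, 1, 1),
    "1.11.0": date(2026, 1, 8),
    "1.11.1": date(2026, 1, 12),
    "1.12.0": date(2026, 1, 13),
}
print(predict_staggered(history, date(2026, 1, 15)))  # 1.11.1
```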

Treat this weekly pattern as a guide, not a guarantee. Anthropic may choose another day or another release, for example because of a critical security fix. To hear about each release when it comes out, subscribe to the changelog's [RSS feed](https://claude.com/docs/cowork/changelog/rss.xml).
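
A scheduled job can also poll the feed and report new entries. This minimal sketch assumes the feed uses the standard RSS 2.0 layout, with `item` elements under `channel`; the function names are hypothetical.

```python
from __future__ import annotations

import urllib.request
import xml.etree.ElementTree as ET

FEED_URL = "https://claude.com/docs/cowork/changelog/rss.xml"


def fetch_feed(url: str = FEED_URL) -> bytes:
    """Download the raw feed."""
    with urllib.request.urlopen(url, timeout=30) as response:
        return response.read()


def new_titles(feed: bytes, seen: set[str]) -> list[str]:
    """Return item titles that aren't in `seen`, in feed order."""
    root = ET.fromstring(feed)
    # Assumption: RSS 2.0 layout, rss > channel > item > title.
    titles = [item.findtext("title", "") for item in root.iterfind("./channel/item")]
    return [title for title in titles if title and title not in seen]
```

Call `new_titles(fetch_feed(), seen)` on a schedule, and store the returned titles in `seen` between runs.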

### Where to set the release channel

App versions that predate `releaseChannel` may reject a Windows or Linux machine policy that includes the key, and then turn off local settings.

Where you set `releaseChannel` depends on how the device gets its configuration:

* **An MDM profile that sets only [app-behavior keys](/docs/third-party/claude-desktop/mdm#update-keys-and-managed-precedence)**: put the key in that profile, even if the device also has a bootstrap server or the admin console
* **A [bootstrap server](/docs/third-party/claude-desktop/bootstrap)**: return the key from the server, because [its response replaces the value in the profile that sets `bootstrapUrl`](/docs/third-party/claude-desktop/configuration-format#which-configuration-source-applies-on-a-device)
* **The [admin console](/docs/third-party/claude-desktop/admin-console)**: open **Organization settings**, go to the **Telemetry & updates** page, and set the **Release channel**
* **Any other configuration, with no bootstrap server and no admin console**, such as an MDM profile that sets the inference provider: put the key with the rest of that configuration
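
Across a mixed fleet, these cases can be checked in order, because the app-behavior profile takes priority over the others. In this sketch the function and its flags are hypothetical, and it doesn't cover a device that has both a bootstrap server and the admin console without that profile.

```python
def where_to_set_release_channel(
    behavior_only_profile: bool, bootstrap_server: bool, admin_console: bool
) -> str:
    """Hypothetical helper that names the place to set releaseChannel."""
    if behavior_only_profile:
        # Applies even with a bootstrap server or the admin console.
        return "MDM profile with app-behavior keys"
    if bootstrap_server and admin_console:
        raise ValueError("This helper doesn't cover a device with both")
    if bootstrap_server:
        return "bootstrap server response"
    if admin_console:
        return "admin console"
    return "existing configuration"


print(where_to_set_release_channel(True, True, False))  # MDM profile with app-behavior keys
```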

## Disable auto-update

To stop automatic updates, set [`disableAutoUpdates`](/docs/third-party/claude-desktop/configuration#disableautoupdates) to `true` where you would set [`releaseChannel`](#where-to-set-the-release-channel). In the admin console, turn on the **Block auto-updates** switch on the **Telemetry & updates** page. On Linux, `disableAutoUpdates` doesn't stop updates of the standard package, so [turn off Anthropic's apt repository](/docs/third-party/claude-desktop/telemetry#auto-updates).

Your IT team then distributes each new version. Disabling auto-update is required for [air-gapped environments](/docs/third-party/claude-desktop/offline-installation).
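
This minimal sketch writes the setting as JSON and as a property list, assuming the key takes a Boolean in both formats. It emits only the key and value; the profile wrapper and preference domain that your MDM needs are left out.

```python
import json
import plistlib

# Assumption: disableAutoUpdates is a Boolean in both formats.
settings = {"disableAutoUpdates": True}

as_json = json.dumps(settings)
# A bare property list, not a complete configuration profile.
as_plist = plistlib.dumps(settings).decode("utf-8")

print(as_json)  # {"disableAutoUpdates": true}
print(as_plist)
```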

## Restart open apps after you install a new version

When you install new versions with your own tools, an install can run while Claude Desktop is open. If you set [`disableAutoUpdates`](/docs/third-party/claude-desktop/configuration#disableautoupdates), the open app finds the newer version on the device and shows **Relaunch to update** in the sidebar. Clicking it switches the person to the newer version.

* **macOS**: install while Claude Desktop isn't running. Otherwise, have people quit and reopen Claude Desktop, or click **Relaunch to update** if it appears, soon after the install. Until they do, new windows and some features may fail even though the open window still works.
* **Windows**: with `disableAutoUpdates` set, the app shows **Relaunch to update** for installs from the `.msix` package. Clicking it closes Claude Desktop, and Windows may then open the newer version. If Claude Desktop stays closed, open it again to get the newer version. Quitting and reopening Claude Desktop without clicking **Relaunch to update** can start the earlier version again. Signing out of Windows and back in switches the person to the newer version.
* **Linux**: the open app shows **Relaunch to update** after `apt` installs the newer version.
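
On macOS, a pre-install script can postpone the install while the app is open. This is a minimal sketch, assuming the app's process is named `Claude`; confirm the name in Activity Monitor. The `is_running` helper is hypothetical.

```python
import subprocess


def is_running(process_name: str = "Claude", run=subprocess.run) -> bool:
    """Hypothetical check for a process with this exact name."""
    # Assumption: the app's process is named "Claude".
    result = run(["pgrep", "-x", process_name], capture_output=True)
    # pgrep exits 0 on a match, 1 on no match, and higher on an error.
    if result.returncode not in (0, 1):
        raise RuntimeError(f"pgrep failed with exit code {result.returncode}")
    return result.returncode == 0
```

If `is_running()` returns `True`, have your tool retry later. Someone can still open the app after the check, so run it immediately before the install.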

### Restart open apps automatically

With `disableAutoUpdates` set, you can also have Claude Desktop restart itself when nobody clicks **Relaunch to update**. Two keys control the restart:

* [`installedUpdateEnforcementEnabled`](/docs/third-party/claude-desktop/configuration#installedupdateenforcementenabled): set it to `true` to turn on the restart, which is off by default
* [`installedUpdateEnforcementHours`](/docs/third-party/claude-desktop/configuration#installedupdateenforcementhours): how long the app waits after it finds the newer version. With a number from 1 to 72, the app restarts when those hours end, even while someone is using the computer. With the key unset, the app waits 72 hours and then until the computer has been idle for 10 minutes.

The hours count only while the app is open and the computer is awake, and they start again from zero each time the app starts. The restart also waits while Claude is working on a task, except a task on an SSH host that the app expects to pick up again afterward.
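
These rules can be sketched as one check. It models the documented behavior rather than the app's code; `Task`, `restart_due`, and the parameters are hypothetical, and `counted_hours` stands for the open-and-awake hours counted in the current run of the app.

```python
from __future__ import annotations

from dataclasses import dataclass


@dataclass
class Task:
    """Hypothetical running task."""

    resumable_on_ssh_host: bool = False


def restart_due(
    settings: dict, counted_hours: float, idle_minutes: float, tasks: list[Task]
) -> bool:
    """Hypothetical model of the restart after you install a newer version."""
    if not (
        settings.get("disableAutoUpdates")
        and settings.get("installedUpdateEnforcementEnabled")
    ):
        return False
    # Any task holds the restart, except a resumable one on an SSH host.
    if any(not task.resumable_on_ssh_host for task in tasks):
        return False
    hours = settings.get("installedUpdateEnforcementHours")
    if hours is not None:
        return counted_hours >= hours  # even while the computer is in use
    return counted_hours >= 72 and idle_minutes >= 10


example = {
    "disableAutoUpdates": True,
    "installedUpdateEnforcementEnabled": True,
    "installedUpdateEnforcementHours": 8,  # example value
}
print(restart_due(example, 8, 0, [Task(resumable_on_ssh_host=True)]))  # True
print(restart_due(example, 8, 0, [Task()]))                            # False
```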

On Windows, the restart covers installs from the `.msix` package. Claude Desktop closes and switches to the newest version on the device, and Windows may then open it. If the configuration that turns on the restart also reaches Windows devices, plan for the following:

* **Claude Desktop can stay closed**: if Windows doesn't open Claude Desktop, scheduled tasks and other background work stop until someone opens it.
* **Windows can refuse the switch**: Claude Desktop comes back on the version it had and shows **Relaunch to update** again. Claude Desktop doesn't try the switch again by itself until it next starts, such as after someone quits and reopens it, or until you install a newer version.
* **The switch can affect other people on the same computer**: it can end the tasks of anyone else signed in, and the newest version on the device can be one that was installed for someone else.

Set the restart keys in the same place as `disableAutoUpdates`, such as the same MDM profile or configuration file. If `installedUpdateEnforcementHours` is in an MDM profile that sets only [app-behavior keys](/docs/third-party/claude-desktop/mdm#update-keys-and-managed-precedence), the device ignores `installedUpdateEnforcementEnabled` from every other source, such as a configuration file or a bootstrap server. Set `installedUpdateEnforcementEnabled` in that profile too.
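
A short check can catch a profile that sets the hours without the switch. This sketch assumes you have already loaded the app-behavior profile's keys into a dictionary; `missing_restart_switch` is a hypothetical name.

```python
HOURS = "installedUpdateEnforcementHours"
ENABLED = "installedUpdateEnforcementEnabled"


def missing_restart_switch(behavior_profile: dict) -> bool:
    """Hypothetical lint for an MDM profile with only app-behavior keys."""
    # With HOURS in this profile, ENABLED from other sources is ignored,
    # so the restart stays off unless this profile also sets ENABLED.
    return HOURS in behavior_profile and ENABLED not in behavior_profile


# Assumption: the profile's keys are already parsed into a flat dictionary.
print(missing_restart_switch({HOURS: 24}))                 # True
print(missing_restart_switch({HOURS: 24, ENABLED: True}))  # False
```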

> [!NOTE]
>
> Add the restart keys after your devices have a version that supports them. An earlier version can show people a configuration warning at every launch, or reject the managed configuration that holds the keys and ignore the device's own configuration too.

## Update Claude Desktop on Macs with standard user accounts

On a Mac where you installed the `.pkg` of Claude Desktop 7.37095.0 or later, a user with a standard account gets automatic updates with no administrator prompt.

macOS asks a standard user for an administrator's name and password before an update installs in these cases:

* **Macs where the app came from an earlier `.pkg`, or is in `/Applications` from the `.dmg`**: [deploy the `.pkg` of Claude Desktop 7.37095.0 or later](#deploy-the-pkg-over-an-earlier-install).
* **Macs that several people use**: after an update installs for one standard user, macOS asks the Mac's other standard users before the next update installs. After an update installs for an administrator, or after an administrator enters their name and password at that prompt, macOS asks every standard user. To avoid the prompt on such a Mac, [stop automatic updates](#disable-auto-update) and deploy each version yourself.
* **Macs with a [bootstrap server](/docs/third-party/claude-desktop/bootstrap) or the [admin console](/docs/third-party/claude-desktop/admin-console)**: until the app has downloaded the server's or console's configuration once for a user, macOS can ask that user. For example, macOS can ask before the user's first sign-in.
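
To find Macs at risk of the prompt, you can test inventory records against these three cases. This is a rough sketch; the `Mac` fields are hypothetical and need mapping to your MDM's inventory data, and a match means macOS may ask, not that it will.

```python
from __future__ import annotations

from dataclasses import dataclass

MIN_PKG = (7, 37095, 0)


@dataclass
class Mac:
    """Hypothetical inventory record."""

    pkg_version: tuple[int, ...] | None  # None if no .pkg was installed
    dmg_in_applications: bool = False
    shared: bool = False
    remote_config: bool = False  # bootstrap server or admin console
    config_downloaded: bool = False


def prompt_risks(mac: Mac) -> list[str]:
    """List the cases in which macOS may ask a standard user."""
    risks = []
    earlier_pkg = mac.pkg_version is not None and mac.pkg_version < MIN_PKG
    if earlier_pkg or mac.dmg_in_applications:
        risks.append("install source")
    if mac.shared:
        risks.append("shared Mac")
    if mac.remote_config and not mac.config_downloaded:
        risks.append("configuration not downloaded yet")
    return risks


print(prompt_risks(Mac(None, dmg_in_applications=True, shared=True)))
# ['install source', 'shared Mac']
```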

### Deploy the PKG over an earlier install

The `.pkg` must be at least as new as the app on the Mac, because macOS leaves a newer app unchanged and still reports that the install succeeded. The [`.pkg` download link](https://claude.ai/api/desktop/darwin/universal/pkg/latest/redirect) serves the newest version whose rollout has completed.

1. Send a `GET` request to the download link without following the redirect, and read the version number in the `Location` header.
2. Wait until that version is 7.37095.0 or later and at least as new as the app on the Mac.
3. Deploy the `.pkg` with your MDM, without repackaging it, while Claude Desktop isn't running.
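
The first two steps can be scripted. This is a minimal sketch, assuming the version is the first three-part number in the `Location` header; check a real response before you rely on that pattern. The class and function names are hypothetical.

```python
from __future__ import annotations

import re
import urllib.error
import urllib.request

PKG_URL = "https://claude.ai/api/desktop/darwin/universal/pkg/latest/redirect"
MIN_VERSION = (7, 37095, 0)


class NoRedirect(urllib.request.HTTPRedirectHandler):
    """Decline redirects so urllib raises HTTPError with the headers."""

    def redirect_request(self, req, fp, code, msg, headers, newurl):
        return None


def fetch_location(url: str = PKG_URL) -> str:
    """Step 1: send a GET request and return the Location header."""
    opener = urllib.request.build_opener(NoRedirect)
    try:
        with opener.open(url, timeout=30) as response:
            raise RuntimeError(f"expected a redirect, got HTTP {response.status}")
    except urllib.error.HTTPError as err:
        location = err.headers.get("Location")
        if 300 <= err.code < 400 and location:
            return location
        raise


def parse_version(text: str) -> tuple[int, ...]:
    """Assumption: the first X.Y.Z number in the text is the version."""
    match = re.search(r"(\d+)\.(\d+)\.(\d+)", text)
    if match is None:
        raise ValueError(f"no version found in {text!r}")
    return tuple(int(part) for part in match.groups())


def ready_to_deploy(location: str, installed: str) -> bool:
    """Step 2: the .pkg meets the minimum and isn't older than the app."""
    served = parse_version(location)
    return served >= MIN_VERSION and served >= parse_version(installed)
```

Call `ready_to_deploy(fetch_location(), installed)` with the newest app version among the target Macs, and deploy only when it returns `True`.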