# Track usage with tags (beta)
Source: https://claude.com/docs/third-party/claude-desktop/usage-tags

Define tags that users fill in on projects, chats, and sessions in Claude Desktop on 3P, and see what work costs in your collector or at your gateway

A tag is a label that you define and users fill in, so that you can see what work costs. For example, an organization that bills its work to clients can define a `client` tag. Users fill in the tag on a project and, if you allow it, on a single chat or session. Your [collector](/docs/third-party/claude-desktop/telemetry-export) receives the value with the usage of that work, and you can also send the value to your model provider in a request header.

Tags require Claude Desktop 18.57950.1 or later. Three features require Claude Desktop 19.28495.1 or later: tags on chats, sessions, and scheduled tasks; tags on Code sessions over SSH or in WSL; and the `header` field. Earlier versions ignore `chatsAndSessions` and `header`.
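
If you track which versions your users run, a short script can tell you which tag features each version has. This is a minimal sketch, assuming that versions are integers separated by dots. The feature labels and function names are hypothetical; only the version numbers come from this page.

```python theme={null}
# Minimum versions from this page. The labels are hypothetical shorthand.
MIN_VERSION = {
    "project tags": "18.57950.1",
    "chat, session, and task tags": "19.28495.1",
    "SSH and WSL session tags": "19.28495.1",
    "header": "19.28495.1",
}


def parse_version(text: str) -> tuple[int, ...]:
    # Assumption: every part of the version is an integer.
    return tuple(int(part) for part in text.split("."))


def supported_features(version: str) -> list[str]:
    """Return the labels whose minimum version is at or below `version`."""
    installed = parse_version(version)
    return [
        label
        for label, minimum in MIN_VERSION.items()
        if installed >= parse_version(minimum)
    ]


print(supported_features("19.9000.0"))  # ['project tags']
```

The sketch compares integers because a text comparison would sort `19.9000.0` (a made-up version) after `19.28495.1`.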

## Define tags

Define the tags in the [`usageTags`](/docs/third-party/claude-desktop/configuration#usagetags) setting:

```json theme={null}
{
  "usageTags": [
    {
      "name": "client",
      "required": true,
      "chatsAndSessions": "required",
      "header": "X-Client"
    },
    {
      "name": "team",
      "values": ["Audit", "Tax"],
      "chatsAndSessions": "optional"
    }
  ]
}
```

Each tag takes these fields:

| Field | Description |
| - | - |
| `name` | The tag's name: up to 64 letters, digits, dots, hyphens, and underscores. |
| `values` | Optional. The values that users can choose from. Without this field, users type any text. |
| `required` | Optional. When `true`, users must fill in the tag to create a project. |
| `chatsAndSessions` | Optional. Whether users can add the tag to chats, sessions, and scheduled tasks that aren't in a project: `off` (the default), `optional`, or `required`. |
| `header` | Optional. The name of a request header that carries the tag's value to your model provider: up to 64 letters, digits, hyphens, and underscores. Claude Desktop ignores a tag whose `header` has any other character. [Don't name a header that carries a credential](#see-cost-by-tag-at-your-gateway-or-provider). |

A tag can have up to 1,000 values of up to 80 characters each. In Claude Desktop 20.10192.0 or later, you can type the values in the [in-app configuration window](/docs/third-party/claude-desktop/in-app-configuration), one per line, or add them from a file with **Import CSV**.
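
You can check these limits before you deploy the setting. This is a minimal sketch, not the check that Claude Desktop runs. It assumes that "letters" means ASCII letters and that a name or header can't be empty. `check_tag` is a hypothetical helper.

```python theme={null}
import re

# Assumption: "letters" means ASCII letters, and the value can't be empty.
NAME_PATTERN = re.compile(r"[A-Za-z0-9._-]{1,64}")
HEADER_PATTERN = re.compile(r"[A-Za-z0-9_-]{1,64}")  # no dots, unlike `name`
MODES = {"off", "optional", "required"}


def check_tag(tag: dict) -> list[str]:
    """Return the problems in one `usageTags` entry (hypothetical helper)."""
    problems = []
    if not NAME_PATTERN.fullmatch(tag.get("name", "")):
        problems.append("invalid name")

    values = tag.get("values", [])
    if len(values) > 1000:
        problems.append("more than 1,000 values")
    if any(len(value) > 80 for value in values):
        problems.append("value longer than 80 characters")

    if tag.get("chatsAndSessions", "off") not in MODES:
        problems.append("invalid chatsAndSessions")

    header = tag.get("header")
    if header is not None:
        if not HEADER_PATTERN.fullmatch(header):
            problems.append("invalid header")
        elif header.lower() == "authorization":
            # Add the other headers that carry credentials in your setup.
            problems.append("header carries a credential")
    return problems


print(check_tag({"name": "client", "header": "X-Client"}))  # []
print(check_tag({"name": "client", "header": "X.Client"}))  # ['invalid header']
```

The header check matters most, because Claude Desktop ignores the whole tag when `header` has a character that isn't allowed.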

With `chatsAndSessions` set to `required`, users can't send the first message or create a scheduled task until the tag has a value. The setting doesn't guarantee that all usage is tagged: for example, a scheduled task that already exists doesn't ask for the tag, so usage without the tag can still reach your collector.
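
The `required` field and the `required` value of `chatsAndSessions` apply at different moments. This sketch models which tags hold up each action, assuming that the chat or task isn't in a project. The action names and `blocking_tags` are hypothetical, not part of Claude Desktop.

```python theme={null}
def blocking_tags(tags: list[dict], chosen: dict[str, str], action: str) -> list[str]:
    """Return the names of tags that need a value before `action` can go ahead.

    The action names are hypothetical labels for this sketch.
    """
    if action == "create_project":
        needed = [tag for tag in tags if tag.get("required")]
    elif action in ("first_message", "create_task"):
        # Assumption: the chat, session, or task isn't in a project.
        needed = [tag for tag in tags if tag.get("chatsAndSessions") == "required"]
    else:
        # For example, a run of a task that already exists: nothing waits.
        needed = []
    return [tag["name"] for tag in needed if not chosen.get(tag["name"])]


usage_tags = [
    {"name": "client", "required": True, "chatsAndSessions": "required"},
    {"name": "team", "values": ["Audit", "Tax"], "chatsAndSessions": "optional"},
]

print(blocking_tags(usage_tags, {}, "first_message"))      # ['client']
print(blocking_tags(usage_tags, {}, "run_existing_task"))  # []
```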

## Where users fill in tags

Users fill in tags in these places:

* **A project**: when they create it, and in the **Tags** section of [the project's page](/docs/third-party/claude-desktop/import#open-the-page-of-a-project). Everything in the project gets the project's tags and can't have other tags.
* **A chat or session**: in the **+** menu, under **Tags**. To change a tag later, users select it in the title bar. The change applies from their next message, or from a later one if Claude is still working. The tags of a Code session can't be changed after it starts.
* **A scheduled task**: in its form. Each run gets the task's tags. A task that Claude schedules gets the tags of the chat or session that made it.

A new chat, session, or scheduled task starts with the values that the user last chose on that computer. Quick Entry uses the same values without showing them.
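
These rules decide where new work gets its first values. The sketch below puts them in one order: project first, then the chat or session that scheduled the task, then the user's last choices. That order, the function, and the sample values are assumptions for illustration.

```python theme={null}
from typing import Optional

Tags = dict[str, str]


def starting_tags(
    project_tags: Optional[Tags],
    parent_tags: Optional[Tags],
    last_chosen: Tags,
) -> Tags:
    """Return the tags that new work starts with (hypothetical helper).

    project_tags: None when the work isn't in a project.
    parent_tags: None unless Claude scheduled the task from a chat or session.
    """
    # Assumption: the checks run in this order.
    if project_tags is not None:
        return dict(project_tags)  # the project's tags, and no others
    if parent_tags is not None:
        return dict(parent_tags)
    return dict(last_chosen)


last = {"client": "Acme"}  # made-up value
print(starting_tags(None, None, last))  # {'client': 'Acme'}
print(starting_tags({}, None, last))    # {}
```

The check is `is not None` so that work in a project with no tags stays untagged instead of picking up the user's last choices.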

## See cost by tag in your collector

After you [set up the export](/docs/third-party/claude-desktop/telemetry-export#set-up-the-export), your collector receives each value as an attribute named `claude.project.` followed by the tag's name, for example `claude.project.client`, whether the tag is on a project, a chat, or a session. To see the cost by client, sum the `claude_code.cost.usage` metric by `claude.project.client`.
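
In practice you write this sum in your backend's query language. As a minimal sketch, assume that you exported the data points as a list of records, that each record holds a delta value rather than a running total, and that the attribute is in a flat `attributes` map. The record shape and the amounts are made up; only the metric and attribute names come from this page.

```python theme={null}
from collections import defaultdict

COST_METRIC = "claude_code.cost.usage"


def cost_by_tag(points: list[dict], tag: str) -> dict[str, float]:
    """Sum the cost metric by one tag (hypothetical helper)."""
    attribute = f"claude.project.{tag}"
    totals: dict[str, float] = defaultdict(float)
    for point in points:
        if point["metric"] != COST_METRIC:
            continue
        # Usage without the tag can still arrive, so count it separately.
        key = point["attributes"].get(attribute, "(untagged)")
        # Assumption: each value is a delta, so adding values is correct.
        totals[key] += point["value"]
    return dict(totals)


# Made-up records in an assumed shape.
points = [
    {"metric": COST_METRIC, "value": 1.25, "attributes": {"claude.project.client": "Acme"}},
    {"metric": COST_METRIC, "value": 0.5, "attributes": {"claude.project.client": "Acme"}},
    {"metric": COST_METRIC, "value": 2.0, "attributes": {}},
]

print(cost_by_tag(points, "client"))  # {'Acme': 1.75, '(untagged)': 2.0}
```

If your pipeline stores running totals instead, take the increase of each series over the period before you add the series together.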

A Code session can also get tags from a project, depending on where it runs:

* **On the user's computer, in a folder that belongs to one project with tags**: the project's tags also appear as attributes on the session's telemetry. An archived project gives the session no tags.
* **In a folder that belongs to two projects**: in Claude Desktop 20.12914.0 or later, the session gets the tags of the project whose folder is nearest, or neither project's tags if both projects have the same folder. In earlier versions, the session gets neither project's tags.
* **Over SSH or in WSL**: the session gets only its own tags.
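
The cases above can be sketched as one lookup. In the sketch, a folder belongs to a project when it is the project's folder or is inside it, and "nearest" means the deepest such folder. The sketch leaves out archived projects. `Project`, the function, and the paths are hypothetical.

```python theme={null}
from dataclasses import dataclass
from pathlib import PurePosixPath

NEAREST_WINS_FROM = (20, 12914, 0)  # Claude Desktop 20.12914.0


@dataclass
class Project:  # hypothetical model of a project
    folder: PurePosixPath
    tags: dict[str, str]


def tags_from_project(
    folder: PurePosixPath,
    projects: list[Project],
    version: tuple[int, int, int],
    remote: bool = False,
) -> dict[str, str]:
    """Return the tags that a Code session gets from a project."""
    if remote:
        return {}  # over SSH or in WSL, the session has only its own tags

    matches = [p for p in projects if folder.is_relative_to(p.folder)]
    if not matches:
        return {}
    if len(matches) == 1:
        return dict(matches[0].tags)
    if version < NEAREST_WINS_FROM:
        return {}

    # Every match contains `folder`, so equal depth means the same folder.
    depth = max(len(p.folder.parts) for p in matches)
    nearest = [p for p in matches if len(p.folder.parts) == depth]
    return dict(nearest[0].tags) if len(nearest) == 1 else {}


projects = [
    Project(PurePosixPath("/work"), {"client": "Internal"}),
    Project(PurePosixPath("/work/acme"), {"client": "Acme"}),
]
session = PurePosixPath("/work/acme/api")

print(tags_from_project(session, projects, (20, 12914, 0)))  # {'client': 'Acme'}
print(tags_from_project(session, projects, (20, 10192, 0)))  # {}
```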

## See cost by tag at your gateway or provider

Give the tag a `header`. Each model request of a tagged chat, task, or Code session then carries the value, for example `X-Client: Acme`, with or without a collector.

* **Encoding**: Claude Desktop percent-encodes characters outside printable ASCII, so `Zürich` arrives as `Z%C3%BCrich`.
* **Same name elsewhere**: the tag's header replaces a header of the same name from [`inferenceCustomHeaders`](/docs/third-party/claude-desktop/configuration#inferencecustomheaders) or a credential helper. A request without the tag keeps that header.
* **No header**: a Code session that a [launcher](/docs/third-party/claude-desktop/code-launcher) starts doesn't send the header.
* **Trust**: the header holds what the user chose, so don't use it to grant access, and don't name a header that carries a credential, such as `Authorization`.
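
To test a gateway, it helps to reproduce the encoding and the replacement rule, then decode the value on the receiving side. This is a minimal sketch, not Claude Desktop's code. It assumes UTF-8 bytes (which matches the `Zürich` example), a case-insensitive match on header names, and a literal `%` left unchanged. The function names and sample headers are hypothetical.

```python theme={null}
from typing import Optional
from urllib.parse import quote, unquote

# Printable ASCII, from space (0x20) to tilde (0x7E), passes through unchanged.
# Assumption: that includes a literal "%".
PRINTABLE_ASCII = "".join(chr(code) for code in range(0x20, 0x7F))


def apply_tag_header(
    headers: dict[str, str], name: str, value: Optional[str]
) -> dict[str, str]:
    """Return the request headers after adding one tag (hypothetical helper)."""
    if value is None:
        return dict(headers)  # no tag: an existing header of that name stays
    # Assumption: names match without regard to case, as in HTTP.
    result = {k: v for k, v in headers.items() if k.lower() != name.lower()}
    result[name] = quote(value, safe=PRINTABLE_ASCII)
    return result


def read_tag_header(headers: dict[str, str], name: str) -> Optional[str]:
    """Decode the tag at the gateway. Use it for reporting, not for access."""
    for key, value in headers.items():
        if key.lower() == name.lower():
            return unquote(value)
    return None


custom = {"x-client": "default"}  # made-up value from inferenceCustomHeaders
sent = apply_tag_header(custom, "X-Client", "Zürich")
print(sent)                               # {'X-Client': 'Z%C3%BCrich'}
print(read_tag_header(sent, "x-client"))  # Zürich
```

Under these assumptions, a value that already contains text such as `%41` decodes to something else. A fixed `values` list without `%` avoids that case.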