# Deploy Claude Desktop on 3P with Google Cloud's Agent Platform
Source: https://claude.com/docs/third-party/claude-desktop/vertex

Set up Google Cloud, choose an authentication path for your organization, and configure Claude Desktop on 3P to use Claude models on Google Cloud's Agent Platform

This page is for IT administrators who deploy Claude Desktop on 3P with Google Cloud's Agent Platform (formerly Vertex AI). If you only need the list of configuration keys, skip to [Configuration keys](#configuration-keys).

> [!NOTE]
>
> If your organization uses the Google Cloud offering that Anthropic operates, see [Deploy with Claude Models on Google Cloud (Anthropic managed)](/docs/third-party/claude-desktop/google-cloud-anthropic-managed).

## Choose an authentication approach

Claude Desktop can authenticate to Google Cloud's Agent Platform in several ways. The right way depends on whether your users have Google identities and whether you need per-user attribution in Cloud Audit Logs.

| Scenario | Use | Per-device prerequisite | Per-user Cloud Audit Logs identity | Notes |
| - | - | - | - | - |
| Proof of concept, single team | [Service-account key](#credentials-file) (`inferenceVertexCredentialsFile`) | The key file on each device | No (shared service account) | A long-lived secret distributed to every device. Simplest to start; not recommended for broad rollout. |
| Users have Google Workspace or Cloud Identity accounts | [In-app Google sign-in](#in-app-google-sign-in) (`inferenceVertexOAuth*`) | None | Yes | Users sign in with their Google account inside the app. |
| Users authenticate with a third-party IdP (Entra ID, Okta, Ping, …) and you don't want to provision Google identities | [In-app Workforce Identity sign-in](#in-app-workforce-identity-sign-in) (`inferenceVertexWorkforce*`) | None | Yes (workforce-pool principal) | Users sign in with their corporate identity inside the app. The app runs PKCE against your IdP and exchanges the ID token at Google STS. |
| Your organization already has tooling that obtains a bearer token accepted by Google Cloud's Agent Platform | [Credential helper](/docs/third-party/claude-desktop/configuration#inferencecredentialhelper) (`inferenceCredentialHelper`) | The helper executable on each device | Depends on what the helper obtains | The helper prints a token, and the app sends that token as the bearer token on each inference request. |
| You already operate an LLM proxy | [Gateway provider](/docs/third-party/claude-desktop/gateway) instead of Google Cloud's Agent Platform | None | At your gateway | The proxy holds the Google Cloud credentials; the app authenticates only to the proxy. |

> [!WARNING]
>
> If your Google Workspace or Cloud Identity organization enforces a **Google Cloud session length** of a few hours or less (in the Google Admin console, under **Security > Google Cloud session control**), the in-app Google sign-in stores a refresh token that is subject to that policy, and users will be prompted to sign in again each time the refresh token expires. For short session policies, either mark your OAuth client as a [trusted app exempt from reauthentication](https://support.google.com/a/answer/9368756), or use a service-account key, Workforce Identity sign-in, or the gateway provider instead.

## Set up Google Cloud

Complete these steps once per Google Cloud project, regardless of which authentication approach you chose. You need a project with Owner or Editor access.

**1. Enable the Vertex AI API**

In the [Google Cloud console](https://console.cloud.google.com/apis/library/aiplatform.googleapis.com), enable the **Vertex AI API** for your project.

**2. Enable Claude models in Model Garden**

In the [Model Garden](https://console.cloud.google.com/vertex-ai/model-garden), locate the Claude models you intend to deploy and click **Enable** on each. Model availability varies by region; enable them in the region you will set as `inferenceVertexRegion`.

**3. Grant users access to Google Cloud's Agent Platform**

Each authenticated principal needs permission to call the model. On the project's **IAM** page, grant the **Vertex AI User** role (`roles/aiplatform.user`) to:

* the service account, if using a service-account key file
* the Google group containing your users, if using in-app Google sign-in
* the workforce pool's principals, if using in-app Workforce Identity sign-in

If your organization uses a narrower custom role, it must include at minimum `aiplatform.endpoints.predict`.

**4. Federate to your IdP (optional)**

If your users sign in with Microsoft Entra ID, Okta, or another identity provider and don't have Google accounts, use [in-app Workforce Identity sign-in](#in-app-workforce-identity-sign-in) (recommended). Alternatively, give them Google identities backed by your identity provider, as described in [Federate to a third-party identity provider](#federate-to-a-third-party-identity-provider), and use in-app Google sign-in.
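
If you prefer to script the setup, steps 1 and 3 can be sketched with the `gcloud` CLI, assuming it is installed and signed in as an account that can change the project. The project ID, the group address, and the function names are hypothetical. Step 2 still happens in the Model Garden.

```python
import shlex
import subprocess


def setup_commands(project_id: str, member: str) -> list:
    """Return the gcloud invocations for steps 1 and 3 (hypothetical helper)."""
    return [
        # Step 1: enable the Vertex AI API on the project.
        ["gcloud", "services", "enable", "aiplatform.googleapis.com",
         f"--project={project_id}"],
        # Step 3: grant the Vertex AI User role to one principal.
        ["gcloud", "projects", "add-iam-policy-binding", project_id,
         f"--member={member}", "--role=roles/aiplatform.user"],
    ]


def run_setup(project_id: str, member: str, dry_run: bool = True) -> None:
    """Print each command, and run it only when dry_run is False."""
    for command in setup_commands(project_id, member):
        print(shlex.join(command))
        if not dry_run:
            subprocess.run(command, check=True)


# Hypothetical project and group; replace both with your own values.
run_setup("your-gcp-project", "group:claude-users@example.com")
```

For a service-account key, pass the account as `serviceAccount:` followed by its email address instead of a `group:` member.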

## Prepare devices

### Credentials file

Create a service account in your project, grant it the **Vertex AI User** role, and download its JSON key. Distribute the key file to a fixed path on each device through your device-management tooling and set `inferenceVertexCredentialsFile` to that path.

`inferenceVertexCredentialsFile` accepts any Application Default Credentials JSON format. If your environment already produces an `authorized_user` file (from `gcloud auth application-default login`) or an `external_account` Workforce Identity Federation configuration, you can set the key to that file's path instead. For `external_account` files, the `credential_source` must be of type `file` or `url`; `executable` sources are not supported. Claude Desktop does not obtain the IdP token itself, so separate tooling on the device must obtain the token and write it to the configured location.
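
A minimal pre-deployment check for these rules might look like the sketch below. It assumes the usual Application Default Credentials layout, where `type` names the format and `credential_source` holds a `file`, `url`, or `executable` entry. The function names and the sample path are hypothetical, and the app's own validation may differ.

```python
import json
from pathlib import Path

# The credential formats that this page names.
NAMED_TYPES = {"service_account", "authorized_user", "external_account"}


def check_credentials(credentials: dict) -> list:
    """Return a list of findings; an empty list means nothing was flagged."""
    findings = []
    kind = credentials.get("type")
    if kind not in NAMED_TYPES:
        findings.append(f"type {kind!r} is not named on this page; review it")
    if kind == "external_account":
        source = credentials.get("credential_source", {})
        if "executable" in source:
            findings.append("executable sources are not supported")
        elif "file" not in source and "url" not in source:
            findings.append("credential_source needs a file or url entry")
    return findings


def check_file(path: str) -> list:
    """Load a credentials file from disk and check it."""
    return check_credentials(json.loads(Path(path).read_text(encoding="utf-8")))


# Hypothetical external_account file that reads the IdP token from disk.
sample = {
    "type": "external_account",
    "credential_source": {"file": "/path/to/idp-token"},
}
print(check_credentials(sample))  # prints []
```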

If your file's `token_url` or `service_account_impersonation_url` is outside Google's own services, or its `universe_domain` isn't `googleapis.com`, see [Credentials files that Claude refuses](#credentials-files-that-claude-refuses).

### In-app Google sign-in

No per-device preparation is required. The sign-in experience uses a Google OAuth client that **you create in your own Google Cloud project**; Anthropic does not provide or operate an OAuth client for this flow. Distribute the OAuth client ID and secret in the managed configuration (see [Configure the app](#configure-the-app)).

For token storage and the limits of this approach, see [How in-app Google sign-in works](#how-in-app-google-sign-in-works).

#### Create the OAuth client

**1. Configure the OAuth consent screen**

In the Google Cloud console, in the project where you enabled Claude models, open **APIs & Services > OAuth consent screen**.

If your project belongs to a Google Workspace organization, select the **Internal** user type. Internal apps are limited to users in your Workspace and do not require Google verification, regardless of which scopes they request.

If the project is not in a Workspace organization, you must use the **External** user type. Because this flow requests the `https://www.googleapis.com/auth/cloud-platform` scope, Google classifies the app as using a sensitive scope, and publishing it beyond test users requires Google's OAuth verification process. For that reason, Internal is strongly recommended for enterprise deployments.

**2. Create a Desktop OAuth client**

In **APIs & Services > Credentials**, choose **Create credentials > OAuth client ID**, and select **Desktop app** as the application type.

Record the generated **Client ID** (ending in `.apps.googleusercontent.com`) and **Client secret**. For installed applications, Google does not treat the client secret as confidential; the flow is protected by PKCE and by the loopback redirect, so it is safe to distribute the secret in a managed configuration profile.

You do not need to add redirect URIs. Desktop-app clients permit loopback (`http://127.0.0.1:<port>`) redirects automatically.
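
To see why the client secret alone can't complete a sign-in, here is a generic sketch of the PKCE (RFC 7636, `S256` method) half of the flow, not the app's own code. The client ID and port are hypothetical placeholders, and the authorization endpoint and parameter set are assumptions based on Google's standard installed-app flow.

```python
import base64
import hashlib
import secrets
from urllib.parse import urlencode


def s256_challenge(verifier: str) -> str:
    """Base64url-encode the SHA-256 of the verifier, without padding."""
    digest = hashlib.sha256(verifier.encode("ascii")).digest()
    return base64.urlsafe_b64encode(digest).rstrip(b"=").decode("ascii")


def authorization_url(client_id: str, port: int, verifier: str, state: str) -> str:
    """Build the browser URL; only the hash of the verifier is included."""
    query = urlencode({
        "client_id": client_id,
        "redirect_uri": f"http://127.0.0.1:{port}",
        "response_type": "code",
        "scope": "openid email profile https://www.googleapis.com/auth/cloud-platform",
        "code_challenge": s256_challenge(verifier),
        "code_challenge_method": "S256",
        "state": state,
    })
    # Assumed endpoint: Google's standard OAuth 2.0 authorization endpoint.
    return f"https://accounts.google.com/o/oauth2/v2/auth?{query}"


verifier = secrets.token_urlsafe(64)  # random secret, new for each sign-in
url = authorization_url(
    "1234567890-abc123.apps.googleusercontent.com",  # hypothetical client ID
    50000,  # hypothetical loopback port
    verifier,
    secrets.token_urlsafe(16),
)
print(url)
```

Redeeming the returned authorization code requires the original verifier, so someone who holds only the client secret and an intercepted code can't obtain tokens.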

#### Federate to a third-party identity provider

In-app Google sign-in always opens Google's authorization endpoint, because Google Cloud's Agent Platform accepts only Google-issued access tokens. To have users authenticate with your organization's own identity provider (Microsoft Entra ID, Okta, Ping, or an in-house SAML IdP) instead of a Google password, configure Cloud Identity as a broker:

1. In the Google Admin console, set up [SSO with a third-party IdP](https://support.google.com/cloudidentity/answer/12032922) and assign the SSO profile to your Claude Desktop users' organizational unit.
2. Provision those users into Cloud Identity (via SCIM from your IdP, or Google Cloud Directory Sync) so IAM grants resolve.
3. Optionally set `inferenceVertexOAuthLoginHint` so Google skips its own account chooser and routes straight to your IdP with the user's identity pre-filled.
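
For step 3, one login hint can serve every device because `{username}` expands to the OS login name. The sketch below previews the result, assuming the expansion is a plain substitution; the domain, the user name, and the function are hypothetical.

```python
def preview_login_hint(template: str, os_login_name: str) -> str:
    """Assumption: {username} is replaced verbatim with the OS login name."""
    return template.replace("{username}", os_login_name)


# Hypothetical domain; use the domain of your Cloud Identity users.
config = {"inferenceVertexOAuthLoginHint": "{username}@example.com"}

print(preview_login_hint(config["inferenceVertexOAuthLoginHint"], "jdoe"))
# prints jdoe@example.com
```

A template of this form pre-fills the right identity only where OS login names match the local part of users' addresses.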

### In-app Workforce Identity sign-in

No per-device preparation is required, and users need no `gcloud` CLI, helper script, or Google identity.

**1. Create a workforce pool**

In Google Cloud, create a [workforce pool](https://cloud.google.com/iam/docs/workforce-identity-federation) with an OIDC provider pointing at your organization's IdP, and grant the pool's principals the **Vertex AI User** role on the project.

**2. Register an OAuth client in your IdP**

In your IdP, register a native OAuth client for the app. The app does not send a client secret in this flow, so the client must be public (no client authentication) with PKCE required. The sign-in redirect lands on `http://127.0.0.1:<port>/callback`, where the operating system chooses `<port>` on each sign-in:

* If your IdP permits loopback redirect URIs on any port (the [RFC 8252](https://datatracker.ietf.org/doc/html/rfc8252#section-7.3) native-app pattern, supported by Microsoft Entra ID under the **Mobile and desktop applications** platform), register `http://127.0.0.1/callback` and leave `redirectPort` unset.
* If your IdP requires an exact registered redirect URI (such as Okta or PingFederate), set the `redirectPort` field of `inferenceVertexWorkforceOidc` to a fixed port and register the resulting URI exactly, for example `http://127.0.0.1:53180/callback`.

Register the redirect URI with `127.0.0.1` rather than `localhost`, because the app uses `127.0.0.1` by default and most IdPs do not treat the two as interchangeable. If your IdP accepts only `localhost` in a registered redirect URI, set the `redirectHost` field of [`inferenceVertexWorkforceOidc`](/docs/third-party/claude-desktop/configuration#inferencevertexworkforceoidc) to `localhost` and register `http://localhost/callback` instead, or `http://localhost:<port>/callback` when you set `redirectPort`.
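
The rules above reduce to a small lookup from the two fields to the URI that you register. This is a minimal sketch with a hypothetical function name; the field names and defaults come from this page.

```python
def redirect_uri_to_register(oidc: dict) -> str:
    """Return the URI to register in the IdP (hypothetical helper)."""
    host = oidc.get("redirectHost", "127.0.0.1")  # 127.0.0.1 is the default
    if host not in ("127.0.0.1", "localhost"):
        raise ValueError("redirectHost must be 127.0.0.1 or localhost")
    port = oidc.get("redirectPort")
    # With no fixed port, register the URI without one (any-port IdPs only).
    authority = host if port is None else f"{host}:{port}"
    return f"http://{authority}/callback"


print(redirect_uri_to_register({}))
# prints http://127.0.0.1/callback
print(redirect_uri_to_register({"redirectPort": 53180}))
# prints http://127.0.0.1:53180/callback
print(redirect_uri_to_register({"redirectHost": "localhost", "redirectPort": 53180}))
# prints http://localhost:53180/callback
```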

> [!NOTE]
>
> If you manage this configuration from the Enterprise Admin Console, and developers sign in to your organization from Claude Code in the terminal, add a second redirect URI before they use Claude Code 2.1.345 or later. See [Register the redirect URI for the terminal](/docs/third-party/claude-desktop/admin-console-claude-code#register-the-redirect-uri-for-the-terminal). If `inferenceVertexWorkforceAuthFlow` is `broker`, developers keep using their own Google Cloud credentials in the terminal, and you need the second URI only if you [allow browser sign-in](/docs/third-party/claude-desktop/entra-broker#allow-browser-sign-in-where-your-gateway-uses-the-entra-broker).

**3. Distribute the configuration**

Set these keys in the [managed configuration](#configure-the-app):

* **`inferenceVertexWorkforceAudience`**: the audience of the workforce pool's provider, in the form `//iam.googleapis.com/locations/global/workforcePools/POOL/providers/PROVIDER`
* **`inferenceVertexWorkforceOidc`**: the OIDC client that you registered in your IdP

The app then shows a **Sign in with Google Cloud** page on first launch.
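
A minimal sketch of the two keys together, assuming an IdP that needs an exact redirect URI. The pool ID, provider ID, client ID, and issuer are hypothetical, and JSON is used only to show the shape; your MDM profile may encode the values differently.

```python
import json


def workforce_audience(pool: str, provider: str) -> str:
    """Fill the POOL and PROVIDER placeholders of the audience format."""
    return (
        "//iam.googleapis.com/locations/global/"
        f"workforcePools/{pool}/providers/{provider}"
    )


# All values below are hypothetical placeholders.
workforce_keys = {
    "inferenceVertexWorkforceAudience": workforce_audience("corp-pool", "corp-oidc"),
    "inferenceVertexWorkforceOidc": {
        "clientId": "your-public-client-id",
        "issuer": "https://idp.example.com",
        "redirectPort": 53180,  # omit for IdPs that accept any loopback port
    },
}

print(json.dumps(workforce_keys, indent=2))
```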

#### Workforce Identity tokens and renewal

For the sign-in, the app runs an authorization-code-with-PKCE flow against your IdP in the system browser, exchanges the returned ID token for a Google Cloud access token at `sts.googleapis.com`, and stores the IdP refresh token encrypted with the operating system's secure storage.
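
The exchange step can be sketched as an OAuth 2.0 token exchange (RFC 8693) request, which may help when you reproduce an STS error by hand. The `/v1/token` path, the parameter values, and the `userProject` option are assumptions based on Google's published STS usage, not the app's own code, and the sample values are hypothetical. The sketch builds the request without sending it.

```python
import json
from urllib.parse import urlencode
from urllib.request import Request


def sts_exchange_request(audience: str, id_token: str, user_project: str) -> Request:
    """Build (but do not send) a request that trades an ID token for an access token."""
    body = urlencode({
        "grant_type": "urn:ietf:params:oauth:grant-type:token-exchange",
        "audience": audience,  # inferenceVertexWorkforceAudience
        "scope": "https://www.googleapis.com/auth/cloud-platform",
        "requested_token_type": "urn:ietf:params:oauth:token-type:access_token",
        "subject_token_type": "urn:ietf:params:oauth:token-type:id_token",
        "subject_token": id_token,  # the ID token that the IdP returned
        # Assumption: the billing project travels in the STS options field.
        "options": json.dumps({"userProject": user_project}),
    }).encode("ascii")
    return Request(
        "https://sts.googleapis.com/v1/token",  # assumed path
        data=body,
        headers={"Content-Type": "application/x-www-form-urlencoded"},
        method="POST",
    )


# Hypothetical audience, token, and project.
request = sts_exchange_request(
    "//iam.googleapis.com/locations/global/workforcePools/corp-pool/providers/corp-oidc",
    "ID_TOKEN_FROM_IDP",
    "your-gcp-project",
)
print(request.get_method(), request.full_url)
# prints POST https://sts.googleapis.com/v1/token
```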

The app always requests the `offline_access` scope so that the IdP returns a refresh token for silent renewal. If your IdP rejects `offline_access` on this client (for example, a PingFederate public client without the Refresh Token grant type enabled), set the `omitOfflineAccess` field of `inferenceVertexWorkforceOidc` to `true`. Without a refresh token the app cannot refresh silently, so users will be prompted to sign in again each time the IdP's ID token expires, typically about once an hour.

#### Workforce Identity sign-in through the OS identity broker

When your IdP is Microsoft Entra ID, you can run Workforce Identity sign-in through the [OS identity broker](/docs/third-party/claude-desktop/entra-broker) on Windows and macOS instead of the system browser by setting `inferenceVertexWorkforceAuthFlow` to `broker`. The `issuer` in `inferenceVertexWorkforceOidc` must then be `https://login.microsoftonline.com/TENANT_ID/v2.0`, and no loopback redirect URI is needed. The token exchange at `sts.googleapis.com` is unchanged.
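
A short check can catch a mismatched issuer before you distribute the profile. This is a minimal sketch; the function name, tenant ID, and client ID are hypothetical, and it tests only the issuer's shape.

```python
import re

# The issuer form that the broker flow requires, with any tenant segment.
ENTRA_ISSUER = re.compile(r"https://login\.microsoftonline\.com/[^/]+/v2\.0")


def issuer_fits_flow(config: dict) -> bool:
    """Return False when broker is selected without an Entra v2.0 issuer."""
    if config.get("inferenceVertexWorkforceAuthFlow", "browser") != "broker":
        return True  # this check applies only to the broker flow
    issuer = config.get("inferenceVertexWorkforceOidc", {}).get("issuer", "")
    return ENTRA_ISSUER.fullmatch(issuer) is not None


# Hypothetical tenant and client IDs.
broker_keys = {
    "inferenceVertexWorkforceAuthFlow": "broker",
    "inferenceVertexWorkforceOidc": {
        "clientId": "your-public-client-id",
        "issuer": "https://login.microsoftonline.com/your-tenant-id/v2.0",
    },
}
print(issuer_fits_flow(broker_keys))  # prints True
```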

## Configure the app

1. On an evaluation device, open the [in-app configuration window](/docs/third-party/claude-desktop/in-app-configuration#open-the-configuration-window) (**Developer > Configure Third-Party Inference…**).
2. In the **Connection** section, set **Inference provider** to **Vertex AI**.
3. In the **Vertex AI credentials** card, fill in the [connection fields](#connection-fields).
4. Under **Models**, add at least one **Model list** entry using the publisher model ID, for example `claude-sonnet-5`.
5. Click **Export** to produce a `.mobileconfig` (macOS) or `.reg` (Windows) file, and [deploy the file with MDM](/docs/third-party/claude-desktop/mdm).

### Connection fields

Enter the values for the authentication approach that you chose:

| Field | Service-account key | In-app Google sign-in |
| - | - | - |
| Credential kind | **Cloud vendor profile** | **Interactive sign-in** |
| GCP project ID | `your-gcp-project` | `your-gcp-project` |
| GCP region | for example, `us-east5` | for example, `us-east5` |
| GCP credentials file path | `/path/to/sa-key.json` | *field hidden* |
| Google OAuth client ID | *field hidden* | `1234567890-abc123.apps.googleusercontent.com` |
| Google OAuth client secret | *field hidden* | `GOCSPX-xxxxxxxxxxxxxxxxxxxx` |
| Google OAuth scopes | *field hidden* | *leave empty for the default* |
| Vertex AI base URL | *optional* | *optional* |

Before Claude Desktop 19.28495.1, the names of the **Google OAuth** fields start with **Vertex OAuth**.

For the other authentication approaches, select a different **Credential kind**:

* **[In-app Workforce Identity sign-in](#in-app-workforce-identity-sign-in)**: select **Workforce Identity**
* **[Credential helper](/docs/third-party/claude-desktop/configuration#inferencecredentialhelper)**: select **Helper script**

### Check the connection to Google Cloud

With the **Vertex AI** provider selected in the [in-app configuration window](/docs/third-party/claude-desktop/in-app-configuration#open-the-configuration-window), what the **Test connection** button does depends on **Credential kind**:

* **Cloud vendor profile**: the button sends a short test request to a model from your **Model list** through the app's Claude Code runtime.
* **Any other credential kind**: the button doesn't send a test request to Google Cloud. If your credential helper fails, the result names the error. Otherwise, the result says that the app doesn't test this credential kind.

In earlier releases, the button sends no test request with any credential kind, and the result reads `Vertex auth cannot be probed from the main process.`

To check the connection with any credential kind, send a message through it:

1. In the in-app configuration window, click **Apply Changes**.
2. Click **Save & Restart**. If your changes are already saved, click **Relaunch now** instead.
3. If **Credential kind** is **Interactive sign-in** or **Workforce Identity**, click **Sign in with Google Cloud** after the app relaunches, and complete the sign-in.
4. Send a message. A reply from Claude confirms the connection.

### Configuration keys

Set `inferenceProvider` to `vertex`, supply a project and region, and provide exactly one credential source.

The region can be a single region such as `us-east5`, the `eu` or `us` multi-region, or `global`. The app routes inference to a different endpoint host for multi-regions and `global`; if you allowlist egress by hostname, see the [inference provider egress hosts](/docs/third-party/claude-desktop/firewall#inference-provider-hosts).

For the meaning of each label in the entries below, see [Entry labels](/docs/third-party/claude-desktop/configuration#entry-labels).

#### `inferenceVertexProjectId`

string

Consent required (A value that a bootstrap server delivers applies only after the user approves it, unless machine-scoped device management set that server's address. The `trustBootstrapDelivery` key overrides that default. A value set in an MDM profile, the local configuration file or the Enterprise Admin Console needs no approval.)

Since 1.2581.0

**GCP project ID.** Google Cloud project ID for Vertex AI inference.

***

#### `inferenceVertexRegion`

string

Since 1.2581.0

**GCP region.** GCP region where your Vertex AI Claude models are deployed.

***

#### `inferenceVertexBaseUrl`

string

Consent required

Origin-pinned (A URL that a bootstrap server delivers must share the origin of `bootstrapUrl`, or Claude Desktop drops it. The limit is lifted when `bootstrapOidc` is set, and it does not apply to a value set in an MDM profile, the local configuration file or the Enterprise Admin Console.)

Since 1.2581.0

**Vertex AI base URL.** Private Service Connect endpoint, if you use one.

***

#### `inferenceVertexOAuthClientId`

string

Consent required

Since 1.2581.0

**Google OAuth client ID.** Desktop-app OAuth client ID. Enables Sign in with Google instead of a credentials file.

> **More detail**
>
> With Claude Models on Google Cloud and its default scopes, Code sessions over SSH use this sign-in. On Vertex AI, or with wider scopes, the sign-in's token stays on this computer, so each user runs `gcloud auth application-default login --no-launch-browser` on each Linux or macOS SSH host.

***

#### `inferenceVertexOAuthClientSecret`

string

Since 1.2581.0

**Google OAuth client secret.** Secret for the Desktop-app OAuth client above. Google does not treat such secrets as confidential, so the Admin Console can set it.

***

#### `inferenceVertexOAuthScopes`

string

Since 1.2581.0

**Google OAuth scopes.** Override the Google OAuth scopes (space-separated). The default uses `claude.api`, or `cloud-platform` on Vertex AI.

***

#### `inferenceVertexOAuthLoginHint`

string

Since 1.12603.0

**Google OAuth login hint.** Pre-fill Google's account chooser and forward to your federated IdP. `{username}` expands to the OS login name.

***

#### `inferenceVertexWorkforceAudience`

string

Consent required

Since 1.10628.0

**Workforce Identity audience.** Workforce-pool provider audience. When set, sign-in uses your own IdP plus a GCP STS exchange instead of a Google identity.

***

#### `inferenceVertexWorkforceUserProject`

string

Consent required

Since 1.10628.0

**Workforce Identity billing project.** GCP project for STS billing and quota. Defaults to the Vertex project ID above.

***

#### `inferenceVertexWorkforceAuthFlow`

enum

Since 1.25927.0

**Workforce Identity sign-in flow.** How the IdP sign-in runs: system browser (default) or the OS Microsoft Entra broker.

One of: `browser`, `broker`

> **More detail**
>
> * **`browser`:** register the redirect URI `http://127.0.0.1:<port>/callback` with your identity provider (for Entra, `http://127.0.0.1/callback`).
> * **`broker`:** uses Web Account Manager on Windows or Company Portal on macOS, and does not work on Linux. It can satisfy Conditional Access device and token-protection policies.
>
> `broker` needs Microsoft Entra ID, with the `issuer` in `inferenceVertexWorkforceOidc` set to `https://login.microsoftonline.com/{tenant-id}/v2.0`. Add the redirect URIs from [Register the Entra ID application](https://claude.com/docs/third-party/claude-desktop/entra-broker#register-the-entra-id-application).

***

#### `inferenceVertexWorkforceOidc`

object

Consent required

Since 1.10628.0

**Workforce Identity IdP (OIDC).** Your organization’s OpenID Connect identity provider. Users sign in there, and the app exchanges their ID token at GCP STS.

> **Child attributes (9)**
>
> **clientId** `string` *required*
>
> OAuth client ID of the desktop app registration at your identity provider (public client, PKCE).
>
> **issuer** `string`
>
> HTTPS issuer with OIDC discovery. Set this, or set the authorization and token URLs instead.
>
> > **More detail**
> >
> > Enter your identity provider's discovery URL without `/.well-known/openid-configuration`. End it with a slash if the `issuer` value in the discovery document ends with a slash.
>
> **authorizationUrl** `string`
>
> HTTPS authorization endpoint. Used with the token URL when no issuer is set.
>
> **tokenUrl** `string`
>
> HTTPS token endpoint. Used with the authorization URL when no issuer is set.
>
> **scopes** `string`
>
> Space-separated scopes. Defaults to `openid profile email offline_access`.
>
> **redirectPort** `integer`
>
> Fixed loopback port for the sign-in redirect. Leave unset to use a free port each time.
>
> > **More detail**
> >
> > Leave unset for Entra ID, which accepts any loopback port. Set it for an identity provider that requires an exact port match, such as Okta. Register `http://127.0.0.1:<port>/callback` there, or `http://localhost:<port>/callback` if `redirectHost` is `localhost`.
>
> **redirectHost** `enum`
>
> Use `localhost` only if your IdP’s registered redirect URI specifies it.
>
> One of: `127.0.0.1`, `localhost`
>
> **omitOfflineAccess** `boolean`
>
> Turn on only if your identity provider rejects `offline_access` on this client. Users then sign in again each time the token expires.
>
> **additionalRedirectReferrerHosts** `string`
>
> Space-separated hostnames also accepted as the referrer of the sign-in callback, besides the authorization URL’s host.
>
> > **More detail**
> >
> > If the app rejects the sign-in callback because of its referrer, the app log names the rejected host. Add that hostname here.
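
The `issuer` rule and the required fields above can be sketched as two small helpers. The function names and the IdP addresses are hypothetical, and the checks cover only what this entry states.

```python
DISCOVERY_SUFFIX = "/.well-known/openid-configuration"


def issuer_setting(discovery_url: str, issuer_in_document: str) -> str:
    """Derive the issuer value from the discovery URL and its issuer field."""
    if not discovery_url.endswith(DISCOVERY_SUFFIX):
        raise ValueError("not an OIDC discovery URL")
    base = discovery_url[: -len(DISCOVERY_SUFFIX)]
    # Mirror a trailing slash from the discovery document's issuer value.
    return f"{base}/" if issuer_in_document.endswith("/") else base


def has_required_fields(oidc: dict) -> bool:
    """clientId, plus either issuer or both endpoint URLs."""
    endpoints = "authorizationUrl" in oidc and "tokenUrl" in oidc
    return "clientId" in oidc and ("issuer" in oidc or endpoints)


# Hypothetical IdP whose discovery document lists its issuer with a slash.
print(issuer_setting(
    "https://idp.example.com/.well-known/openid-configuration",
    "https://idp.example.com/",
))
# prints https://idp.example.com/
```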

***

#### `inferenceVertexCredentialsFile`

string

Consent required

Since 1.2581.0

**GCP credentials file path.** Full path to a service-account JSON file. If this key is unset and no other credential source is configured, the app uses Application Default Credentials.

> **More detail**
>
> Code sessions over SSH to a Linux or macOS host use the file at the same path relative to the user's home folder on that host. If the file is not inside the home folder on this computer, those sessions need a launcher. If this key is unset, they use the file that `gcloud auth application-default login` leaves on the host.

***

If none of `inferenceVertexCredentialsFile`, the OAuth client keys, the Workforce Identity keys, or `inferenceCredentialHelper` is set, the Google client library falls back to the standard Application Default Credentials search path on the device (`~/.config/gcloud/application_default_credentials.json`, or `%APPDATA%\gcloud\application_default_credentials.json` on Windows, then the environment's metadata server).

You must also set `inferenceModels` to a list of publisher model IDs, for example `claude-sonnet-5`. See the [Configuration reference](/docs/third-party/claude-desktop/configuration#inferencemodels).
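
Putting the keys together, a minimal sketch of a complete configuration combines the provider, project, region, and models with one credential source. The values repeat this page's placeholders and the function is hypothetical; use **Export** to produce the file that you deploy.

```python
def vertex_config(project: str, region: str, models: list, credentials: dict) -> dict:
    """Merge the shared keys with the keys of one credential source."""
    return {
        "inferenceProvider": "vertex",
        "inferenceVertexProjectId": project,
        "inferenceVertexRegion": region,
        "inferenceModels": models,  # a list of publisher model IDs
        **credentials,
    }


# Placeholder values; pass exactly one of these two credential sources.
service_account = {"inferenceVertexCredentialsFile": "/path/to/sa-key.json"}
google_sign_in = {
    "inferenceVertexOAuthClientId": "1234567890-abc123.apps.googleusercontent.com",
    "inferenceVertexOAuthClientSecret": "GOCSPX-xxxxxxxxxxxxxxxxxxxx",
}

config = vertex_config("your-gcp-project", "us-east5", ["claude-sonnet-5"], google_sign_in)
for key, value in config.items():
    print(key, value)
```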

### Keep Auto mode working after the built-in safety check ends

In [**Auto mode**](/docs/third-party/claude-desktop/configuration#automodeenabled), a safety check reviews Claude's actions and blocks the ones it judges risky. Sessions ask your model provider for the review. Each request that asks for the review describes the session to the provider, with details such as folder paths and a user name.

Claude Code, which runs Claude Desktop's sessions, has a built-in safety check that reviews actions when your provider doesn't. The built-in safety check ends on February 16, 2027, at 10 AM Pacific Time (18:00 UTC), for all organizations. In announcements about this change, "client-side checks" means the built-in safety check, and "server-side checks" means the provider's review.

After the built-in safety check ends, sessions that get the provider's review work as before. An action that needs a review and doesn't get one [waits for a user's approval or doesn't run](/docs/third-party/claude-desktop/gateway-auto-mode#what-users-see-after-the-built-in-safety-check-ends). To keep Auto mode working, do the following before the check ends:

1. **Confirm that your provider reviews actions.** For each model that your users can select, follow [Test Auto mode checks on one device](/docs/third-party/claude-desktop/gateway-auto-mode#test-auto-mode-checks-on-one-device), starting at the step **Start a Code session in Auto mode**. Skip any instruction about the **Server-side Auto mode checks** setting, which has no effect with this provider. The test passes when the diagnostic report shows a `verdict` line and doesn't show a `no_verdict` line.

   Where the [results table](/docs/third-party/claude-desktop/gateway-auto-mode#auto-mode-check-results-in-the-diagnostic-report) tells you to check a gateway, check the proxy that you set with a base URL key, if you use one.

2. **Update Claude Desktop to 19.9903.1 or later on every device.** After the check ends, turns in Auto mode can fail on earlier versions. If you install Claude Code on SSH hosts yourself, [update those hosts first](/docs/third-party/claude-desktop/ssh-remote-sessions#install-new-versions-before-devices-update).
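
Step 2 has an easy-to-miss comparison, sketched below: versions order numerically by dot-separated part. The function name is hypothetical.

```python
def meets_minimum(version: str, minimum: str = "19.9903.1") -> bool:
    """Compare versions part by part as integers, not as strings."""
    def parts(text: str) -> tuple:
        return tuple(int(part) for part in text.split("."))
    return parts(version) >= parts(minimum)


print(meets_minimum("19.39161.1"))       # prints True
```

A plain string comparison would sort `19.39161.1` before `19.9903.1` and wrongly flag that device as out of date.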

If, by the time the built-in safety check ends, your provider doesn't review actions for a model that your users need, turn off **Allow Auto mode** ([`autoModeEnabled`](/docs/third-party/claude-desktop/configuration#automodeenabled)). This removes Auto mode from the Claude tab and the Code tab once each user [quits and reopens Claude Desktop](/docs/third-party/claude-desktop/configuration-format#when-a-configuration-change-on-a-device-takes-effect).

After the built-in safety check ends, sessions ask your provider for the review even if the `CLAUDE_CODE_AUTO_MODE_SERVER` variable is `0`. If you rely on that variable to stop Code sessions from sending session details to your provider, turn off **Allow Auto mode** before the check ends.

### Review of shell commands in Manual mode

In Claude Desktop 19.39161.1 or later, a session in the Claude tab in **Manual** mode asks your inference provider to review Claude's shell commands and the sub-agents that Claude starts, even where [`autoModeEnabled`](/docs/third-party/claude-desktop/configuration#automodeenabled) is `false`. That includes a scheduled task's runs, and a chat where [advanced file analysis](/docs/third-party/claude-desktop/chat#advanced-file-analysis) is on. No Claude Desktop setting turns this review off.

* **What the provider receives**: each request in such a session describes the session, with details such as folder paths and a user name.
* **If the review flags a command**: the command doesn't run, and Claude doesn't ask the user.
* **If a command gets no verdict**: your [`builtinToolPolicy`](/docs/third-party/claude-desktop/configuration#builtintoolpolicy) decides. By default, the command runs, but Claude can refuse it if the request's content prevented the review, for example because the request was too long. With `Bash` set to `"ask"`, Claude asks the user first.
* **If you send requests through your own proxy**: have the proxy pass each request through unchanged. If the proxy refuses requests that ask for the review, turns in the Claude tab can fail.
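
The outcomes above can be summarized as a small decision sketch. The function, its arguments, and the review label are hypothetical.

```python
from typing import Optional


def command_outcome(review: Optional[str], bash_policy: Optional[str] = None,
                    content_prevented_review: bool = False) -> str:
    """review is a hypothetical label: "flagged", or None for no verdict."""
    if review == "flagged":
        return "does not run; user is not asked"
    # No verdict: builtinToolPolicy decides.
    if bash_policy == "ask":
        return "Claude asks the user first"
    if content_prevented_review:
        return "runs, unless Claude refuses it"
    return "runs"


print(command_outcome(None, bash_policy="ask"))
# prints Claude asks the user first
```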

## What users experience

With in-app Google sign-in, users can sign out by revoking the app from their Google Account's [third-party connections page](https://myaccount.google.com/connections); the app detects the revoked token and shows a **Sign in again** prompt.

## How in-app Google sign-in works

When `inferenceVertexOAuthClientId` and `inferenceVertexOAuthClientSecret` are both set, the app shows a **Sign in with Google Cloud** page at first launch. Clicking the button opens the system browser for a standard Google consent flow, and the app listens on a loopback address for the redirect. By default, the app requests the `openid`, `email`, `profile`, and `https://www.googleapis.com/auth/cloud-platform` scopes. On success, the app stores the user's Google refresh token encrypted with the operating system's secure storage (Keychain on macOS, DPAPI on Windows) and closes the sign-in page.

The refresh token stays in the app. For each session, the app exchanges it at Google for a short-lived access token, gives the session that token, and renews it in the background. The app writes no credentials file and doesn't set `GOOGLE_APPLICATION_CREDENTIALS`. Hooks and MCP servers that run on the device, and commands in Code sessions, don't use this sign-in; they use the user's own `gcloud` credentials, if there are any. Before Claude Desktop 5.1231.0, the app wrote the refresh token to a `.gcp-credentials.json` file in each session's folder. Version 5.1231.0 and later delete those files at launch.

If the stored refresh token is revoked or expires, the app shows a **Sign in again** prompt; clicking it reopens the Google consent flow in the browser. If you deploy a new OAuth client ID, the app clears the stored token and shows the sign-in page on next launch.
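
The renewal step can be sketched as a standard OAuth 2.0 refresh-token grant, not as the app's own code. The token endpoint and the `invalid_grant` error for a revoked or expired token are Google's standard OAuth behavior, and the function names and sample values are hypothetical. The sketch builds the request without sending it.

```python
from urllib.parse import urlencode
from urllib.request import Request


def refresh_request(client_id: str, client_secret: str, refresh_token: str) -> Request:
    """Build (but do not send) a request for a short-lived access token."""
    body = urlencode({
        "grant_type": "refresh_token",
        "client_id": client_id,
        "client_secret": client_secret,
        "refresh_token": refresh_token,
    }).encode("ascii")
    # Google's standard OAuth 2.0 token endpoint.
    return Request("https://oauth2.googleapis.com/token", data=body, method="POST")


def next_step(response: dict) -> str:
    """Map a parsed token response to what happens next."""
    if "access_token" in response:
        return "give the access token to the session"
    if response.get("error") == "invalid_grant":
        return "show Sign in again"  # refresh token revoked or expired
    raise ValueError(f"unexpected token response: {response}")


print(next_step({"error": "invalid_grant"}))  # prints show Sign in again
```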

### Notes and limitations

* **Precedence.** When both `inferenceVertexOAuthClientId` and `inferenceVertexCredentialsFile` are set and `inferenceCredentialKind` is not, Google sign-in takes precedence and the credentials file is ignored (the app logs a multi-credential warning). To force the credentials file, set `inferenceCredentialKind` to `vendor-profile` or remove the OAuth client keys.
* **Both keys required.** Set `inferenceVertexOAuthClientId` and `inferenceVertexOAuthClientSecret` together. With only one of them set, the app shows no **Sign in with Google Cloud** page.
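
The two notes above can be sketched as a configuration check. It assumes that no Workforce Identity keys or credential helper are set, covers only the cases that this page describes, and uses a hypothetical function name and return labels.

```python
def expected_credential(config: dict) -> str:
    """Predict the credential source for the OAuth and credentials-file keys."""
    kind = config.get("inferenceCredentialKind")
    has_id = "inferenceVertexOAuthClientId" in config
    has_secret = "inferenceVertexOAuthClientSecret" in config
    has_file = "inferenceVertexCredentialsFile" in config

    if kind == "vendor-profile" and has_file:
        return "credentials file"  # forced, even when OAuth keys are set
    if kind is not None:
        return "decided by inferenceCredentialKind"  # other cases not modeled
    if has_id != has_secret:
        return "incomplete: no sign-in page"  # only one OAuth key is set
    if has_id:
        return "Google sign-in"  # wins over a credentials file
    if has_file:
        return "credentials file"
    return "Application Default Credentials"


# Hypothetical profile that sets both sources and no credential kind.
both = {
    "inferenceVertexOAuthClientId": "id",
    "inferenceVertexOAuthClientSecret": "secret",
    "inferenceVertexCredentialsFile": "/path/to/sa-key.json",
}
print(expected_credential(both))  # prints Google sign-in
```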

## Troubleshoot

To check each key's value and whether the provider settings are valid, see [Verifying the deployment](/docs/third-party/claude-desktop/installation#verifying-the-deployment). To find out why the app doesn't enter 3P mode, see [Troubleshoot installation and setup](/docs/third-party/claude-desktop/installation-troubleshooting#the-app-shows-the-claude-ai-sign-in-screen). Application log locations are listed in [User identity and local data](/docs/third-party/claude-desktop/data-storage#where-data-lives).

### Credentials files that Claude refuses

Claude Desktop 18.57950.2 and later check a credentials file before using it. Claude refuses a file whose `token_url` or `service_account_impersonation_url` is outside Google's own services, or whose `universe_domain` isn't `googleapis.com`. Requests then fail, and the error's details include `This Google credential was refused`.

Claude accepts the files that Google's own tools write, and the address in `credential_source.url` can be your identity provider's. On macOS and Linux, Claude doesn't check a file that only root can change, in folders that only root can write.

If your file's `token_url` or `service_account_impersonation_url` names your organization's own host, do one of the following:

* **List the host**: add the host to `CLAUDE_CODE_GOOGLE_CREDENTIAL_HOSTS`, in the `env` of the [Claude Code managed settings](/docs/third-party/claude-desktop/code#interaction-with-claude-code%E2%80%99s-own-managed-settings) on the device. Separate several hosts with commas, and write a port other than 443 as `host:port`. For another `universe_domain`, add `sts.` followed by the domain. New managed settings can replace Claude Desktop's policy, including the sandbox, so follow [Add a key to Claude Code managed settings](/docs/third-party/claude-desktop/code-managed-settings).
* **Use a credential helper**: set [`inferenceCredentialHelper`](/docs/third-party/claude-desktop/configuration#inferencecredentialhelper) in place of the file. Where [`inferenceCredentialKind`](/docs/third-party/claude-desktop/configuration#inferencecredentialkind) is set, change it to `helper-script`.
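
For the first option, the sketch below derives the value of `CLAUDE_CODE_GOOGLE_CREDENTIAL_HOSTS` from a credentials file. It lists the URLs that name your organization's own host. The function name and the sample hosts are hypothetical.

```python
import json
from urllib.parse import urlsplit


def hosts_to_list(credentials: dict, own_domain: str) -> list:
    """Return the entries that the variable would need for this file."""
    hosts = []
    for field in ("token_url", "service_account_impersonation_url"):
        url = credentials.get(field)
        if not url:
            continue
        parts = urlsplit(url)
        host = parts.hostname or ""
        # List only hosts that belong to your organization.
        if host != own_domain and not host.endswith(f".{own_domain}"):
            continue
        # Write a port other than 443 as host:port.
        hosts.append(host if parts.port in (None, 443) else f"{host}:{parts.port}")
    domain = credentials.get("universe_domain", "googleapis.com")
    if domain != "googleapis.com":
        hosts.append(f"sts.{domain}")
    return list(dict.fromkeys(hosts))  # drop duplicates, keep order


# Hypothetical file whose token_url names the organization's own host.
sample = {"token_url": "https://sts.corp.example.com:8443/v1/token"}
settings = {"env": {"CLAUDE_CODE_GOOGLE_CREDENTIAL_HOSTS": ",".join(hosts_to_list(sample, "corp.example.com"))}}
print(json.dumps(settings))
# prints {"env": {"CLAUDE_CODE_GOOGLE_CREDENTIAL_HOSTS": "sts.corp.example.com:8443"}}
```

Review each host before you list it.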