# Web search and web fetch
Source: https://claude.com/docs/third-party/claude-desktop/web-tools

How Claude Desktop on 3P reaches the internet, which providers support search, and how to control or disable web access

Claude Desktop includes two built-in tools for reaching the web:

* **Web Search** runs a search-engine query and returns ranked results.
* **Web Fetch** retrieves the contents of a specific URL.

In Claude Desktop on third-party (3P), both are subject to your configuration: search depends on your inference provider, and fetch depends on the egress allowlist you set, or on your own MCP server if you route Web Fetch through it.

## Web Search

By default, Web Search is a **server-side tool** that your inference provider runs, not the desktop app. Availability depends on which provider you've configured:

| Provider | Web Search |
| - | - |
| Google Cloud's Agent Platform | Available |
| Microsoft Foundry | Available on both [hosting options](https://platform.claude.com/docs/en/build-with-claude/claude-in-microsoft-foundry#hosting-options) |
| Amazon Bedrock | Not available natively; use the [built-in web search](#built-in-web-search) below |
| Anthropic API | Available |
| Claude Platform on AWS | Available |
| Claude Models on Google Cloud (Anthropic managed) | Available |
| Gateway | Available if your gateway implements Anthropic's `web_search` server tool, passes it through to a provider that does, or runs the search itself; see [Gateway-side search](#gateway-side-search) |

On any provider you can configure the [built-in web search](#built-in-web-search) to choose the search backend yourself. Once it is configured, the app stops offering provider-side search and routes the model's search calls to the built-in server. If you want no web search at all, add `"WebSearch"` to [`disabledBuiltinTools`](/docs/third-party/claude-desktop/configuration#disabledbuiltintools) instead. That entry also blocks the built-in web search tool, so do not combine the two.
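
A minimal sketch of a configuration that turns web search off entirely, assuming `disabledBuiltinTools` is a top-level list of tool names. It has no `websearch` entry, because the same setting would block that server's tool:

```json
{
  "disabledBuiltinTools": ["WebSearch"]
}
```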

With the [Claude apps gateway](https://code.claude.com/docs/en/claude-apps-gateway), Web Search depends on the gateway's upstream provider and settings:

* **Google Cloud's Agent Platform, Microsoft Foundry, or the Anthropic API**: Web Search works, unless a gateway policy holds settings under [`code`](https://code.claude.com/docs/en/claude-apps-gateway-config#apply-code-settings-in-the-code-tab). Such a policy turns Web Search off in the Claude and Code tabs.
* **Amazon Bedrock as the upstream for any model**: configure the [built-in web search](#built-in-web-search), because Claude Desktop can't see which upstream the gateway routes to. To turn web search off instead, add `"WebSearch"` to `disabledBuiltinTools` in the gateway's [Claude Desktop overlay](https://code.claude.com/docs/en/claude-apps-gateway-config#claude-desktop-overlay).

> [!NOTE]
>
> `allowedEgressHosts` doesn't limit web search, whether your provider runs it or the built-in `websearch` server does. To let the agent fetch pages that it finds, add their hosts to `allowedEgressHosts`, or [open public pages to Web Fetch](#open-public-pages-or-package-sites).
>
> In your perimeter firewall and proxy, provider-side search needs no host beyond the inference endpoint. The built-in server needs its search provider's host: `api.search.brave.com`, `api.tavily.com`, `api.exa.ai`, or the host of your `customUrl`. [Image search with Brave](#image-search-with-brave) also needs `imgs.search.brave.com`. The **Egress** section of the in-app configuration window lists these hosts.

### Web search options

| Option | Best for | Where you configure it | Search backend |
| - | - | - | - |
| Provider-native | Google Cloud's Agent Platform, Microsoft Foundry, the Anthropic API, Claude Platform on AWS, Claude Models on Google Cloud (Anthropic managed) | With your provider, if it needs setup. Claude Desktop needs no setting | The provider's |
| [Built-in](#built-in-web-search) | Amazon Bedrock or a custom gateway; or any provider when you want to choose the search backend | `managedMcpServers` | Brave, Tavily, Exa, or your own server |
| [Gateway-side](#gateway-side-search) | A custom gateway you already run | Your gateway's configuration | Whatever your gateway is wired to |
| [Remote search MCP](#remote-search-mcp) | A search MCP you already run, or Amazon Bedrock AgentCore | `managedMcpServers` | Whatever that MCP exposes |

#### Built-in web search

Add the bundled `websearch` server to [`managedMcpServers`](/docs/third-party/claude-desktop/configuration#managedmcpservers). Search runs in the desktop app itself, so it works on every inference provider, including Amazon Bedrock.

You can add it from the [in-app configuration window](/docs/third-party/claude-desktop/in-app-configuration): under **Connectors**, add a **Web search** server, choose the search provider, and supply the vendor key through a headers helper script.

![Web search server card in the in-app configuration window with fields for name, tool policy, headers, and headers helper script, and a search provider menu offering brave, tavily, exa, and custom.](https://mintcdn.com/claude-ai/iVbkJluVpijKTo5a/images/third-party/config-window-web-search.png?fit=max&auto=format&n=iVbkJluVpijKTo5a&q=85&s=19cf4844972d9fd47addec8690db09c8)

The Web search server in the Connectors section of the in-app configuration window, with the search provider menu open.

In the exported configuration, set `provider` to a hosted search vendor (`brave`, `tavily`, or `exa`), which needs the least setup, or to `custom` with `customUrl` set to the address of a search server that you run.

Hosted vendor:

```json
{
  "managedMcpServers": [
    {
      "name": "Web search",
      "server": "websearch",
      "provider": "tavily",
      "headersHelper": "/opt/org/bin/tavily-headers",
      "toolPolicy": { "web_search": "allow" }
    }
  ]
}
```

> [!NOTE]
>
> If `headersHelper` returns one shared hosted-vendor key, the same key is on every device, and a local user can extract it. Use a key from a vendor account or team that you keep for Claude Desktop alone, so that the exposure is limited to billing abuse on that key. For regulated environments, set spend caps and rotate the key on a schedule, or have `headersHelper` fetch a per-user key: Tavily and Exa support per-user or per-team keys; see their key-management docs.

Your own server:

```json
{
  "managedMcpServers": [
    {
      "name": "Web search",
      "server": "websearch",
      "provider": "custom",
      "customUrl": "https://search.internal.example.com/v1/search",
      "headersHelper": "/opt/org/bin/search-headers",
      "toolPolicy": { "web_search": "allow" }
    }
  ]
}
```

The `headersHelper` paths in these examples are for macOS and Linux. [Short-lived credentials with a headers helper](/docs/third-party/claude-desktop/managed-mcp-servers#short-lived-credentials-with-a-headers-helper) explains where to install the helper and how to write the path for Windows devices. The same steps apply to a `websearch` entry.

In the Claude tab, Claude runs each search without an approval prompt, so the entry needs no `toolPolicy` to allow searches. To have Claude Desktop ask the user before every search, including in Auto mode, set `web_search` to `"ask"` in the entry's `toolPolicy`, or set `WebSearch` to `"ask"` in [`builtinToolPolicy`](/docs/third-party/claude-desktop/configuration#builtintoolpolicy). Do so if your users must read each query before it leaves the device.

Outside Auto mode, Claude Desktop also asks in these cases, unless the entry's `toolPolicy` sets `web_search` to `"allow"`:

* **Standing approvals are off**: [`mcpPersistentAlwaysAllowEnabled`](/docs/third-party/claude-desktop/configuration#mcppersistentalwaysallowenabled) is `false`. The user can then allow searches for the rest of the task.
* **The user chose to be asked**: the user set the tool to **Needs approval** on the **Permissions** tab of the server's page, under **Plugins > Your plugins > Show all**.

Before Claude Desktop 19.9903.0, users are prompted to approve each search unless the entry's `toolPolicy` sets `web_search` to `"allow"`. For Code sessions, see [Tool permissions for managed MCP servers](/docs/third-party/claude-desktop/configuration#tool-permissions-for-managed-mcp-servers).
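
As a sketch, an entry that requires approval for every search differs from the hosted-vendor example only in its `toolPolicy` value. The helper path is the same illustrative path used in that example:

```json
{
  "managedMcpServers": [
    {
      "name": "Web search",
      "server": "websearch",
      "provider": "tavily",
      "headersHelper": "/opt/org/bin/tavily-headers",
      "toolPolicy": { "web_search": "ask" }
    }
  ]
}
```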

`headersHelper` is an executable that prints the auth header as a flat JSON object to stdout, as described under [Short-lived credentials with a headers helper](/docs/third-party/claude-desktop/managed-mcp-servers#short-lived-credentials-with-a-headers-helper).

| Provider | Header your script should output |
| - | - |
| `brave` | `{"X-Subscription-Token": "<key>"}` |
| `tavily` | `{"Authorization": "Bearer <key>"}` |
| `exa` | `{"x-api-key": "<key>"}` |
| `custom` | Whatever your search server expects |

Don't put the key in the entry's `headers` object, which is for values that aren't secret.
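
A minimal sketch of a headers helper that prints the headers from the table above. The key file path, the `PROVIDER` constant, and the `auth_header` function are hypothetical, and the file stands in for whatever secret store your organization uses:

```python
#!/usr/bin/env python3
"""Print the search provider's auth header as a flat JSON object."""
import json
import sys
from pathlib import Path

# Hypothetical settings: match PROVIDER to the entry's "provider" value, and
# replace the key file with a call to your own secret store.
PROVIDER = "tavily"
KEY_FILE = Path("/opt/org/etc/search-key")


def auth_header(provider: str, key: str) -> dict:
    """Return the header that the given hosted vendor expects."""
    if provider == "brave":
        return {"X-Subscription-Token": key}
    if provider == "tavily":
        return {"Authorization": f"Bearer {key}"}
    if provider == "exa":
        return {"x-api-key": key}
    raise ValueError(f"no known header for provider {provider!r}")


if __name__ == "__main__":
    if KEY_FILE.is_file():
        # Only the JSON object goes to stdout.
        print(json.dumps(auth_header(PROVIDER, KEY_FILE.read_text().strip())))
    else:
        # Diagnostics go to stderr so they never mix with the header output.
        print(f"key file not found: {KEY_FILE}", file=sys.stderr)
```

A key file on the device is readable by a local user, so a helper that fetches a per-user key narrows the exposure.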

With `provider: "custom"`, each search follows this contract:

* **Request**: Claude Desktop sends an HTTP `POST` to `customUrl` exactly as written (nothing is substituted into the URL), with `Content-Type: application/json`, any headers from `headers` and `headersHelper`, and the body `{"q": "<search terms>"}`.
* **Response**: your server must answer within 15 seconds with a 2xx status and a JSON body of the form `{"results": [{"title": "...", "url": "...", "snippet": "..."}]}`.
* **Result limits**: results without a `url` are dropped, at most 10 are used, and each `snippet` is truncated to 1,000 characters. Before Claude Desktop 20.10192.0, each `snippet` is truncated to 600 characters.
* **Retries**: in Claude Desktop 20.10192.0 or later, if your server doesn't answer in time, or answers with `429` or a 5xx status, Claude Desktop can send the same search up to two more times within 30 seconds.
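
A minimal sketch of a server that follows this request and response format. The in-memory `INDEX`, the keyword matching, and the `/v1/search` path check are hypothetical stand-ins for your own search index. The sketch assumes that requests carry a `Content-Length` header and that a reverse proxy in front of it handles TLS and checks the auth header:

```python
import json
import sys
from http.server import BaseHTTPRequestHandler, ThreadingHTTPServer

# Hypothetical index; replace with a query to your real search backend.
INDEX = [
    {"title": "VPN setup", "url": "https://docs.example.com/vpn",
     "snippet": "How to connect from a managed laptop."},
    {"title": "Expense policy", "url": "https://docs.example.com/expenses",
     "snippet": "What you can claim and how to file it."},
]
MAX_RESULTS = 10    # Claude Desktop uses at most 10 results.
MAX_SNIPPET = 1000  # Claude Desktop truncates longer snippets.


def search(query: str) -> dict:
    """Return documents whose title or snippet contains any query term."""
    terms = query.lower().split()
    hits = [
        doc for doc in INDEX
        if any(term in f"{doc['title']} {doc['snippet']}".lower() for term in terms)
    ]
    return {
        "results": [
            {**doc, "snippet": doc["snippet"][:MAX_SNIPPET]}
            for doc in hits[:MAX_RESULTS]
        ]
    }


class SearchHandler(BaseHTTPRequestHandler):
    def do_POST(self):
        # Hypothetical path; it must match the path in customUrl.
        if self.path != "/v1/search":
            self.send_error(404)
            return
        try:
            # Assumption: the request body has a Content-Length header.
            length = int(self.headers.get("Content-Length", 0))
            query = json.loads(self.rfile.read(length))["q"]
        except (ValueError, KeyError, TypeError):
            self.send_error(400)
            return
        body = json.dumps(search(str(query))).encode("utf-8")
        self.send_response(200)
        self.send_header("Content-Type", "application/json")
        self.send_header("Content-Length", str(len(body)))
        self.end_headers()
        self.wfile.write(body)


# Start the server only when a port is given on the command line.
if __name__ == "__main__" and len(sys.argv) == 2:
    ThreadingHTTPServer(("127.0.0.1", int(sys.argv[1])), SearchHandler).serve_forever()
```

Because Claude Desktop can retry a search, the handler has no side effects, so a repeated request is harmless.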

#### Image search with Brave

In Claude Desktop 20.10192.0 or later, if `provider` is `brave`, Claude can also search for images on the web and show them in its answers in the Claude tab. Image search is off by default. To turn it on, set [`mcpAppWidgetsEnabled`](/docs/third-party/claude-desktop/configuration#mcpappwidgetsenabled) (**Interactive content**) to `true`. This setting also turns on [ready-made cards](/docs/third-party/claude-desktop/telemetry#drawings-and-charts-in-conversations), which are left out of records of Claude's responses.

* **Where requests go**: Claude Desktop sends the search terms to `api.search.brave.com` with your key. Claude Desktop then loads small copies of the images from `imgs.search.brave.com`, without your key.
* **What your inference provider gets**: the search terms and the titles of the images are part of the conversation, but the images themselves aren't.
* **When Claude asks first**: Claude searches for images without asking, unless the user has set the search server to **Needs approval** or [`mcpPersistentAlwaysAllowEnabled`](/docs/third-party/claude-desktop/configuration#mcppersistentalwaysallowenabled) is `false`.
* **When image search is unavailable**: Claude can't search for images if you turn off web search or require approval for it, or if the user has blocked the search server. Claude also can't search for images in Code sessions.
* **How you turn off only image search**: set `image_search` to `"blocked"` in the entry's `toolPolicy`.
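
A minimal sketch of a configuration that turns image search on. The helper path `/opt/org/bin/brave-headers` is hypothetical. The entry doesn't set `web_search` to `"ask"`, because requiring approval for web search makes image search unavailable:

```json
{
  "mcpAppWidgetsEnabled": true,
  "managedMcpServers": [
    {
      "name": "Web search",
      "server": "websearch",
      "provider": "brave",
      "headersHelper": "/opt/org/bin/brave-headers",
      "toolPolicy": { "web_search": "allow" }
    }
  ]
}
```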

#### Gateway-side search

If your inference gateway can execute search itself, the search key stays server-side and never reaches end-user devices.

For the LiteLLM proxy server, enable [`websearch_interception`](https://docs.litellm.ai/docs/tutorials/claude_code_websearch) in `callbacks` and configure a search backend in the proxy. The gateway intercepts the model's `web_search_20250305` request, runs the search, and returns results to Claude Desktop.

If your gateway translates between API formats (for example, Anthropic to OpenAI chat completions), note that `web_search_20250305` is an Anthropic server tool with no chat-completions equivalent. The translation layer needs to handle it explicitly: run the search when the model requests it and emit `server_tool_use` and `web_search_tool_result` blocks in the response. Ask your account team for a reference implementation.
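
As a rough sketch, the two content blocks pair up through a shared ID. The ID, query, title, and URL are hypothetical placeholders, and the fields other than the two block types are assumed from Anthropic's web search tool format, so check them (and further result fields such as `encrypted_content`) against the API reference:

```json
[
  {
    "type": "server_tool_use",
    "id": "srvtoolu_example",
    "name": "web_search",
    "input": { "query": "example search terms" }
  },
  {
    "type": "web_search_tool_result",
    "tool_use_id": "srvtoolu_example",
    "content": [
      {
        "type": "web_search_result",
        "title": "Example result",
        "url": "https://www.example.com/page"
      }
    ]
  }
]
```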

#### Remote search MCP

Connect a search MCP server as a remote `managedMcpServers` entry: either one you host, or Amazon Bedrock AgentCore Gateway with the Web Search target enabled (configure AgentCore for JWT authentication through your identity provider). Whether this stays inside your boundary depends on where the server is hosted; AgentCore is available in commercial AWS regions.

In Claude Desktop 20.24353.0 or later, Web Search can use your server's search tool in place of your provider's search. Add `"replacesBuiltinTools": { "WebSearch": "search_web" }` to the server's entry, replacing `search_web` with your tool's name. The tool receives the search terms in an argument named `query`. Web Search is off if `disabledBuiltinTools` lists `"WebSearch"`, or if you also configure the [built-in web search](#built-in-web-search). Earlier versions search through your provider.
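
A partial sketch of such an entry. The server name is hypothetical, and the connection and authentication fields are left out, so add those as you would for any remote `managedMcpServers` entry:

```json
{
  "managedMcpServers": [
    {
      "name": "Example search server",
      "replacesBuiltinTools": { "WebSearch": "search_web" }
    }
  ]
}
```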

#### Data handling

Search queries go to whichever backend you configure. In every option, the query is also visible to your inference provider as part of the conversation, because the model emits the search call.

* **Amazon Bedrock**: Anthropic does not receive search queries in any of these options.
* **Google Cloud's Agent Platform**: for provider-side search, see [Google's web search page](https://docs.cloud.google.com/gemini-enterprise-agent-platform/models/partner-models/claude/web-search).
* **Microsoft Foundry, the Anthropic API, Claude Platform on AWS, Claude Models on Google Cloud (Anthropic managed), or a gateway**: the query is part of the conversation content covered under [Data handling by provider](/docs/third-party/claude-desktop/overview#data-handling-by-provider).

To keep the search backend itself inside your network, use `provider: "custom"` (or a self-hosted MCP) pointed at a search index that runs inside your boundary.

#### Audit web searches

Whichever option you choose, each search the model runs is recorded as a `tool_result` event in the task or Code session telemetry sent to your [OTLP collector](/docs/third-party/claude-desktop/telemetry-export). Provider-side and gateway-side searches appear as `WebSearch` events, and searches through the built-in or a remote search server appear as MCP tool events. Add `toolDetails` to [`otlpContentCapture`](/docs/third-party/claude-desktop/telemetry-export#content-capture) to include the tool input, which carries the query text (long values are truncated).

The built-in `websearch` server also emits a `builtin_websearch_call` event on the desktop application's own stream with the search provider, query length, result count, duration, and status, never the query text. The app exports that event only when [`otlpDesktopLogLevel`](/docs/third-party/claude-desktop/configuration#otlpdesktoploglevel) is `info` or `debug`, not at the default `error` level.
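
A sketch that enables both kinds of audit data, assuming `otlpContentCapture` is a list of values and that your OTLP collector is already configured elsewhere:

```json
{
  "otlpContentCapture": ["toolDetails"],
  "otlpDesktopLogLevel": "info"
}
```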

## Web Fetch

In the Claude tab, Web Fetch runs in the Claude Desktop main process on the user's device. The model supplies only the target URL; it cannot set headers, a request body, or credentials. Each request carries the app's own browser-style `User-Agent` header, which includes `Claude/<app version>`.

### Set the egress allowlist

In the Claude tab, the app checks every fetch, including redirect targets, against `allowedEgressHosts` before it sends the request. For Code sessions, see [How the egress allowlist applies in Code sessions](#how-the-egress-allowlist-applies-in-code-sessions). If you [route Web Fetch through your own MCP server](#route-web-fetch-through-your-own-mcp-server), that server makes the requests instead, and `allowedEgressHosts` doesn't limit them.

Unless you route Web Fetch through your own MCP server, the Claude tab refuses every fetch while `allowedEgressHosts` is unset or empty. On a [Claude apps gateway](https://code.claude.com/docs/en/claude-apps-gateway), or in versions before Claude Desktop 19.28495.0, use the key's [earlier name](/docs/third-party/claude-desktop/configuration#earlier-names-of-six-keys), `coworkEgressAllowedHosts`, wherever this page names `allowedEgressHosts`.

To permit fetches:

| Goal | Set `allowedEgressHosts` to |
| - | - |
| Allow specific domains | `["docs.example.com", "*.example.corp"]` |
| Allow all hosts (no sandbox filtering) | `["*"]` |
| Allow Web Fetch to open public web pages in the Claude tab, and keep those hosts closed to shell commands | See [Open public pages or package sites](#open-public-pages-or-package-sites) |
| Allow shell commands to reach GitHub and package managers' sites | See [Open public pages or package sites](#open-public-pages-or-package-sites) |
| Block all fetches, in Code sessions too | `[]` and add `"WebFetch"` to `disabledBuiltinTools`. If you route Web Fetch through your own MCP server, also [stop that server's fetches](#route-web-fetch-through-your-own-mcp-server). |
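
For the last row, a minimal sketch of the two settings together, assuming you don't route Web Fetch through your own MCP server:

```json
{
  "allowedEgressHosts": [],
  "disabledBuiltinTools": ["WebFetch"]
}
```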

Wildcards match one or more leading subdomain labels (`*.example.com` matches `a.example.com` and `a.b.example.com`, but not `example.com`).

A listed host that many organizations share, such as a cloud provider's API endpoint, is reachable from the agent's shell with any account's credentials. A command can then send data to an account outside your organization. If the list has `"*"`, whatever Claude reads, including through connectors, can be sent to any public host. If you want Claude only to read public web pages, use the [entry for Web Fetch alone](#open-public-pages-or-package-sites) instead. The same section says when Claude asks before it opens a page.
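
The wildcard rule can be sketched as follows, which may help you check a list before you deploy it. The `host_allowed` function is hypothetical, not Claude Desktop's own code. It handles only string entries:

```python
def host_allowed(host: str, allowlist: list) -> bool:
    """Hypothetical model of how string entries match a hostname."""
    for entry in allowlist:
        if entry == "*":
            return True
        if entry.startswith("*."):
            # Keep the leading dot, so at least one extra label is required.
            suffix = entry[1:]
            if host.endswith(suffix) and len(host) > len(suffix):
                return True
        elif host == entry:
            return True
    return False


allowlist = ["*.example.com"]
print(host_allowed("a.example.com", allowlist))    # True
print(host_allowed("a.b.example.com", allowlist))  # True
print(host_allowed("example.com", allowlist))      # False
```

To allow both a domain and its subdomains, list both forms, such as `["example.com", "*.example.com"]`.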

> [!NOTE]
>
> Your perimeter firewall is a separate, outer layer from `allowedEgressHosts`, so a host allowed by this key still won't be reachable if your corporate network blocks it. See [Perimeter firewall versus agent egress allowlist](/docs/third-party/claude-desktop/firewall#perimeter-firewall-versus-agent-egress-allowlist) for the distinction.

#### Changes to the egress allowlist

In Claude Desktop 20.3155.0 or later, a running app applies a changed `allowedEgressHosts` without a restart, after its next [configuration check](/docs/third-party/claude-desktop/configuration-format#when-a-configuration-change-on-a-device-takes-effect). Open chats, tasks, and Code sessions use the new list from the next message, with these exceptions:

* **Code sessions over SSH, in WSL, or with background work**: they keep the old list until they start again. If you remove a host, the app therefore still asks the user to restart.
* **Another changed setting that needs a restart**: in a configuration from the Enterprise Admin Console or a bootstrap server, the new list also waits for the restart, so a host that you removed stays open until then.

Before Claude Desktop 20.3155.0, a change to the list from the Enterprise Admin Console or a bootstrap server waits for the restart.

### Open public pages or package sites

In Claude Desktop 20.3155.0 or later, an entry in `allowedEgressHosts` can be an object. An object can open a host to Web Fetch alone, or open it only in the Claude tab or only in Code sessions. The following list opens public web pages to Web Fetch, and opens GitHub and the sites of common package managers, such as npm and PyPI, to shell commands and Web Fetch:

```json
[
  { "host": "*", "tools": ["WebFetch"] },
  { "host": "$packageManagers", "surfaces": ["claude", "code"] }
]
```

This list doesn't limit the built-in browser, because each entry is an object. To keep the browser and the other features named later in this section closed, also add the entry `"none.invalid"`, which matches no website, and leave [`builtinBrowserAllowedDomains`](/docs/third-party/claude-desktop/browser#restrict-which-sites-claude-can-open) empty.
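
As a sketch, the same list with that entry added, shown under its key and assuming `builtinBrowserAllowedDomains` stays empty:

```json
{
  "allowedEgressHosts": [
    { "host": "*", "tools": ["WebFetch"] },
    { "host": "$packageManagers", "surfaces": ["claude", "code"] },
    "none.invalid"
  ]
}
```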

To add these two entries in the [in-app configuration window](/docs/third-party/claude-desktop/in-app-configuration), go to **Capabilities** and, under **Allowed egress hosts**, click **Public web pages (web fetch)** or **Package managers**. The Enterprise Admin Console has the same two buttons on its **Capabilities** page, but not in a [permission policy](/docs/third-party/claude-desktop/admin-console#per-group-permission-policies). If the list already held a host or was set to empty, both add `none.invalid` for you when only objects are left.

An object holds `host` and at least one of these members:

* **`tools`**: set to `["WebFetch"]`, it opens the host to Web Fetch and not to shell commands. Without `tools`, the entry opens the host to both. In Code sessions, an entry for Web Fetch alone changes nothing, because the list [doesn't limit Web Fetch there](#how-the-egress-allowlist-applies-in-code-sessions).
* **`surfaces`**: `"claude"` stands for the Claude tab, and `"code"` stands for Code sessions. Without `surfaces`, the entry applies in both.
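
The way these two members combine can be sketched as a small function. `entry_has_effect` and the `"shell"` label are hypothetical, and the sketch assumes that a string entry applies to both tools on both surfaces. It ignores whether the host itself matches:

```python
def entry_has_effect(entry, tool: str, surface: str) -> bool:
    """Hypothetical model: does this entry count for the tool and surface?

    tool is "WebFetch" or "shell" (a label used only here);
    surface is "claude" or "code".
    """
    if isinstance(entry, str):
        return True  # Assumption: string entries apply everywhere.
    # Without "surfaces", the entry applies in both.
    if surface not in entry.get("surfaces", ["claude", "code"]):
        return False
    tools = entry.get("tools")
    if tools is None:
        return True  # Without "tools", the host opens to both tools.
    # An entry for Web Fetch alone changes nothing in Code sessions.
    return tool in tools and surface == "claude"


public_pages = {"host": "*", "tools": ["WebFetch"]}
print(entry_has_effect(public_pages, "WebFetch", "claude"))  # True
print(entry_has_effect(public_pages, "shell", "claude"))     # False
print(entry_has_effect(public_pages, "WebFetch", "code"))    # False
```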

With the entry for public web pages, Web Fetch in the Claude tab opens a page without asking if the user gave the page's address, Web Search found the page, or a page that Claude already read on the same site links to it. For any other page, the session's permission mode decides:

* **Auto mode**: the safety classifier decides, and the user usually sees no prompt.
* **[Skip all approvals](/docs/third-party/claude-desktop/configuration#tasks-that-skip-all-approvals)**: Claude opens the page without asking.
* **Any other mode**: Claude asks the user first. A scheduled run that nobody is attending continues without the page.

If another entry in the list names a page's host, Web Fetch opens the page without asking in every mode. If Claude Desktop finds that a site's name resolves to an address on your private network, Web Fetch refuses the site under the entry for public web pages. To open such a site, also list its host by name. Web Fetch in the Claude tab refuses private IP addresses, one-word names such as `wiki`, and names that end in `.internal`, `.local`, `.lan`, or `.intranet`, even if you list them. To have Claude ask before every fetch, set `WebFetch` to `"ask"` in [`builtinToolPolicy`](/docs/third-party/claude-desktop/configuration#builtintoolpolicy).
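
These rules can be sketched as one decision function for the Claude tab, assuming the list holds the entry for public web pages. All function, parameter, and mode names are hypothetical, not Claude Desktop's own logic:

```python
REFUSED_SUFFIXES = (".internal", ".local", ".lan", ".intranet")


def always_refused(host: str, private_ip: bool) -> bool:
    """True for hosts that Web Fetch refuses even when they are listed."""
    if private_ip:
        return True
    return "." not in host or host.endswith(REFUSED_SUFFIXES)


def fetch_decision(host: str, mode: str, *, private_ip=False,
                   listed_by_name=False,
                   resolves_private=False, known_source=False,
                   policy_ask=False) -> str:
    """Hypothetical model.

    private_ip: the host is a private IP address.
    known_source: the user gave the address, Web Search found the page, or a
    page already read on the same site links to it.
    policy_ask: builtinToolPolicy sets WebFetch to "ask".
    """
    if always_refused(host, private_ip):
        return "refuse"
    if resolves_private and not listed_by_name:
        return "refuse"
    if policy_ask:
        return "ask"
    if listed_by_name or known_source:
        return "open"
    # Any other page: the session's permission mode decides.
    return {"auto": "classifier", "skip_all": "open"}.get(mode, "ask")


print(fetch_decision("wiki", "auto", listed_by_name=True))           # refuse
print(fetch_decision("www.example.com", "auto"))                     # classifier
print(fetch_decision("www.example.com", "other", known_source=True)) # open
```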

Before you add an object to the list, check these points:

* **Package sites**: `$packageManagers` includes `github.com`, so a shell command can also send data there, with any account's credentials. To see every host that `$packageManagers` stands for, add the entry in the in-app configuration window and go to the **Egress** section.
* **Earlier versions**: an earlier version of Claude Desktop ignores objects and `$packageManagers`. If the list holds nothing else, the earlier version reads the list as empty, so shell commands and Web Fetch in the Claude tab reach no host, and Claude can open no site in the built-in browser. The Enterprise Admin Console sends an earlier version no objects. If the list in the console holds nothing else, the earlier version gets no list, so nothing limits which sites Claude opens in its built-in browser. Add these entries after your devices run Claude Desktop 20.3155.0 or later.
* **Claude Code in the terminal**: where it [follows your console settings](/docs/third-party/claude-desktop/admin-console-claude-code-reference#console-settings-that-claude-code-follows), it doesn't get objects. If every entry is an object, the list doesn't turn on the sandbox there, and shell commands can reach every host. To limit them, list hosts by name.
* **The built-in browser, previewed pages, and MCP Apps**: these follow only the entries that aren't objects. If every entry is an object, they treat the list as unset, so the list doesn't limit which sites Claude opens in the built-in browser or what previewed pages load. On a device whose only configuration is a local configuration file, such a list also doesn't limit what MCP Apps in Code sessions load, and doesn't [turn on the sandbox in Code sessions](#unset-allowlist-in-code-sessions). On other devices, MCP Apps in Code sessions then load from no website. To keep all of these closed, also add the entry `"none.invalid"`, and leave `builtinBrowserAllowedDomains` empty.
* **Claude apps gateway**: in the configuration of a [Claude apps gateway](https://code.claude.com/docs/en/claude-apps-gateway), don't use objects or `$packageManagers` under the key's earlier name, `coworkEgressAllowedHosts`, because the gateway then doesn't start. Under `allowedEgressHosts`, the gateway starts with a warning and passes the entries on, but versions before Claude Desktop 19.28495.0 ignore that name and treat the list as unset: shell commands in the sandbox and Web Fetch in the Claude tab then reach no host, and nothing limits which sites Claude opens in the built-in browser.

### What else the egress allowlist covers

The [egress allowlist](#set-the-egress-allowlist) governs other in-sandbox network activity (for example, `curl` or `pip install` from the agent's shell), not just the Web Fetch tool. A command-line tool that a [plugin](/docs/third-party/claude-desktop/extensions#controlling-user-extensions) adds to the sandbox of Claude's virtual machine can also reach the hosts its plugin declares, whatever the list holds. The list doesn't limit the sandbox virtual machine's [own update checks](/docs/third-party/claude-desktop/firewall#updates-inside-the-virtual-machine) either. Claude Desktop's own connections for inference, sign-in, model discovery, telemetry export, and MCP servers aren't checked against it and need no entry.

If a shell command or a Claude Code [HTTP hook](https://code.claude.com/docs/en/hooks#http-hook-fields) calls your gateway, inference provider, OTLP collector, or `api.anthropic.com`, add that host to `allowedEgressHosts`.
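
For example, a sketch for an HTTP hook that calls your gateway and your OTLP collector. Both hostnames are hypothetical:

```json
{
  "allowedEgressHosts": ["gateway.example.com", "otel.example.com"]
}
```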

Outside Claude's virtual machine, the list doesn't limit [command hooks](https://code.claude.com/docs/en/hooks#command-hook-fields) or the language servers that plugins add, because Claude Code starts both outside its sandbox.

### Domain check in Code sessions

In [Code](/docs/third-party/claude-desktop/code) sessions, Claude Code's Web Fetch tool asks `api.anthropic.com` whether each domain is on Anthropic's blocklist before fetching, and refuses the fetch if that lookup cannot complete. If your devices cannot reach `api.anthropic.com`, or you do not want fetched hostnames sent there, set [`skipWebFetchPreflight`](/docs/third-party/claude-desktop/configuration#skipwebfetchpreflight) to `true`. The key requires Claude Desktop 1.37937.0 or later. Tasks do not perform this lookup.
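
A minimal sketch of that setting, assuming it sits at the top level of your configuration:

```json
{
  "skipWebFetchPreflight": true
}
```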

### Route Web Fetch through your own MCP server

To have your own server fetch every page that Web Fetch reads for Claude, add `replacesBuiltinTools` to that server's remote or local entry in [`managedMcpServers`](/docs/third-party/claude-desktop/configuration#managedmcpservers), with the fetch tool's name as the server lists it. For example, `"replacesBuiltinTools": { "WebFetch": "fetch_page" }`. Your tool receives the page's `https` address in an argument named `url` and returns the page as text.

Claude and users still see Web Fetch in the Claude and Code tabs. Older versions of Claude Desktop either ignore the key or turn Web Fetch off.

* **What limits a fetch**: your server decides which hosts it reaches, including private addresses and redirect targets. `allowedEgressHosts` and the sandbox don't limit these fetches, even while the list is unset or empty.
* **What still applies**: a `WebFetch` entry in [`builtinToolPolicy`](/docs/third-party/claude-desktop/configuration#builtintoolpolicy), each [user's setting for Web Fetch](#user-settings-for-web-tools), and Claude Code permission rules and hooks for `WebFetch`. Claude Code runs no hook under your tool's name. In the server entry's `toolPolicy`, `"ask"` for your tool makes Web Fetch ask, and `"blocked"` turns Web Fetch off. If a deny or ask rule names a site, such as `WebFetch(domain:example.com)`, every fetch fails unless your tool returns the page's final address as `destination_url` in its structured content.
* **Also add `"WebFetch"` to `disabledBuiltinTools`**: sessions that use your tool keep Web Fetch despite this entry. The entry removes Web Fetch where Claude would otherwise fetch pages directly, which covers versions that ignore the key, Claude Code in the terminal when it [follows your console settings](/docs/third-party/claude-desktop/admin-console-claude-code-reference#console-settings-that-claude-code-follows), and users whose [permission policy](/docs/third-party/claude-desktop/admin-console#per-group-permission-policies) leaves the server out. A permission policy that sets its own `disabledBuiltinTools` must list `"WebFetch"` too.
* **When Web Fetch stops**: Web Fetch is off while more than one entry names `WebFetch` in `replacesBuiltinTools`, while the value can't be read, and for a user while the server's connector is switched off in that user's app. A fetch fails while the server isn't connected. In each case, Web Fetch doesn't request the page directly.
* **To turn Web Fetch off**: list `"WebFetch"` in `disabledBuiltinTools`, and remove the server's entry or set your tool to `"blocked"`. If you remove only `replacesBuiltinTools`, Claude can still call your tool like any other MCP tool.
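
A partial sketch that combines these points: it routes Web Fetch to `fetch_page`, asks before each fetch, and removes direct fetching for sessions that don't use the server. The server name is hypothetical, and the connection fields are left out, so add those as you would for any remote or local entry:

```json
{
  "managedMcpServers": [
    {
      "name": "Example fetch server",
      "replacesBuiltinTools": { "WebFetch": "fetch_page" },
      "toolPolicy": { "fetch_page": "ask" }
    }
  ],
  "disabledBuiltinTools": ["WebFetch"]
}
```

Changing `"ask"` to `"blocked"` in this sketch turns Web Fetch off.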

### How the egress allowlist applies in Code sessions

In [Code](/docs/third-party/claude-desktop/code) sessions, `allowedEgressHosts` reaches Claude Code's own Web Fetch tool and shell sandbox as managed settings, unless [Claude Code managed settings that you deploy separately](/docs/third-party/claude-desktop/code#interaction-with-claude-code%E2%80%99s-own-managed-settings) take precedence:

* **Web Fetch**: each host you list becomes a Claude Code `WebFetch` allow rule, unless its entry is [for Web Fetch alone](#open-public-pages-or-package-sites). The key doesn't block a fetch to another host. In Auto mode, which new Code sessions start in by default, and in bypass permissions mode, Claude Code doesn't ask the user before that fetch. For the other modes, see [WebFetch tool behavior](https://code.claude.com/docs/en/tools-reference#webfetch-tool-behavior).
* **Web Fetch controls**: to require approval for every fetch that Claude makes, set `WebFetch` to `"ask"` in [`builtinToolPolicy`](/docs/third-party/claude-desktop/configuration#builtintoolpolicy), which also applies in the Claude tab. To remove the tool, see [Disabling web tools](#disabling-web-tools).
* **Shell commands**: commands that run in [Claude Code's sandbox](/docs/third-party/claude-desktop/code-sandbox) reach only the hosts you list, and no host while the list is empty. For a key that isn't set, see [Unset allowlist in Code sessions](#unset-allowlist-in-code-sessions). On Windows, and on Linux without Claude Code's sandbox dependencies, shell commands run unsandboxed and can reach any host your network allows. To keep Code off such devices, see [Disabling Code](/docs/third-party/claude-desktop/code#disabling-code). For SSH hosts, see [Refuse sessions on a host without a working sandbox](/docs/third-party/claude-desktop/ssh-policy#refuse-sessions-on-a-host-without-a-working-sandbox) and [Sandbox status on the remote host](/docs/third-party/claude-desktop/ssh-policy#sandbox-status-on-the-remote-host).
* **Hooks, local MCP servers, and mods**: [hooks that run a command](https://code.claude.com/docs/en/hooks#hook-handler-fields), local (stdio) MCP servers, and [Claude Code mods](/docs/third-party/claude-desktop/code-mods) run outside Claude Code's sandbox and can reach any host your network allows. To limit which of them run, see [What runs outside the sandbox](/docs/third-party/claude-desktop/code-sandbox#what-runs-outside-the-sandbox).
* **Preview pane**: where sessions run on the device, Claude Desktop applies the list itself, even while the [built-in browser](/docs/third-party/claude-desktop/browser) is off. When a page that a user previews in Code, such as one from a local development server, requests a script, font, image, frame, or data from a host other than `localhost` and the hosts you list, Claude Desktop blocks the request. In Claude Desktop 20.12914.0 or later, if the built-in browser is on with the `block` policy, these pages can also load from the sites in `builtinBrowserAllowedDomains`. Some connections that a page's scripts open aren't checked, so enforce the limit at your firewall or proxy. To let such pages load scripts, fonts, or data from another host, add it to the list, which also opens that host to the agent's shell. An unset list, or one that contains `*`, doesn't limit previewed pages. Before Claude Desktop 6.6395.0, the list applied to previewed pages only while the built-in browser was on.
* **MCP Apps**: Claude Desktop applies the list itself to a widget that one of the session's own MCP servers returns. The widget loads only from public websites that the widget names and your list also includes. For a key that isn't set, see [Unset allowlist in Code sessions](#unset-allowlist-in-code-sessions). See also [MCP Apps in Code sessions](/docs/third-party/claude-desktop/managed-mcp-servers#mcp-apps-in-code-sessions).
* **Pull request status**: Claude Desktop itself reads the status of a Code session's pull requests, GitLab merge requests, and Gerrit changes. It reads a Gerrit change on a `googlesource.com` host without a sign-in, and only if the list allows the change's review host, `<name>-review.googlesource.com`. For a key that isn't set, see [Unset allowlist in Code sessions](#unset-allowlist-in-code-sessions). The list doesn't limit the reads from GitHub and GitLab, which use the user's own `gh` and `glab` sign-ins. To stop the GitLab and Gerrit reads, set [`disableNonessentialServices`](/docs/third-party/claude-desktop/configuration#disablenonessentialservices) to `true`.
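
The preview pane and Gerrit rules can be modeled in a few lines, which helps when you plan a list. This is a minimal sketch, not Claude Desktop's code. The function names and the `example.com` host are hypothetical.

```python theme={null}
from urllib.parse import urlsplit


def preview_request_allowed(url, allowlist, browser_domains=()):
    """Hypothetical model of the preview pane check.

    allowlist is None when the key is unset. Pass browser_domains only when
    the built-in browser is on with the block policy (20.12914.0 or later).
    """
    # An unset list, or one that contains "*", doesn't limit previewed pages.
    if allowlist is None or "*" in allowlist:
        return True
    host = urlsplit(url).hostname
    # "*.example.com" matches subdomains, but not example.com itself.
    listed = any(
        host == entry or (entry.startswith("*.") and host.endswith(entry[1:]))
        for entry in allowlist
    )
    return host == "localhost" or listed or host in browser_domains


def gerrit_review_host(name):
    """Hypothetical helper: the host to allow for a Gerrit status read."""
    return f"{name}-review.googlesource.com"


hosts = ["cdn.example.com"]  # hypothetical allowlist
print(preview_request_allowed("https://cdn.example.com/app.js", hosts))  # True
print(preview_request_allowed("https://fonts.example.com/a.woff2", hosts))  # False
print(preview_request_allowed("http://localhost:3000/", []))  # True
```

The sketch leaves out the script connections that aren't checked, so it doesn't replace a firewall or proxy rule.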

#### Unset allowlist in Code sessions

An unset `allowedEgressHosts` can behave differently from an empty list (`[]`). Neither one limits shell commands where [Claude Code's sandbox doesn't run](#how-the-egress-allowlist-applies-in-code-sessions), such as on Windows.

When you deliver configuration through the Enterprise Admin Console, a bootstrap server, or a [managed source](/docs/third-party/claude-desktop/configuration-format#where-claude-desktop-reads-configuration-on-a-device) such as an MDM profile, an unset key turns on Claude Code's sandbox. Where the sandbox runs, shell commands in it reach no host, and the **Local sandbox** and **Strict sandbox mode** toggles under **Settings > Code** are on and locked. To let shell commands reach a host, add it to `allowedEgressHosts` in your configuration.

> [!WARNING]
>
> On a device whose only configuration is the local configuration file, including a file that you copy to the device with a script, an unset key doesn't turn on the sandbox by itself. Unless [`blockReadsOutsideWorkingDirectories`](/docs/third-party/claude-desktop/configuration#blockreadsoutsideworkingdirectories) is `true`, Claude Desktop doesn't limit the hosts that shell commands in Code sessions reach. Enrolling the device in MDM doesn't change that, because Claude Desktop's own configuration has to come from a [managed source](/docs/third-party/claude-desktop/configuration-format#where-claude-desktop-reads-configuration-on-a-device).
>
> To turn the sandbox on with no host allowed, set `allowedEgressHosts` to `[]` in the file. Before Claude Desktop 19.28495.0, set `coworkEgressAllowedHosts` instead, because earlier versions ignore the newer name. The device's user can edit the file, so to keep the user from changing the setting, deliver the configuration from a managed source.
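
As a rough sketch, the rules for an unset key and the choice of key name come down to two small checks. The function names are hypothetical, and the sketch assumes a device where Claude Code's sandbox runs and a version string made of three numbers.

```python theme={null}
import json


def unset_key_limits_shell(managed, block_reads=False):
    """Hypothetical model: are shell commands limited while the key is unset?

    managed: configuration comes from the Enterprise Admin Console, a
    bootstrap server, or another managed source.
    block_reads: blockReadsOutsideWorkingDirectories is true.
    Assumption: Claude Code's sandbox runs on this device.
    """
    return managed or block_reads


def deny_all_setting(version):
    """Hypothetical helper: the setting that allows no host on a version."""
    # Assumption: the version looks like "19.28495.0".
    parts = tuple(int(part) for part in version.split("."))
    # Versions before 19.28495.0 ignore the newer key name.
    if parts >= (19, 28495, 0):
        return {"allowedEgressHosts": []}
    return {"coworkEgressAllowedHosts": []}


print(unset_key_limits_shell(managed=False))  # False
print(json.dumps(deny_all_setting("19.28495.0")))  # {"allowedEgressHosts": []}
print(json.dumps(deny_all_setting("19.9903.0")))  # {"coworkEgressAllowedHosts": []}
```

The version parts are compared as integers because, as strings, `"19.9903.0"` would sort after `"19.28495.0"`.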

To change the list in the [in-app configuration window](/docs/third-party/claude-desktop/in-app-configuration), go to **Capabilities**, edit **Allowed egress hosts**, click **Apply Changes**, and then click **Save & Restart**. Removing the last host leaves an empty list, which allows no host except those that a plugin declares for [its command-line tool in the sandbox of Claude's virtual machine](#web-fetch). The window shows an empty list as **None, except plugins’ hosts** (**Allow none** before Claude Desktop 19.9903.0). To unset the key again, select **Not set** once the list is empty.

## Disabling web tools

To remove web tools entirely, add them to `disabledBuiltinTools`:

```json theme={null}
["WebSearch", "WebFetch"]
```

To remove only Web Search without writing the list, turn off the **Web search** switch on the **Capabilities** page. The switch is in the [Enterprise Admin Console](/docs/third-party/claude-desktop/admin-console) and, in Claude Desktop 20.10192.0 or later, in the [in-app configuration window](/docs/third-party/claude-desktop/in-app-configuration). Turning the switch off adds `WebSearch` to `disabledBuiltinTools`.

Listing `"WebFetch"` doesn't remove Web Fetch while you [route Web Fetch through your own MCP server](#route-web-fetch-through-your-own-mcp-server).
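
A minimal sketch of which web tools a list of plain names leaves in place, assuming your provider offers Web Search. The function and its `fetch_via_mcp` parameter are hypothetical names for illustration.

```python theme={null}
def remaining_web_tools(disabled, fetch_via_mcp=False):
    """Hypothetical model of disabledBuiltinTools with plain names only.

    Assumption: both tools are available before the list applies.
    """
    tools = {"WebSearch", "WebFetch"} - set(disabled)
    # Web Fetch stays on while it's routed through your own MCP server.
    if fetch_via_mcp:
        tools.add("WebFetch")
    return sorted(tools)


print(remaining_web_tools(["WebSearch", "WebFetch"]))  # []
print(remaining_web_tools(["WebSearch"]))  # ['WebFetch']
print(remaining_web_tools(["WebSearch", "WebFetch"], fetch_via_mcp=True))  # ['WebFetch']
```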

To remove a web tool from one part of the app and keep it in the other, write the entry as an object with `surfaces`. `"claude"` stands for the Claude tab, and `"code"` stands for Code sessions. This list removes Web Search from the Claude tab and keeps it in Code:

```json theme={null}
[{ "tool": "WebSearch", "surfaces": ["claude"] }, "mcp__none__none"]
```

* **Which tools**: only `WebSearch`, `WebFetch`, and [entries for a single site](#remove-web-fetch-for-a-single-site) take `surfaces`. An object that names another tool removes that tool everywhere, and the app reports a configuration warning. The same happens for an object whose `surfaces` holds neither `"claude"` nor `"code"`. While you [route Web Fetch through your own MCP server](#route-web-fetch-through-your-own-mcp-server), an object for `WebFetch` changes nothing, and Web Fetch stays on in every part of the app.
* **Earlier versions**: an object requires Claude Desktop 19.9903.0 or later. An earlier version skips the object, so the tool stays on in every part of the app. Add objects only after your devices run that release.
* **Claude Code in a terminal**: if developers [sign in to your Enterprise Admin Console organization from Claude Code](/docs/third-party/claude-desktop/admin-console-claude-code), Claude Code 2.1.358 and earlier skip every object when run in a terminal. To remove the tool there too, list the tool's plain name, which removes the tool everywhere.
* **Keep one plain name in the list**: if every entry is an object, a version earlier than 19.9903.0 turns off every built-in tool. `mcp__none__none` works as the plain name because it matches no tool, so it changes nothing else.
* **Without JSON**: in the [in-app configuration window](/docs/third-party/claude-desktop/in-app-configuration), the row for `WebSearch` or `WebFetch` under **Disabled built-in tools** has a menu with **Everywhere**, **Claude only**, and **Code only**. The window adds `mcp__none__none` where the list needs it.
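
If you write the list by hand, a short check can catch these mistakes before you deploy it. This is a sketch of the rules above, not a validator that ships with Claude Desktop. The function names and warning text are hypothetical, and the sketch assumes every single-site entry starts with `WebFetch(domain:`.

```python theme={null}
PLACEHOLDER = "mcp__none__none"  # matches no tool
SURFACES = {"claude", "code"}


def takes_surfaces(tool):
    # Assumption: single-site entries start with "WebFetch(domain:".
    return tool in ("WebSearch", "WebFetch") or tool.startswith("WebFetch(domain:")


def check_entries(entries):
    """Hypothetical check. Returns the list to deploy and any warnings."""
    warnings = []
    for entry in entries:
        if isinstance(entry, str):
            continue  # a plain name needs no check
        tool = entry["tool"]
        if not takes_surfaces(tool):
            warnings.append(f"{tool}: doesn't take surfaces, removed everywhere")
        elif not SURFACES & set(entry.get("surfaces", [])):
            warnings.append(f"{tool}: no valid surface, removed everywhere")
    fixed = list(entries)
    # A list of only objects turns off every built-in tool on earlier versions.
    if fixed and not any(isinstance(entry, str) for entry in fixed):
        fixed.append(PLACEHOLDER)
    return fixed, warnings


fixed, warnings = check_entries([{"tool": "WebSearch", "surfaces": ["claude"]}])
print(fixed[-1])  # mcp__none__none
print(warnings)  # []
```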

With the web tools removed and `allowedEgressHosts` empty, commands in the agent's sandboxed shell reach no host other than those a [plugin declares for its command-line tool](#web-fetch). In Code sessions where [Claude Code's sandbox doesn't run](#how-the-egress-allowlist-applies-in-code-sessions), shell commands can reach any host your network allows.

The agent can still read and write local files, run code against them, and call any MCP servers you've provisioned. See the [Locked down profile](/docs/third-party/claude-desktop/security-profiles#locked-down-profile).

### Remove Web Fetch for a single site

To stop Web Fetch from opening one site in Code sessions, add an entry such as `"WebFetch(domain:example.com)"` to `disabledBuiltinTools`. That entry doesn't cover subdomains such as `www.example.com`, so also add `"WebFetch(domain:*.example.com)"`. In Claude Desktop 20.24353.0 or later, the entry also applies to Web Fetch in the Claude tab. The entry doesn't apply to Web Search or to a task's shell commands.
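
The sketch below shows why one site takes two entries. Both functions are hypothetical, and the matching is an assumption: a plain domain matches only itself, and a `*.` pattern matches only hosts under that domain.

```python theme={null}
PREFIX = "WebFetch(domain:"


def site_entries(domain):
    """Hypothetical helper: entries for a domain and its subdomains."""
    return [f"{PREFIX}{domain})", f"{PREFIX}*.{domain})"]


def entry_covers(entry, host):
    """Hypothetical model of how one entry matches a host."""
    pattern = entry[len(PREFIX):-1]  # the text between the prefix and ")"
    # Assumption: "*.example.com" matches any host ending in ".example.com".
    if pattern.startswith("*."):
        return host.endswith(pattern[1:])
    return host == pattern


plain, wildcard = site_entries("example.com")
print(entry_covers(plain, "www.example.com"))  # False
print(entry_covers(wildcard, "www.example.com"))  # True
```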

To add these entries in the [in-app configuration window](/docs/third-party/claude-desktop/in-app-configuration#set-up-a-device-without-mdm) or the [Enterprise Admin Console](/docs/third-party/claude-desktop/admin-console-migration#start-from-an-existing-configuration-file), import your full configuration as JSON with the entries included. In the console, the import replaces your configuration, so start from [the current configuration](/docs/third-party/claude-desktop/admin-console-api#read-the-configuration). The tool picker doesn't take a site, and choosing `WebFetch` in the picker removes Web Fetch for every site.

To apply an entry to Code sessions only, write it as `{ "tool": "WebFetch(domain:example.com)", "surfaces": ["code"] }`, and keep one plain name in the list. A [Claude apps gateway](https://code.claude.com/docs/en/claude-apps-gateway) fails to start when its configuration contains such an object, so don't use the object there.
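
As a sketch, a complete Code-only list for one site has two objects and one plain name. The function and its `for_gateway` parameter are hypothetical, and the sketch assumes the subdomain entry takes the same object form as the plain one.

```python theme={null}
import json


def code_only_site_list(domain, for_gateway=False):
    """Hypothetical helper: a disabledBuiltinTools list for Code sessions only."""
    if for_gateway:
        # A Claude apps gateway doesn't start with these objects in its configuration.
        raise ValueError("single-site objects aren't usable in a gateway configuration")
    # Assumption: the "*." entry takes surfaces like the plain-domain entry.
    objects = [
        {"tool": f"WebFetch(domain:{pattern})", "surfaces": ["code"]}
        for pattern in (domain, f"*.{domain}")
    ]
    return objects + ["mcp__none__none"]  # the one plain name in the list


print(json.dumps(code_only_site_list("example.com"), indent=2))
```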

## User settings for web tools

Each user can make Web Search or Web Fetch stricter for themselves than your configuration requires, but can't make either tool looser. To change a setting, the user goes to **Plugins > Your plugins > Show all** and sets **Web search** or **Web fetch** under **Built-in tools**, or opens the message box's **+** menu and selects **Plugins**, then **Connectors**. Each tool's setting covers the user's sessions in the Claude and Code tabs and takes one of these values:

* **Default**: your configuration and the session's permission mode decide whether Claude asks first
* **Always ask**: Claude asks the user before each call to the tool, including in Auto mode
* **Blocked**: Claude can't use the tool

In an open chat or task in the Claude tab, a changed setting applies from the user's next message. In an open Code session, a stricter setting applies right away, and a looser one waits until work that's still running in the session, such as a background command, finishes. Before Claude Desktop 20.10192.0, a looser setting in a Code session waits until the session next starts.

When a [scheduled task in the Claude tab](/docs/third-party/claude-desktop/scheduled-tasks) runs on its schedule in **Auto**, Claude Desktop declines any call to a tool that the user, not your configuration, set to **Always ask**. The run continues without that step.
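
The timing rules for an open session can be sketched as one decision. The function, its parameters, and the returned labels are hypothetical, and the sketch assumes that a looser setting applies right away when nothing is running in the Code session.

```python theme={null}
# Higher numbers are stricter.
STRICTNESS = {"Default": 0, "Always ask": 1, "Blocked": 2}


def when_applied(tab, old, new, work_running=False, version=(20, 10192, 0)):
    """Hypothetical model of when a changed user setting takes effect."""
    if tab == "claude":
        return "next message"
    if STRICTNESS[new] > STRICTNESS[old]:
        return "right away"
    # The remaining cases are looser settings in a Code session.
    if version < (20, 10192, 0):
        return "next session start"
    # Assumption: with nothing running, there is nothing to wait for.
    return "after running work ends" if work_running else "right away"


print(when_applied("code", "Default", "Blocked", work_running=True))  # right away
print(when_applied("code", "Blocked", "Default", work_running=True))  # after running work ends
```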

Your configuration sets the minimum for each tool:

* **`WebSearch` or `WebFetch` set to `"ask"` in [`builtinToolPolicy`](/docs/third-party/claude-desktop/configuration#builtintoolpolicy)**: the user can select only **Always ask** or **Blocked**, which appear next to the line **Restricted by your admin**.
* **`WebSearch` or `WebFetch` listed in [`disabledBuiltinTools`](/docs/third-party/claude-desktop/configuration#disabledbuiltintools)**: the tool has no row, so the user has nothing to set. The **Web fetch** row stays while you [route Web Fetch through your own MCP server](#route-web-fetch-through-your-own-mcp-server). Where you remove the tool from [one part of the app](#disabling-web-tools) only, the **Plugins** page keeps the row, and the **+** menu leaves the row out in the part where you removed the tool.
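
A minimal sketch of the values a user can pick on the **Plugins** page under these minimums. The function and its parameters are hypothetical. It assumes that `builtinToolPolicy` maps a tool name to a value such as `"ask"`, and that your provider or gateway runs Web Search.

```python theme={null}
def user_choices(tool, policy, disabled, fetch_via_mcp=False):
    """Hypothetical model of a tool's row on the Plugins page.

    An empty result means the tool has no row.
    """
    # Only a plain name matches here, so an object with surfaces keeps the row.
    listed = tool in disabled
    # The Web fetch row stays while Web Fetch goes through your own MCP server.
    if listed and not (tool == "WebFetch" and fetch_via_mcp):
        return []
    # Assumption: policy looks like {"WebSearch": "ask"}.
    if policy.get(tool) == "ask":
        return ["Always ask", "Blocked"]
    return ["Default", "Always ask", "Blocked"]


print(user_choices("WebSearch", {"WebSearch": "ask"}, []))  # ['Always ask', 'Blocked']
print(user_choices("WebFetch", {}, ["WebFetch"]))  # []
```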

The **Web search** row controls the Web Search tool that your provider or gateway runs. It appears where that tool is available and `disabledBuiltinTools` doesn't list it. When you configure the [built-in web search](#built-in-web-search), that server has a row of its own under **Plugins > Your plugins > Show all** and under **Plugins** in the **+** menu, and users control search from that row.

A user's setting is a preference that the user can change back at any time. **Blocked** removes only that tool, so shell commands and browser tools still reach what your configuration allows. To enforce a restriction for everyone, see [Disabling web tools](#disabling-web-tools).